# healthcare plugin — conventions

- **Local data**: skills and bundled MCP servers write to `~/.claude/data/healthcare/<component-name>/`.
  - `<component-name>` is the *server's* name, not the skill's (for example, the contracts skill's server writes to `documents/`).
  - Set `$CLAUDE_HEALTHCARE_DATA` to override the parent directory; each component still appends its own name.
  - The user adds `~/.claude/data/healthcare` to `sandbox.filesystem.allowWrite` in `~/.claude/settings.json` once; subagents and Workflow workers inherit that setting.
  - Never write under the plugin install path: it is a versioned cache and is wiped on upgrade.
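
A minimal sketch of the path rule, showing how a component might pick its data directory. Python is only for illustration. The helper name `component_data_dir` and its `env` parameter are hypothetical.

```python
import os
from pathlib import Path
from typing import Mapping, Optional

# Default parent directory from the convention.
DEFAULT_PARENT = "~/.claude/data/healthcare"


def component_data_dir(
    component: str, env: Optional[Mapping[str, str]] = None
) -> Path:
    """Hypothetical helper: return the data directory for one component.

    `component` is the server's name (e.g. "documents"), not the skill's.
    `env` is a hypothetical parameter that lets callers inject variables.
    """
    if env is None:
        env = os.environ
    # An unset or empty override falls back to the default parent.
    parent = env.get("CLAUDE_HEALTHCARE_DATA") or DEFAULT_PARENT
    # The override replaces only the parent; the name is always appended.
    return Path(parent).expanduser() / component


if __name__ == "__main__":
    # The contracts skill's server uses the "documents" component.
    print(component_data_dir("documents"))
```

The helper only computes the path, so a caller would create it with `mkdir(parents=True, exist_ok=True)` before the first write. With the dotted settings key written as nested JSON objects, the one-time entry would look like `{"sandbox": {"filesystem": {"allowWrite": ["~/.claude/data/healthcare"]}}}`.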
