# Claude for Healthcare

> **Experimental.** Everything in this plugin is under active development and provided as-is for evaluation against test/sandbox systems. It is not validated for clinical use, is not a medical device, and should not drive patient-care or coverage decisions without qualified human review. The FHIR connector ships read-only by default; write tools require an explicit opt-in scope at login. Do not point the write tools at a production EHR.

One plugin for healthcare work. Skills load only when relevant, so the ones you don't use add little overhead: install once and use what applies to you.

```
/plugin marketplace add anthropics/healthcare
/plugin install healthcare@healthcare
```

## What's inside

| Skill | Audience | What it does |
|---|---|---|
| `skills/prior-auth` | payer, provider | Review prior authorization requests with clinical documentation synthesis |
| `skills/icd10-cm` | payer, provider | Turn clinical notes into claim-ready ICD-10-CM diagnosis codes via the ICD-10 connector |
| `skills/clinical-trial-protocol` | pharma | Generate FDA/NIH-compliant clinical trial protocols for devices or drugs |
| `skills/fhir-developer` | general | Develop against FHIR APIs: R4 resources, SMART authorization, endpoint patterns |
| `skills/fraud-detection` | payer | Detect fraud, waste, and abuse (FWA): 22-detector deterministic sweep + LLM adjudication + investigator packets |
| `skills/contracts` | payer, provider | Answer questions across a corpus of contract documents with verified citations |
| `skills/clinical-note-extract` | provider, research | Extract structured data from clinical notes with span-level provenance |
| `skills/fhir` | provider | Connect to an EHR's FHIR R4 endpoint (SMART on FHIR) and pull a patient's chart and notes |
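
"Span-level provenance" and "verified citations" both suggest that an output can be traced back to exact source text. One simple way to check that is sketched here, assuming each extracted value carries a quote plus character offsets. The `Extraction` record, its fields, `span_matches`, and the sample note are all hypothetical, not the skills' actual output format.

```python
from dataclasses import dataclass


# Hypothetical record shape: the real skills may represent spans differently.
@dataclass(frozen=True)
class Extraction:
    name: str   # what was extracted, e.g. "medication"
    quote: str  # source text claimed as evidence
    start: int  # character offset, inclusive
    end: int    # character offset, exclusive


def span_matches(source: str, item: Extraction) -> bool:
    """Return True only if the cited offsets hold exactly the quoted text."""
    # Python slices clamp silently, so reject out-of-range offsets explicitly.
    if not 0 <= item.start < item.end <= len(source):
        return False
    return source[item.start:item.end] == item.quote


# Made-up note, for illustration only.
note = "Pt reports chest pain. Started metoprolol 25 mg daily."
start = note.index("metoprolol 25 mg")
end = start + len("metoprolol 25 mg")

good = Extraction("medication", "metoprolol 25 mg", start, end)
bad = Extraction("medication", "metoprolol 50 mg", start, end)  # wrong dose

print(span_matches(note, good))  # True
print(span_matches(note, bad))   # False
```

An exact match is deliberately strict: it confirms that the quote exists at the cited location, not that the quote supports the conclusion drawn from it.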

Five hosted MCP servers are connected through `.mcp.json` and need no setup: CMS Coverage, ICD-10 Codes, NPI Registry, Clinical Trials, and PubMed. One more server, `fhir`, is bundled and runs on your machine (see `servers/fhir/README.md`).
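
Since FHIR write tools depend on the scope granted at login, it can help to check whether a granted scope string allows writes at all. A minimal sketch, assuming standard SMART on FHIR scope syntax (v1 `read`/`write`/`*`, v2 `cruds` letters); the function names are hypothetical and this is not necessarily how the `fhir` server makes the decision.

```python
import re

# Assumption: resource scopes look like "patient/Observation.rs",
# optionally followed by a "?param=value" filter (SMART v2).
RESOURCE_SCOPE = re.compile(r"^(?:patient|user|system)/[^.]+\.([a-z*]+)(?:\?.*)?$")


def grants_write(scope: str) -> bool:
    """Hypothetical helper: does this single scope allow changing data?"""
    match = RESOURCE_SCOPE.match(scope)
    if match is None:
        return False  # e.g. "openid" or "launch/patient": not a resource scope
    perms = match.group(1)
    if perms == "read":  # v1; checked first because "read" contains a "d"
        return False
    if perms in ("write", "*"):  # v1 write or wildcard
        return True
    return bool(set(perms) & set("cud"))  # v2 create, update, delete


def write_scopes(granted: str) -> list[str]:
    """Return the write-capable entries of a space-delimited OAuth scope string."""
    return [scope for scope in granted.split() if grants_write(scope)]


print(write_scopes("openid launch/patient patient/*.read"))     # []
print(write_scopes("patient/*.rs patient/Observation.cruds"))   # ['patient/Observation.cruds']
```

Checking the granted scopes rather than the requested ones matters because an authorization server may grant something different from what was asked for.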

## Layout

- `skills/` — procedures Claude reads: steps, templates, domain reasoning
- `agents/` — specialists that skills and workflows delegate narrow judgments to
- `workflows/` — pipeline jobs (fan out → verify → roll up), run via `/workflows`
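
The fan out → verify → roll up shape can be sketched as follows, using a thread pool and plain functions as stand-ins for whatever the real workflows delegate to. `run_pipeline`, both stage functions, the unit threshold, and the sample claims are hypothetical.

```python
from collections import Counter
from concurrent.futures import ThreadPoolExecutor


def run_pipeline(items, analyze, verify, max_workers=4):
    """Hypothetical pipeline: returns confirmed finding counts by kind."""
    with ThreadPoolExecutor(max_workers=max_workers) as pool:
        # Fan out: analyze each item independently; each call returns a list.
        batches = pool.map(analyze, items)
        candidates = [finding for batch in batches for finding in batch]
        # Verify: a separate pass judges each candidate; map preserves order.
        verdicts = list(pool.map(verify, candidates))
    # Roll up: count only the findings that passed verification.
    return Counter(f["kind"] for f, ok in zip(candidates, verdicts) if ok)


def analyze(claim):
    # Made-up rule: flag claims billing more than 10 units.
    if claim["units"] > 10:
        return [{"kind": "high_units", "claim": claim}]
    return []


def verify(finding):
    # Made-up check: discard the flag when the units were authorized.
    return not finding["claim"]["authorized"]


claims = [
    {"id": "A", "units": 2, "authorized": False},
    {"id": "B", "units": 14, "authorized": True},
    {"id": "C", "units": 20, "authorized": False},
]

print(dict(run_pipeline(claims, analyze, verify)))  # {'high_units': 1}
```

Keeping verification separate lets the first stage flag generously while only confirmed findings reach the summary.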

Components land here as they pass internal evals. Coming next: appeal letters, coding validation, and denial-backlog triage.
