# mcp-server-fhir

Local stdio MCP server for clinical data access against any SMART-on-FHIR R4 endpoint (Epic, Oracle Health/Cerner, MEDITECH, athenahealth, OpenEMR, HAPI, and other conformant servers). Uses the SMART `client_id` your organization has registered with its EHR.

Runs as a subprocess on the user's machine: the FHIR API leg is direct between this process and the EHR. Tool results returned to the calling agent become part of that agent's conversation with its LLM provider — handle that leg under the appropriate agreement for your deployment. This README is not compliance advice.

**Status: experimental, pre-release.** For evaluation against test/sandbox FHIR servers. Not validated for clinical use; do not point write tools at a production EHR.

## Install

Ships inside the `healthcare` plugin and is wired via `${CLAUDE_PLUGIN_ROOT}` in the plugin's `.mcp.json`, so installing the plugin is the only install step. There is no build: node runs `src/index.mjs` straight from source, and the runtime has zero dependencies (node builtins only). To point it at your EHR, add `env` to the server's entry in that file:

```jsonc
"fhir": {
  "command": "node",
  "args": ["${CLAUDE_PLUGIN_ROOT}/servers/fhir/src/index.mjs"],
  "env": {
    "FHIR_BASE_URL": "https://<your-fhir-r4-base>",
    "FHIR_CLIENT_ID": "<your-org's-SMART-client-id>"
  }
}
```

## Tools

**Auth/session** (always prompt): `connect({base_url?, client_id?, bearer_token?, scope?})` · `connect_complete({callback_url})` · `disconnect()`
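
A minimal sketch of what a headless login could look like on the wire, assuming standard MCP stdio framing (one JSON-RPC 2.0 message per line, tools invoked via `tools/call`). The `toolCall` helper, the base URL, and the client id are hypothetical placeholders, and the `initialize` handshake is omitted.

```javascript
let nextId = 1;

// Hypothetical helper: frames one MCP tool call as a single JSON-RPC line.
function toolCall(name, args = {}) {
  const message = {
    jsonrpc: "2.0",
    id: nextId++,
    method: "tools/call",
    params: { name, arguments: args },
  };
  return JSON.stringify(message) + "\n";
}

// The base URL, client id, and code are placeholders.
const session = [
  toolCall("connect", {
    base_url: "https://fhir.example.org/r4",
    client_id: "example-client",
  }),
  toolCall("connect_complete", {
    callback_url: "http://localhost:53682/callback?code=EXAMPLE",
  }),
  toolCall("disconnect"),
];
```

In normal use the MCP host writes these lines to the subprocess's stdin for you.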

**Read** (annotated `readOnlyHint`): `status()` · `capability()` · `search_patients` · `get_patient` · `search_conditions` · `search_observations` · `search_medication_requests` · `search_allergies` · `search_document_references` · `get_document_content` · `search_resource(type, params)` · `read_resource(type, id)`
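
A rough sketch of how `search_resource(type, params)` and `read_resource(type, id)` could map onto the FHIR REST search and read interactions. The helper names and the base URL are placeholders for illustration, not the server's code.

```javascript
// Hypothetical helper: joins the FHIR base with escaped path segments.
function fhirUrl(base, ...segments) {
  const path = segments.map((s) => encodeURIComponent(s)).join("/");
  return new URL(`${base.replace(/\/+$/, "")}/${path}`);
}

// Search: GET [base]/[type]?params
function searchUrl(base, type, params = {}) {
  const url = fhirUrl(base, type);
  for (const [key, value] of Object.entries(params)) {
    url.searchParams.append(key, String(value));
  }
  return url.href;
}

// Read: GET [base]/[type]/[id]
const readUrl = (base, type, id) => fhirUrl(base, type, id).href;

const example = searchUrl("https://fhir.example.org/r4", "Observation", {
  patient: "123",
  date: "ge2024-01-01",
});
// https://fhir.example.org/r4/Observation?patient=123&date=ge2024-01-01
```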

**Local file write** (no `readOnlyHint`, so it prompts): `save_document_for_extraction(doc_ref_id)` writes a binary attachment to a server-chosen temp file (mode 0600) and returns its path for an external extractor (the plugin's `doc-extract` skill). The caller is responsible for deleting the file afterward.
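
A minimal caller-side sketch of that cleanup contract. `save`, `extract`, and `remove` are hypothetical callbacks standing in for the tool call (which returns `{path, content_type, bytes}`), the extractor, and a file delete.

```javascript
// Hypothetical wrapper: save, extract, and always delete the temp file.
async function extractDocument(docRefId, { save, extract, remove }) {
  const { path } = await save(docRefId); // resolves to {path, content_type, bytes}
  try {
    return await extract(path);
  } finally {
    // Runs on success and on failure, so the attachment does not linger on disk.
    await remove(path);
  }
}
```

In Node, `remove` could be `(p) => rm(p, { force: true })` using `rm` from `node:fs/promises`.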

**Write** (annotated `destructiveHint`; 403 unless `connect()` was passed a write scope like `user/*.cruds`): `create_resource(type, body)` · `update_resource(type, id, body)`
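
A sketch of the HTTP requests the two write tools would correspond to under FHIR R4 (create is `POST [base]/[type]`, update is `PUT [base]/[type]/[id]`). `writeRequest` and the sample values are hypothetical, and auth headers are left out.

```javascript
// Hypothetical helper: describes a create (no id) or an update (with id).
function writeRequest(base, type, body, id) {
  const root = base.replace(/\/+$/, "");
  const isUpdate = id !== undefined;
  return {
    method: isUpdate ? "PUT" : "POST",
    url: isUpdate ? `${root}/${type}/${encodeURIComponent(id)}` : `${root}/${type}`,
    headers: { "Content-Type": "application/fhir+json" },
    // FHIR requires the body id of an update to match the id in the URL.
    body: JSON.stringify({ ...body, resourceType: type, ...(isUpdate ? { id } : {}) }),
  };
}

// Placeholder sandbox base URL; never a production EHR.
const create = writeRequest("https://fhir.example.org/r4", "Patient", { active: true });
const update = writeRequest("https://fhir.example.org/r4", "Patient", { active: false }, "123");
```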

`get_document_content` follows `attachment.url` → `Binary/{id}` (same-origin only) and decodes text-family types in-process: plain text, markdown, HTML/XHTML, RTF/richtext, and XML/C-CDA (narrative sections; a CDA wrapping a base64 body is treated as binary). Text types return `{id, content_type, text, untrusted: true}`. Binary types (PDF, DOCX, images, ...) return `{text: null, reason: "binary_not_extracted"}` and are recoverable via `save_document_for_extraction` + doc-extract (OCR included).

For multi-rendition documents, `get_document_content` picks the text rendition and `save_document_for_extraction` picks the binary one. Save accepts any content type: an unknown type gets a temp-file extension sniffed from its magic bytes or derived from its MIME subtype, and the extractor decides how to handle it.

## Auth

`connect()` with no args reads `FHIR_BASE_URL` and `FHIR_CLIENT_ID` from env and runs a SMART standalone launch with PKCE. On a desktop, it opens the browser and listens for the callback on `localhost:53682/53683`. In a headless/VM environment (`FHIR_AUTH_MODE=manual`), it returns the sign-in URL and you finish by passing the pasted callback URL to `connect_complete`. The default scope is `user/*.rs` (one login, whole panel, read+search only). Scope syntax falls back from SMART v2 to v1 for servers that don't advertise `permission-v2`.

The connection (base URL + access token, ≤1h TTL) is cached to `os.tmpdir()` (mode 0600, ownership-checked) so it survives the host respawning the stdio subprocess. The refresh token is held in memory only.

## Limitations

- **RTF decode is minimal, not a full parser.** It is a group-aware strip with cp1252/`\uN`/`\bin` handling: fine for EHR note bodies, but exotic RTF (nested tables, fields) degrades to plain text.
- **PDFs/images need the extraction hop.** `get_document_content` returns `binary_not_extracted`; recover via `save_document_for_extraction` + the doc-extract skill.
- **No DELETE.** `create_resource`/`update_resource` only.
- **No bulk export** (`$export`). Per-resource reads scoped by the clinician's auth only.
- **SSRF guard is hostname-pattern, not socket-level.** Literal private/link-local IPs and known metadata hostnames are rejected; a hostname that DNS-resolves to a private IP is not, and resolving it ahead of the request would still leave a TOCTOU gap. Mitigated by the threat model (the server runs on the user's own machine); full socket-level filtering is a follow-up.
- **Re-auth per session.** The refresh token is not persisted (no OS keyring), so a new session or host needs a fresh SMART login once the access token has expired.
- **`launch.smarthealthit.org`** works without auth at the bare `/v/r4/fhir` URL; SMART login against it needs a sim-encoded `iss` from its launcher UI.
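
To make the SSRF limitation concrete, here is a rough sketch of a hostname-pattern guard. `isBlockedHost` and its lists are hypothetical and incomplete (loopback and IPv4-mapped IPv6 are not handled); the point is that it never consults DNS.

```javascript
// Illustrative list, not the server's actual one.
const METADATA_HOSTS = new Set(["metadata.google.internal"]);

function isBlockedHost(rawUrl) {
  // URL parsing lowercases the host and normalizes hex/decimal IPv4 literals.
  const host = new URL(rawUrl).hostname.replace(/\.$/, "");
  if (METADATA_HOSTS.has(host)) return true;

  // IPv6 literals keep their brackets: fc00::/7 (private), fe80::/10 (link-local).
  if (host.startsWith("[")) return /^\[(f[cd][0-9a-f]{2}|fe[89ab][0-9a-f]):/.test(host);

  const match = /^(\d+)\.(\d+)\.\d+\.\d+$/.exec(host);
  if (!match) return false; // the gap: a DNS name passes whatever it resolves to
  const a = Number(match[1]);
  const b = Number(match[2]);
  return (
    a === 10 ||
    (a === 172 && b >= 16 && b <= 31) ||
    (a === 192 && b === 168) ||
    (a === 169 && b === 254)
  );
}
```

A socket-level filter would instead check the address actually used for the connection.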

## Dev

The server itself needs no install; `bun install` only fetches the devDependencies for typechecking and tests (`@medplum/*` stands up a fake FHIR server for the HTTP tests).

```sh
bun run dev      # node stdio, straight from src/ — no build

bun install      # devDeps, for the two below
bun test         # unit + security tests
bun run check    # tsc --noEmit typecheck (JSDoc types over .mjs)
```
