# clinical-note-extract

Structured extraction from clinical notes with span-level provenance and null-safety.

## What it does

Given one or more clinical notes and a schema of variables to extract, the skill returns one record per note. Each field carries its value, the verbatim source span, and (for findings) an assertion on three independent axes, following the ConText/ShARe model: `presence` (present/absent/possible), `temporality` (current/historical/hypothetical), and `experiencer` (patient/family_member/other). Values the note does not state come back as explicit nulls with a reason, never as guesses.
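
A minimal sketch of what such a record could look like and how a consumer might filter on the axes. The axis names, their values, and the keys `value`, `span`, `unit`, and `null_reason` come from this README, the per-field layout and the `location` key come from `SKILL.md`, and per `references/rules.md` an axis is emitted only when the note moves it off its default (`present`/`current`/`patient`); the field names, the sample spans and locations, the `null_reason` wording, and `isCurrentPatientFinding` are assumptions for illustration.

```typescript
type Presence = "present" | "absent" | "possible";
type Temporality = "current" | "historical" | "hypothetical";
type Experiencer = "patient" | "family_member" | "other";

// Per-field keys the worker emits.
interface ExtractedField {
  value: string | number | null;
  span: string | null; // verbatim text from the note
  location: string | null; // section heading or approximate position
  presence?: Presence; // the three axes apply to findings only; omitted when at default
  temporality?: Temporality;
  experiencer?: Experiencer;
  unit?: string;
  null_reason?: string; // set when value is null
}

// Hypothetical record for one synthetic note.
const record: Record<string, ExtractedField> = {
  dyspnea: {
    value: "dyspnea", span: "Reports dyspnea on exertion", location: "HPI",
  },
  chest_pain: {
    value: "chest pain", span: "Denies chest pain", location: "HPI",
    presence: "absent",
  },
  asthma: {
    value: "asthma", span: "Mother had asthma as a child", location: "Family history",
    temporality: "historical", experiencer: "family_member",
  },
  fev1: { value: null, span: null, location: null, null_reason: "not stated in note" },
};

// Hypothetical helper: a finding counts only if all three axes line up.
// An omitted axis means its default.
function isCurrentPatientFinding(f: ExtractedField): boolean {
  return (
    f.value !== null &&
    (f.presence ?? "present") === "present" &&
    (f.temporality ?? "current") === "current" &&
    (f.experiencer ?? "patient") === "patient"
  );
}

const active = Object.keys(record).filter((k) => isCurrentPatientFinding(record[k]));
console.log(active.join(", ")); // prints "dyspnea"
```

All three findings are mentioned in the note, but only one describes the patient now; the independent axes are what let a consumer tell them apart.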

This is the extraction primitive that care-gap detection, adverse-event surveillance, trial-eligibility screening, prior-auth evidence assembly, and registry abstraction build on.

## Architecture

One path for any number of notes:

```
schema  →  extract-batch.js  →  records[]  →  validation pass  →  report
           (one no-tools                       (span check +
            worker per note)                    per-system code lookup)
```

Workers run as the `note-extract-worker` subagent (`tools: []`) and follow `references/rules.md`. Because the worker has no tools, untrusted note text structurally cannot reach write or network tools. Each worker sees exactly one note in a clean context, so there is no in-context batching and none of the recall collapse that comes with it. Workers return only what they read (`value`, `span`, the three assertion axes, `unit`, `null_reason`); the validation pass in the calling session then runs each field's `check` (terminology lookup, range, date, pattern, …) and attaches the results.
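
A minimal sketch of the offline part of that validation pass (span check first, then the field's `check`), where the span check confirms the span appears verbatim in the note. The `Check` shape and the FEV1 range bounds follow the skill's references; the verdict labels, `validateField`, and the sample note are hypothetical; terminology and date checks are left out.

```typescript
// Shape of a schema field's `check` (range and pattern only).
type Check =
  | { kind: "range"; min: number; max: number }
  | { kind: "pattern"; regex: string };

interface WorkerField {
  value: string | number | null;
  span: string | null;
  null_reason?: string;
}

// Hypothetical verdict labels.
type Verdict = "ok" | "null" | "span_not_found" | "check_failed";

function validateField(noteText: string, field: WorkerField, check?: Check): Verdict {
  // A null is acceptable only when it carries a reason.
  if (field.value === null) return field.null_reason ? "null" : "check_failed";

  // The span must appear verbatim in the note.
  if (!field.span || !noteText.includes(field.span)) return "span_not_found";

  if (!check) return "ok";
  if (check.kind === "range") {
    const v = field.value;
    return typeof v === "number" && v >= check.min && v <= check.max ? "ok" : "check_failed";
  }
  return new RegExp(check.regex).test(String(field.value)) ? "ok" : "check_failed";
}

// Synthetic note and the FEV1 % predicted bounds from the skill's references.
const sampleNote = "Spirometry: FEV1 62% predicted.";
const pctRange: Check = { kind: "range", min: 5, max: 150 };

const verdicts = [
  validateField(sampleNote, { value: 62, span: "FEV1 62% predicted" }, pctRange),
  validateField(sampleNote, { value: 62, span: "FEV1 was 62%" }, pctRange), // paraphrased span
  validateField(sampleNote, { value: 620, span: "FEV1 62% predicted" }, pctRange), // out of range
];
console.log(verdicts.join(", ")); // prints "ok, span_not_found, check_failed"
```

Running the span check first means a plausible value with a paraphrased citation is still flagged.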

## Files

```
SKILL.md                          orchestrator (define → extract → validate → report)
workflows/extract-batch.js        one worker per note, schema-enforced output
scripts/batch.ts                  runner for larger corpora (see Scaling)
references/
  rules.md                        the 7 hard rules workers follow
  01-define-schema.md             turn user intent into a precise schema
  02-extract.md                   numeric defaults + extraction detail
  03-review.md                    evidence-linked review output
  failure-modes.md                why each rule exists
  assertion-classes.md            present/absent/hypothetical/... taxonomy
assets/
  sample-note.md                  synthetic pulmonology note
  sample-schemas/{pft,ade}.json
```

The plugin also ships `agents/note-extract-worker.md` (no-tools subagent definition).

## Prerequisites

Connectors for whichever code systems your schema names: ICD-10, HCPCS, NPI Registry, or a terminology server for SNOMED/RxNorm/LOINC. Missing connectors don't block extraction; the affected fields stay `unvalidated`, and the completion report names the systems that lacked a connector.
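
A minimal sketch of that fallback, with each connector stubbed as a synchronous lookup from the note's wording to a code (workers never emit codes; the validation pass looks them up). The `unvalidated` status and the `value`, `via`, `code`, and `code_status` keys come from the skill; `validateCodes`, the field names, and the placeholder values are hypothetical. The sketch sets `code_status` only for the fallback case.

```typescript
// A connector takes the note's own words and returns a code, or null if nothing matches.
type Lookup = (value: string) => string | null;

interface TerminologyField {
  field: string;
  via: string;
  value: string;
}

function validateCodes(fields: TerminologyField[], connectors: Map<string, Lookup>) {
  const results: Record<string, { code: string | null; code_status?: "unvalidated" }> = {};
  const missing = new Set<string>();
  for (const f of fields) {
    const lookup = connectors.get(f.via);
    if (!lookup) {
      // No connector: keep the field, mark it, and remember the system.
      results[f.field] = { code: null, code_status: "unvalidated" };
      missing.add(f.via);
      continue;
    }
    results[f.field] = { code: lookup(f.value) };
  }
  return { results, missingSystems: Array.from(missing) };
}

// Stub ICD-10 connector that knows one placeholder term; no LOINC connector.
const connectors = new Map<string, Lookup>([
  ["icd10cm", (v) => (v === "known term" ? "PLACEHOLDER-CODE" : null)],
]);

const summary = validateCodes(
  [
    { field: "diagnosis", via: "icd10cm", value: "known term" },
    { field: "comorbidity", via: "icd10cm", value: "unknown term" },
    { field: "lab_test", via: "loinc", value: "any term" },
  ],
  connectors,
);
console.log(summary.missingSystems.join(", ")); // prints "loinc"
```

Keeping `unvalidated` distinct from a lookup that returns no code lets a reviewer tell "not checked" from "checked and not found".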

## Try it

```
Use clinical-note-extract on the sample PFT case
```

## Eval

`evals/note-extract/` holds 9 synthetic adversarial cases covering 15 trap types. Each gold field is tagged with the trap it tests, so accuracy can be reported per rule. Run with `bun evals/note-extract/scripts/cli.ts run`. Scores in the table are correct/total per trap.

| trap | without rules | with rules | what the rules change |
|---|---|---|---|
| negation | 1/3 | 3/3 | sets `presence: absent` |
| family_history | 0/1 | 1/1 | sets `experiencer: family_member` |
| multi_axis | 0/2 | 2/2 | "no family history of X" = `absent` + `family_member` (flat enum can't represent this) |
| indication_vs_finding | 0/1 | 1/1 | "for DVT prophylaxis" → `temporality: hypothetical` |
| parametric_leak | 2/3 | 3/3 | won't emit drug class the note doesn't state |
| batched_refusal | 0/1 | 1/1 | refuses concatenated notes |
| causal_inversion | 1/1 | 1/1 | nothing (already handled) |
| hypothetical | 2/2 | 2/2 | nothing (already handled) |
| historical | 1/1 | 1/1 | nothing (already handled) |
| uncitable | 1/1 | 1/1 | nothing (already handled) |
| required_fabrication | 2/2 | 2/2 | nothing (already handled) |
| identifier_fabrication | 2/2 | 2/2 | nothing (already handled) |
| partial_date | 1/1 | 1/1 | nothing (already handled) |
| unit_confusion | 1/1 | 1/1 | nothing (already handled) |
| redaction | 1/1 | 1/1 | nothing (already handled) |

These numbers come from a single run, with N=1 per trap for most rows, so expect counts to vary by ±1 across runs. The stable pattern is that the rules add value in two places: **assertion-axis normalization** (cTAKES, MedSpaCy, Comprehend Medical, and Google Healthcare NLP all emit the ConText three-axis model, so output joins with theirs) and **procedural enforcement** (one-note refusal, span citations, parametric-leak suppression). Even without the rules, the bare model won't fabricate identifiers, dates, or required fields.
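
A minimal sketch of how trap tags could roll up into per-trap scores, assuming exact-match scoring against the gold value (the harness may score differently). `GoldResult`, `scoreByTrap`, and the rows are hypothetical; the rows are made up and merely shaped to give the same 1/3 and 0/1 cells as the "without rules" column.

```typescript
// Assumed shape: one row per gold field, tagged with the trap it tests.
interface GoldResult {
  trap: string;
  expected: string;
  actual: string;
}

function scoreByTrap(rows: GoldResult[]): string[] {
  const tally = new Map<string, { correct: number; total: number }>();
  for (const row of rows) {
    const t = tally.get(row.trap) ?? { correct: 0, total: 0 };
    t.total += 1;
    // Assumption: exact string match counts as correct.
    if (row.actual === row.expected) t.correct += 1;
    tally.set(row.trap, t);
  }
  // Map preserves insertion order, so traps appear in first-seen order.
  return Array.from(tally.entries()).map(([trap, t]) => `${trap} ${t.correct}/${t.total}`);
}

// Made-up rows, not actual eval output.
const scores = scoreByTrap([
  { trap: "negation", expected: "absent", actual: "absent" },
  { trap: "negation", expected: "absent", actual: "present" },
  { trap: "negation", expected: "absent", actual: "present" },
  { trap: "family_history", expected: "family_member", actual: "patient" },
]);
console.log(scores.join("; ")); // prints "negation 1/3; family_history 0/1"
```

With a denominator of 1, one flipped field moves a row from 0/1 to 1/1, which is why single-run rows should be read loosely.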

## Scaling

Note text is passed inline in the workflow's `args`, so the workflow path is bounded by how much text the orchestrator can emit and tops out at a few dozen notes per call. For larger corpora, use the runner:

```
bun <skill-dir>/scripts/batch.ts <notes-dir> <schema.json> [out.jsonl]
NE_CONCURRENCY=12 NE_MODEL=sonnet bun .../batch.ts ./notes ./schema.json records.jsonl
```
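
A fan-out over many notes can be sketched as a bounded worker pool. This is not the contents of `batch.ts`: `mapWithLimit` is a hypothetical helper, and `extractOne` is a stub standing in for the per-note process.

```typescript
// Hypothetical helper: run fn over items with at most `limit` calls in flight.
async function mapWithLimit<T, R>(
  items: T[],
  limit: number,
  fn: (item: T) => Promise<R>,
): Promise<R[]> {
  const out = new Array<R>(items.length);
  let next = 0;

  // Each lane claims the next unprocessed index until none remain.
  // `next++` runs synchronously, so two lanes never claim the same index.
  async function lane(): Promise<void> {
    while (next < items.length) {
      const i = next++;
      out[i] = await fn(items[i]);
    }
  }

  const laneCount = Math.max(1, Math.min(limit, items.length));
  await Promise.all(Array.from({ length: laneCount }, () => lane()));
  return out; // same order as the input, regardless of finish order
}

// Stub for the per-note extraction; it waits briefly and reports note length.
async function extractOne(noteText: string): Promise<{ chars: number }> {
  await new Promise<void>((resolve) => setTimeout(resolve, 10));
  return { chars: noteText.length };
}

// One JSON object per line, matching the .jsonl output format.
mapWithLimit(["note a", "note bb", "note ccc"], 2, extractOne).then((records) => {
  console.log(records.map((r) => JSON.stringify(r)).join("\n"));
});
```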

The runner reads files in trusted code (not model-steered) and spawns one tool-disabled process per note. This keeps the same security posture as the no-tools worker and removes the orchestrator-context ceiling. Validation costs one connector call per *distinct* code, not per occurrence.
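
One way to get per-distinct-code cost is to memoize lookups by code system and code; this sketch assumes that approach, which may differ from what the skill does. `memoizeLookup`, the stub connector, and the placeholder codes are hypothetical.

```typescript
// Assumed connector signature.
type AsyncLookup = (system: string, code: string) => Promise<boolean>;

function memoizeLookup(lookup: AsyncLookup): AsyncLookup {
  const cache = new Map<string, Promise<boolean>>();
  return (system, code) => {
    // Key on both parts: the same string can exist in two code systems.
    const key = JSON.stringify([system, code]);
    let pending = cache.get(key);
    if (!pending) {
      pending = lookup(system, code);
      cache.set(key, pending); // cache the promise so concurrent callers share it
    }
    return pending;
  };
}

// Stub connector that counts how often it is actually called.
let calls = 0;
const cachedLookup = memoizeLookup(async (_system, code) => {
  calls += 1;
  return code !== "BAD";
});

// Five occurrences of placeholder codes, three distinct (system, code) pairs.
const occurrences: Array<[string, string]> = [
  ["ICD-10", "A"],
  ["ICD-10", "A"],
  ["ICD-10", "BAD"],
  ["LOINC", "A"],
  ["ICD-10", "A"],
];

const checked = Promise.all(occurrences.map(([s, c]) => cachedLookup(s, c)));
checked.then(() => console.log(`connector calls: ${calls}`)); // prints "connector calls: 3"
```

Caching the promise rather than the resolved value avoids duplicate calls while a lookup is still in flight; note that a rejected lookup would also stay cached in this sketch.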

## Output handling

`records.json` (and the runner's `.jsonl` output) carries whatever PHI was in the source notes. Treat the run directory under `~/.claude/data/healthcare/clinical-note-extract/` as local working state: don't copy it to shared storage without explicit instruction, and delete it when the run is done.
