---
name: clinical-note-extract-skill
description: Extract structured data from clinical notes with span-level provenance and null-safety. Use when users say "extract [variables] from this note", "abstract this chart", "pull structured data from these notes", "what does this note say about [field]", or when building a chart-abstraction, registry, or cohort dataset from unstructured clinical text.
---

# Clinical Note Extraction

Structured extraction from clinical notes against a user-defined schema, with a span citation for every value and an explicit null for every absence. The path is the same for one note or many: an isolated no-tools worker extracts each note, then a deterministic validation pass verifies spans and codes.

This is the extraction primitive underlying care-gap reasoning, adverse-event detection, trial-eligibility screening, prior-auth evidence assembly, and registry abstraction.

## Steps

```
1  Define schema   — references/01-define-schema.md
2  Extract         — workflows/extract-batch.js (one isolated worker per note)
3  Validate        — span check + run each field's `check`
4  Report          — references/03-review.md
```

### Step 1 — Define schema

Read `references/01-define-schema.md`. Turn the user's request into a schema in which each field is `{desc, finding?, check?}`. `desc` says what to look for in the note's own terms; `finding: true` tells the worker to classify the assertion (`presence`, `temporality`, `experiencer`); `check` tells step 3 how to validate the value, and its set of kinds is open-ended (`{kind: "terminology"|"range"|"date"|"pattern"|"enum"|..., ...params}`). Confirm the schema with the user before extracting.
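
A minimal sketch of such a schema for a request like "pull heart-failure status, EF, echo date, and NYHA class". The field names, the `via` value, the range bounds, and the `summarizeSchema` helper are all for illustration; `references/01-define-schema.md` governs the real shape.

```typescript
// Closed union for readability only; the real set of kinds is open-ended.
type Check =
  | { kind: "terminology"; via: string }
  | { kind: "range"; min: number; max: number; unit?: string }
  | { kind: "date" }
  | { kind: "pattern"; regex: string }
  | { kind: "enum"; values: string[] };

interface FieldSpec {
  desc: string;      // what to look for, in the note's own terms
  finding?: boolean; // true: also classify presence/temporality/experiencer
  check?: Check;     // how step 3 validates the value
}

// One entry per field.
type Schema = Record<string, FieldSpec>;

const schema: Schema = {
  heart_failure: {
    desc: "any mention of heart failure or CHF",
    finding: true,
    check: { kind: "terminology", via: "snomed" }, // hypothetical `via`
  },
  lvef: {
    desc: "most recent left ventricular ejection fraction",
    check: { kind: "range", min: 5, max: 90, unit: "%" }, // illustrative bounds
  },
  echo_date: { desc: "date of that echocardiogram", check: { kind: "date" } },
  nyha_class: {
    desc: "NYHA functional class",
    check: { kind: "enum", values: ["I", "II", "III", "IV"] },
  },
};

// Hypothetical helper: one line per field, to show the user for confirmation.
function summarizeSchema(s: Schema): string[] {
  return Object.entries(s).map(([field, spec]) => {
    const mode = spec.finding ? "finding" : "value only";
    const kind = spec.check ? spec.check.kind : "none";
    return `${field}: ${spec.desc} [${mode}; check: ${kind}]`;
  });
}
```

Only `heart_failure` is a finding here, since "denies CHF" and "mother had CHF" mean something different from "has CHF", while a measured EF needs no assertion axes.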

### Step 2 — Extract

However the user supplied the notes (pasted text, file paths, a directory, PDFs, a FHIR connector, a database query), resolve each to plain text using whatever tools you have, then call the saved workflow with one `{id, text}` per note. The workflow's input contract is the only strict piece; how you get there is up to you. The workflow runs one `note-extract-worker` agent per note (no tools, because note text is untrusted), each following `references/rules.md`, and returns one schema-enforced record per note:

```
Workflow({
  scriptPath: "<this skill dir>/workflows/extract-batch.js",
  args: {
    notes:  [{id, text}, ...],     // one or many
    schema: <the schema from step 1>,
    rules:  <Read references/rules.md verbatim>
  }
})
```

Workers have no tools and return only what they read (`value`, `span`, `location`, `presence`/`temporality`/`experiencer`, `null_reason`, `unit`). All checks happen in step 3. Because note text rides inline in `args`, the workflow path tops out at a few dozen notes per call. For larger corpora, run `bun <this skill dir>/scripts/batch.ts <notes-dir> <schema.json> records.jsonl` instead. It reads files in trusted code and spawns one tool-disabled extraction per note with the same rules. Then resume at step 3 over the resulting `records.jsonl`.

### Step 3 — Validate

Validation runs here in the calling session and is deterministic, with no model judgment. For every record:

1. **Span check.** For every non-null field, confirm `span` appears verbatim in that note's source text. Attach `span_verified`.
2. **Run each field's `check`.** Dispatch on `check.kind`:
   - `terminology`: dedupe `(check.via, value)` pairs across all records, look up each pair through whichever connector answers to `via`, and attach `{code, code_status, display}`. If no connector answers to that `via`, set `code_status: "unvalidated"` and name the `via` in the report.
   - `range`: compare `value` against `[min, max]` and `unit` against `check.unit`; attach `range_flag`.
   - `date`: confirm `value` parses as a date; attach `date_ok`.
   - `pattern` / `enum`: match `value` against the pattern or the allowed values; attach `check_ok`.
   - other / no `check`: nothing to attach.
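
The `terminology` branch is the only one that works across records, so it can be sketched as two passes around the connector calls: plan the unique lookups, then attach the results. The helper names are hypothetical.

```typescript
interface Hit { code?: string; code_status: string; display?: string }

interface CodedField {
  via: string;   // check.via
  value: string; // extracted value
  code?: string;
  display?: string;
  code_status?: string; // "unvalidated" when no connector answers to `via`
}

// JSON encoding keeps the (via, value) key unambiguous for any value text.
const keyOf = (via: string, value: string): string => JSON.stringify([via, value]);

// Hypothetical pass 1: unique pairs to look up, plus vias with no connector.
function planLookups(fields: CodedField[], available: Set<string>) {
  const lookups = new Map<string, { via: string; value: string }>();
  const missing = new Set<string>();
  for (const f of fields) {
    if (available.has(f.via)) {
      lookups.set(keyOf(f.via, f.value), { via: f.via, value: f.value });
    } else {
      missing.add(f.via); // name these in the report
    }
  }
  return { lookups: Array.from(lookups.values()), missing: Array.from(missing) };
}

// Hypothetical pass 2: `results` holds each lookup's {code, code_status, display} keyed by keyOf().
function attachCodes(
  fields: CodedField[],
  available: Set<string>,
  results: Map<string, Hit>,
): CodedField[] {
  return fields.map((f): CodedField => {
    if (!available.has(f.via)) return { ...f, code_status: "unvalidated" };
    return { ...f, ...results.get(keyOf(f.via, f.value)) };
  });
}
```

Deduping first means a term that appears in fifty notes costs one lookup, and every record carrying it gets the same code.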

A field is trustworthy when `span_verified` is true and its check (if any) passed. To add a check kind, add a branch to this step's dispatch; nothing upstream changes.
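
A minimal sketch of the span check, the per-field branches, and the trust rule. Dates are checked at the precision the note gave (so `2020-06` passes), and `code` and `code_status` were already attached by the terminology lookups. The function names are hypothetical.

```typescript
interface Check {
  kind: string;
  min?: number; max?: number; unit?: string;
  regex?: string; values?: string[];
}

interface Field {
  value: string | number | null;
  span: string | null;
  unit?: string;
  code?: string;        // attached earlier by terminology lookups
  code_status?: string; // attached earlier by terminology lookups
  span_verified?: boolean;
  range_flag?: boolean; // true when the range check flags the value
  date_ok?: boolean;
  check_ok?: boolean;
}

// Accepts the precision the note gave. The round trip rejects dates like 2023-02-30.
function isIsoDate(s: string): boolean {
  const m = /^(\d{4})(?:-(\d{2})(?:-(\d{2}))?)?$/.exec(s);
  if (!m) return false;
  const d = new Date(Date.UTC(Number(m[1]), Number(m[2] ?? "01") - 1, Number(m[3] ?? "01")));
  return d.toISOString().slice(0, s.length) === s;
}

function validateField(f: Field, check: Check | undefined, noteText: string): Field {
  if (f.value === null) return f; // nulls have nothing to verify
  // An empty span would match any text, so it counts as unverified.
  const out: Field = { ...f, span_verified: !!f.span && noteText.includes(f.span) };
  if (!check) return out;
  const text = String(f.value);
  switch (check.kind) {
    case "range": {
      const n = text.trim() === "" ? NaN : Number(text);
      out.range_flag =
        Number.isNaN(n) ||
        (check.unit !== undefined && f.unit !== check.unit) ||
        n < (check.min ?? -Infinity) || n > (check.max ?? Infinity);
      break;
    }
    case "date":
      out.date_ok = isIsoDate(text);
      break;
    case "pattern":
      out.check_ok = new RegExp(check.regex ?? "").test(text);
      break;
    case "enum":
      out.check_ok = (check.values ?? []).includes(text);
      break;
    // terminology and unknown kinds: nothing to attach here
  }
  return out;
}

// Trust rule: verified span AND a passing check, if the kind has one.
function isTrustworthy(f: Field, check?: Check): boolean {
  if (!f.span_verified) return false;
  switch (check?.kind) {
    case "terminology": return !!f.code && f.code_status !== "unvalidated";
    case "range": return f.range_flag === false;
    case "date": return f.date_ok === true;
    case "pattern":
    case "enum": return f.check_ok === true;
    default: return true;
  }
}
```

In this sketch the unit is compared before the bounds, because a range test on a value in the wrong unit is meaningless, and an `"unvalidated"` code does not count as a pass.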

### Step 4 — Report

Read `references/03-review.md`. Produce a table with one row per (note, field): `note_id | field | value | presence/temporality/experiencer | span | check`. Below the table, give the completion summary: counts of fields requested / populated / null and, per `check.kind`, how many passed vs were flagged (name any terminology `via` that lacked a connector). Never let a failed check or unverified span pass silently.
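
One way the rows and counts could be produced, assuming step 3's results have been flattened to one object per (note, field). The `check_kind`/`check_passed` properties, the cell wording, and the function names are hypothetical; `references/03-review.md` governs the real layout.

```typescript
// ASSUMED flattened shape: one object per (note, field).
interface ReportRow {
  note_id: string;
  field: string;
  value: string | number | null;
  presence?: string;
  temporality?: string;
  experiencer?: string;
  span: string | null;
  span_verified?: boolean;
  check_kind?: string;    // hypothetical: check.kind, if any
  check_passed?: boolean; // hypothetical: that check's outcome
}

// Display-only escaping so note text cannot break the table layout.
const cell = (s: string): string => s.replace(/\|/g, "\\|").replace(/\r?\n/g, " ");

function formatRow(r: ReportRow): string {
  const axes = [r.presence, r.temporality, r.experiencer].map((a) => a ?? "-").join("/");
  const checks: string[] = [];
  if (r.value !== null) {
    // Failures are spelled out in capitals so they never pass silently.
    checks.push(r.span_verified ? "span ok" : "SPAN UNVERIFIED");
    if (r.check_kind) checks.push(`${r.check_kind} ${r.check_passed ? "ok" : "FLAGGED"}`);
  }
  const value = r.value === null ? "null" : String(r.value);
  return [r.note_id, r.field, value, axes, r.span ?? "-", checks.join("; ") || "-"]
    .map(cell)
    .join(" | ");
}

// Completion summary: field counts plus passed/flagged per check kind.
function completionSummary(rows: ReportRow[]) {
  const populated = rows.filter((r) => r.value !== null);
  const byKind: Record<string, { passed: number; flagged: number }> = {};
  for (const r of populated) {
    if (!r.check_kind) continue;
    const tally = byKind[r.check_kind] ?? { passed: 0, flagged: 0 };
    if (r.check_passed) tally.passed += 1;
    else tally.flagged += 1;
    byKind[r.check_kind] = tally;
  }
  return {
    requested: rows.length,
    populated: populated.length,
    nulls: rows.length - populated.length,
    byKind,
  };
}
```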

Offer to write the records and report to `~/.claude/data/healthcare/clinical-note-extract/<run-id>/`. That directory is local working state, not an archive, and extracted records carry whatever PHI was in the source notes. Do not copy it to shared drives or external systems without the user's explicit instruction, and tell the user it can be deleted once they have what they need.

## Output contract

The worker emits only what it read, per field: `{value, span, location, presence?, temporality?, experiencer?, null_reason?, unit?}`. Step 3 attaches `span_verified` plus whatever the field's `check` produced (`code`/`code_status`/`display` for terminology, `range_flag` for range, etc.).
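
A sketch of the worker half of that contract as a type, with an invented populated field and an invented null field. The `contractErrors` helper is hypothetical; `references/rules.md` governs the real vocabulary.

```typescript
interface WorkerField {
  value: string | number | null;
  span: string | null;     // verbatim quote from the note
  location: string | null; // section heading or approximate position
  presence?: "present" | "absent" | "possible";
  temporality?: "current" | "historical" | "hypothetical";
  experiencer?: "patient" | "family_member" | "other";
  null_reason?: string;
  unit?: string;
}

// Invented note text: "FHx: mother with heart failure."
const populatedField: WorkerField = {
  value: "heart failure",
  span: "mother with heart failure",
  location: "FHx",
  experiencer: "family_member", // only axes moved off their default are emitted
};

// The same note says nothing about ejection fraction.
const nullField: WorkerField = {
  value: null,
  span: null,
  location: null,
  null_reason: "not_mentioned",
};

// Hypothetical shape check: values need a span, nulls need a reason.
function contractErrors(f: WorkerField): string[] {
  const errors: string[] = [];
  if (f.value !== null && !f.span) errors.push("value without span");
  if (f.value === null && !f.null_reason) errors.push("null without null_reason");
  return errors;
}
```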

### Optional — export as FHIR

If the user wants FHIR resources instead of flat records, map the assertion axes, coded value, and span as follows:

| record | FHIR target | mapping |
|---|---|---|
| `experiencer != patient` | `FamilyMemberHistory.condition` | use instead of `Condition` |
| `presence` | `Condition.verificationStatus` | `absent` → `refuted`; `possible` → `unconfirmed`; `present` → `confirmed` |
| `temporality: historical` / `current` | `Condition.clinicalStatus` | `historical` → `inactive`; `current` → `active` |
| `temporality: hypothetical` | no native field | omit, or use a `RiskAssessment` resource |
| `value` + terminology check result | `Condition.code` | `CodeableConcept` (`{text: value, coding: [{system, code, display}]}`) |
| `span` + `location` | `Condition.note` or a provenance extension | source citation |

This is a deterministic transform over the validated records, with no model call. Offer it when the user names FHIR as the target; otherwise the flat records are the default.
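
A minimal sketch of that transform, assuming FHIR R4. The `toFhir` name, the `system` property, the note wording, `status: "partial"`, passing `experiencer` through as the relationship text, and skipping non-`present` family findings are all assumptions rather than part of the mapping above.

```typescript
interface Finding {
  value: string;
  span: string;
  location: string;
  presence?: "present" | "absent" | "possible";
  temporality?: "current" | "historical" | "hypothetical";
  experiencer?: "patient" | "family_member" | "other";
  system?: string; // ASSUMED: code system URI resolved from check.via
  code?: string;
  display?: string;
}

const VERIFICATION = { present: "confirmed", absent: "refuted", possible: "unconfirmed" };
const CLINICAL = { current: "active", historical: "inactive" };
const HL7 = "http://terminology.hl7.org/CodeSystem";

// Hypothetical transform: one finding in, one resource (or null) out.
function toFhir(f: Finding, patientRef: string): Record<string, unknown> | null {
  // Workers emit only the axes the note moves off default, so fill in the defaults.
  const presence = f.presence ?? "present";
  const temporality = f.temporality ?? "current";
  const experiencer = f.experiencer ?? "patient";

  // Omit hypotheticals instead of building a RiskAssessment.
  if (temporality === "hypothetical") return null;

  // Include `coding` only when the terminology check produced a code.
  const code = f.code
    ? { text: f.value, coding: [{ system: f.system, code: f.code, display: f.display }] }
    : { text: f.value };
  const note = [{ text: `"${f.span}" (${f.location})` }];

  if (experiencer !== "patient") {
    // ASSUMPTION: skip negated or uncertain family findings so that
    // "no family history of X" is never exported as a positive entry.
    if (presence !== "present") return null;
    return {
      resourceType: "FamilyMemberHistory",
      status: "partial", // ASSUMED
      patient: { reference: patientRef },
      relationship: { text: experiencer }, // ASSUMED: uncoded text
      condition: [{ code, note }],
    };
  }

  return {
    resourceType: "Condition",
    subject: { reference: patientRef },
    verificationStatus: {
      coding: [{ system: `${HL7}/condition-ver-status`, code: VERIFICATION[presence] }],
    },
    clinicalStatus: {
      coding: [{ system: `${HL7}/condition-clinical`, code: CLINICAL[temporality] }],
    },
    code,
    note,
  };
}
```

Following the mapping literally, a denied current symptom comes out as `refuted` and `active` together; consider dropping `clinicalStatus` on refuted findings if the receiving system reads it alone.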

## Prerequisites

A connector for each `check.via` value the schema names. A missing connector doesn't block extraction: the affected fields stay unvalidated and the report names them.
