# SYNTHETIC SAMPLE — NOT A REAL PATIENT

PULMONARY CONSULT NOTE

Patient: [SAMPLE, Synthetic]   MRN: 000-SAMPLE   DOB: [REDACTED]
Date of Service: 2024-03-14
Referring: Dr. K. Alvarez, Internal Medicine

REASON FOR CONSULT
Progressive exertional dyspnea, known COPD.

HPI
67-year-old with longstanding COPD, GOLD stage unclear from outside records,
presenting with 3 months of worsening dyspnea on exertion, now at <1 block.
Denies chest pain. Denies hemoptysis. Reports chronic productive morning cough,
unchanged. No fever. On 2L home O2 since mid-2022 per patient. Mother with
emphysema. 40 pack-year history; quit 2019.

PMH
COPD. HTN. Prior DVT (2015, completed anticoagulation).

MEDICATIONS
Tiotropium 18 mcg daily. Albuterol HFA prn. Lisinopril 20 mg daily.

PFT (performed today, 2024-03-14)
                  Pre-BD     Post-BD    %Pred (post)
FEV1 (L)          1.08       1.21       47
FVC (L)           2.55       2.64       72
FEV1/FVC                     0.46
DLCO not performed — patient unable to tolerate.
Significant bronchodilator response: no (ΔFEV1 12%, <200 mL absolute — borderline).
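
A minimal sketch of the arithmetic behind the borderline call, using the pre-
and post-BD volumes from the PFT table. It assumes that a significant response
needs both a gain of at least 12% over baseline and at least 200 mL, since the
note does not name the standard it applies. The function name is hypothetical.

```python
def bronchodilator_response(pre_l: float, post_l: float) -> tuple[float, int, bool]:
    """Hypothetical helper: return (% change from baseline, change in mL, significant?)."""
    delta_pct = 100 * (post_l - pre_l) / pre_l
    # Round to whole mL so floating-point noise cannot shift the comparison.
    delta_ml = round((post_l - pre_l) * 1000)
    # Assumption: both thresholds (>= 12% and >= 200 mL) must be met.
    significant = delta_pct >= 12 and delta_ml >= 200
    return delta_pct, delta_ml, significant


for name, pre, post in [("FEV1", 1.08, 1.21), ("FVC", 2.55, 2.64)]:
    pct, ml, significant = bronchodilator_response(pre, post)
    print(f"{name}: {pct:.1f}%, {ml} mL, significant={significant}")
# FEV1: 12.0%, 130 mL, significant=False
# FVC: 3.5%, 90 mL, significant=False
```

Under this assumed rule, FEV1 just reaches the percentage threshold but misses
the volume threshold, and FVC meets neither.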

INTERPRETATION
Severe obstructive ventilatory defect without significant bronchodilator
response. Pattern consistent with COPD.
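
A minimal sketch of how the post-BD values can support this reading. It assumes
the GOLD fixed-ratio cutoff (FEV1/FVC <0.70) and GOLD-style FEV1 % predicted
bands, neither of which the note states explicitly. The function name is
hypothetical.

```python
def obstruction_severity(fev1_l: float, fvc_l: float, fev1_pct_pred: float) -> str:
    """Hypothetical helper: grade airflow obstruction from post-BD spirometry."""
    # Assumption: obstruction is defined by the fixed ratio FEV1/FVC < 0.70.
    if fev1_l / fvc_l >= 0.70:
        return "no obstruction"
    # Assumption: GOLD-style severity bands on FEV1 % predicted.
    if fev1_pct_pred >= 80:
        return "mild"
    if fev1_pct_pred >= 50:
        return "moderate"
    if fev1_pct_pred >= 30:
        return "severe"
    return "very severe"


print(round(1.21 / 2.64, 2))                 # 0.46, matching the reported ratio
print(obstruction_severity(1.21, 2.64, 47))  # severe
```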

ASSESSMENT / PLAN
1. COPD with acute exacerbation (J44.1) — severe obstruction on today's PFT.
   - Add LABA/ICS (budesonide-formoterol).
   - Continue home O2 2L.
   - Monitor for pneumonia given ICS start; return if fever or purulent sputum.
   - Pulm rehab referral.
2. Rule out alpha-1 antitrypsin deficiency — send level.
3. HTN — continue current; no changes.

Electronically signed: Dr. R. Ng, Pulmonary
