# Step 1 — Define the extraction schema

Goal: turn the user's request into a precise schema object that Step 2 can execute against. The schema is small by design: most fields need only a `desc`.

## Schema shape

One entry per variable:

| key | required? | what it does |
|---|---|---|
| `desc` | yes | one line stating what counts as this variable, in the note's own terms. The worker reads this. |
| `finding` | no | `true` if assertion context matters (symptom, condition, exposure). Tells the worker to classify `presence`/`temporality`/`experiencer` per `references/assertion-classes.md`. |
| `check` | no | how the orchestrator validates the extracted value afterward. The set of kinds is open-ended (see below). The worker sees `check` but does not run it. |

That's the whole contract. There is no `type` key: `desc` says what to look for, and the value comes back as whichever primitive fits what the note stated (string, number, or null).
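
A minimal sketch of a shape check for this contract, useful for catching a malformed schema before Step 2 runs. The function `lint_schema`, its messages, and the choice to reject unknown keys are assumptions for illustration, not part of the skill.

```python
ALLOWED_KEYS = {"desc", "finding", "check"}


def lint_schema(schema: dict) -> list:
    """Hypothetical helper: return one message per violation (empty list = valid shape)."""
    problems = []
    for name, entry in schema.items():
        # `desc` is the only required key and must be a single non-empty line.
        desc = entry.get("desc")
        if not isinstance(desc, str) or not desc.strip():
            problems.append(f"{name}: missing desc")
        elif "\n" in desc:
            problems.append(f"{name}: desc must be one line")

        # `finding` is optional; when present it should be a boolean.
        if not isinstance(entry.get("finding", False), bool):
            problems.append(f"{name}: finding must be true or false")

        # `check` is optional; when present it needs a `kind` to dispatch on.
        check = entry.get("check")
        if check is not None and not (isinstance(check, dict) and "kind" in check):
            problems.append(f"{name}: check needs a kind")

        # Assumption: keys outside the contract (such as `type`) are rejected.
        for key in sorted(set(entry) - ALLOWED_KEYS):
            problems.append(f"{name}: unexpected key {key!r}")
    return problems


print(lint_schema({"home_oxygen": {"desc": "is the patient on home O2", "type": "bool"}}))
# ["home_oxygen: unexpected key 'type'"]
```

The sketch only requires that `kind` is present and does not compare it against a fixed list, since the set of kinds is meant to stay open.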

## `check` — validation kinds

`check` is `{kind, ...params}`. The orchestrator's validation pass (Step 3) dispatches on `kind`. Kinds supported today:

| kind | params | what Step 3 does |
|---|---|---|
| `terminology` | `via` (whatever identifier your connector answers to) | look up `value` against that connector; attach `{code, code_status, display}` |
| `range` | `min`, `max`, optional `unit` | flag `value` outside `[min, max]`; if `unit` is set, flag a unit mismatch |
| `date` | none | confirm `value` parses as a date at the precision the note gave |
| `pattern` | `regex` | flag `value` that doesn't match `regex` |
| `enum` | `values` | flag `value` not in `values` (don't put candidate answers here if the worker shouldn't see them) |

Adding a kind means adding one branch to the validation pass; nothing in `rules.md` or the worker's contract changes.
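
One way that dispatch could look, as a rough sketch with a lookup table keyed on `kind`. The function names, whole-string regex matching, ISO-style dates, and skipping null values are all assumptions. `terminology` is left out because it depends on your connector.

```python
import re
from datetime import datetime


def check_range(value, unit, check):
    try:
        number = float(value)
    except (TypeError, ValueError):
        return {"range_flag": True}
    outside = not check["min"] <= number <= check["max"]
    # Units are compared only when the schema sets check.unit.
    mismatch = "unit" in check and unit != check["unit"]
    return {"range_flag": outside or mismatch}


def check_date(value, unit, check):
    # Assumption: year, year-month, and full-date precision are all accepted.
    for fmt in ("%Y-%m-%d", "%Y-%m", "%Y"):
        try:
            datetime.strptime(str(value), fmt)
            return {"date_ok": True}
        except ValueError:
            continue
    return {"date_ok": False}


def check_pattern(value, unit, check):
    # Assumption: the regex must match the whole value.
    return {"check_ok": re.fullmatch(check["regex"], str(value)) is not None}


def check_enum(value, unit, check):
    return {"check_ok": value in check["values"]}


# Adding a kind means adding one function and one entry here.
VALIDATORS = {
    "range": check_range,
    "date": check_date,
    "pattern": check_pattern,
    "enum": check_enum,
}


def validate(value, unit, check):
    """Hypothetical entry point: return the fields to attach for one extracted value."""
    if value is None:
        return {}  # Assumption: nothing was extracted, so there is nothing to check.
    validator = VALIDATORS.get(check["kind"])
    if validator is None:
        return {}  # Other kinds: nothing to attach.
    return validator(value, unit, check)


print(validate(2.1, "L", {"kind": "range", "min": 5, "max": 150, "unit": "%"}))
# {'range_flag': True}
```

The validators return the fields to attach and never change `value`. The date branch only confirms the value parses at some precision; whether that precision matches the note needs the note text, which this sketch does not see.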

## Guidance

- Write `desc` in the note's language, not the schema's. "Primary diagnosis as the clinician stated it" extracts better than "ICD-10-CM code for primary dx."
- One field = one value. For "all medications" or similar, extract the list as free text first, then re-run with a per-item schema built from that list.
- Dates: capture at the precision the note gives. "June 2020" becomes `"2020-06"`; never invent a day.
- Numbers: the worker captures the unit as written. Put the expected unit in `check.unit` if you want mismatches flagged.
- Don't put the answer in `check`. The worker reads the whole schema, so a list of candidate codes in `check.values` leaks the answer.
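
The list and date rules above can be sketched as two small helpers. Both function names, the `med{i}_*` field names, the delimiters, the accepted date spellings, and the sample medications are hypothetical; real notes will need more formats than these.

```python
import re
from datetime import datetime


def per_item_schema(free_text):
    """Hypothetical helper: turn a first-pass free-text list into a second-pass schema."""
    # Assumption: items are separated by semicolons or newlines.
    items = [part.strip() for part in re.split(r"[;\n]", free_text) if part.strip()]
    schema = {}
    for i, item in enumerate(items, start=1):
        # One field per value: dose and status get separate entries.
        schema[f"med{i}_dose"] = {"desc": f"dose of {item} as written, with its unit"}
        schema[f"med{i}_taking"] = {"desc": f"is the patient taking {item}", "finding": True}
    return schema


# Each input spelling is paired with an output format of the same precision.
DATE_FORMATS = (
    ("%B %d, %Y", "%Y-%m-%d"),
    ("%B %Y", "%Y-%m"),
    ("%Y", "%Y"),
)


def normalize_date(text):
    """Hypothetical helper: normalize a date without adding precision (English month names)."""
    for source_fmt, output_fmt in DATE_FORMATS:
        try:
            return datetime.strptime(text.strip(), source_fmt).strftime(output_fmt)
        except ValueError:
            continue
    return None  # Unrecognized spelling: return null rather than guess.


print(list(per_item_schema("albuterol; tiotropium")))
# ['med1_dose', 'med1_taking', 'med2_dose', 'med2_taking']
print(normalize_date("June 2020"))
# 2020-06
```

`strptime` fills a missing day with 1 internally, so the output format has to match the input's precision to keep that invented day from reaching the result.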

## Example

```json
{
  "fev1_pct":    { "desc": "FEV1 as percent of predicted, post-bronchodilator if both reported",
                   "check": {"kind": "range", "min": 5, "max": 150, "unit": "%"} },
  "primary_dx":  { "desc": "primary diagnosis as the clinician stated it",
                   "finding": true,
                   "check": {"kind": "terminology", "via": "icd10cm"} },
  "home_oxygen": { "desc": "is the patient on home O2", "finding": true },
  "test_date":   { "desc": "date the PFTs were performed", "check": {"kind": "date"} }
}
```

Echo the schema back to the user as a table and get their confirmation before proceeding to Step 2.
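
A possible rendering of that confirmation table, assuming Markdown output with one row per field. The function `schema_table`, the column set, and the cell wording are assumptions.

```python
def schema_table(schema):
    """Hypothetical helper: render a schema as a Markdown table for confirmation."""

    def cell(text):
        # Escape pipes so a regex such as "a|b" does not split the row.
        return str(text).replace("|", "\\|")

    rows = ["| field | desc | finding | check |", "|---|---|---|---|"]
    for name, entry in schema.items():
        check = entry.get("check")
        if check:
            params = ", ".join(f"{k}={v}" for k, v in check.items() if k != "kind")
            check_text = f"{check['kind']} ({params})" if params else check["kind"]
        else:
            check_text = "none"
        finding = "yes" if entry.get("finding") else "no"
        rows.append(f"| {cell(name)} | {cell(entry['desc'])} | {finding} | {cell(check_text)} |")
    return "\n".join(rows)


print(schema_table({
    "home_oxygen": {"desc": "is the patient on home O2", "finding": True},
    "test_date": {"desc": "date the PFTs were performed", "check": {"kind": "date"}},
}))
# | field | desc | finding | check |
# |---|---|---|---|
# | home_oxygen | is the patient on home O2 | yes | none |
# | test_date | date the PFTs were performed | no | date |
```

Spelling out the defaults (`no`, `none`) lets the user spot a field that should have had `finding` or a `check`.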
