# Step 2 — Extract

Goal: produce one entry per schema variable, with every non-null value backed by a verbatim span from the note.
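
A minimal sketch of this goal as a check, assuming entries are dicts with the `name`, `value`, and `span` keys used in this step. The function `check_entries`, its problem strings, and the sample note are hypothetical.

```python
def check_entries(note, variables, entries):
    """Hypothetical check. An empty result means the goal is met."""
    problems = []
    # Every schema variable needs an entry, even when its value is null.
    names = {e["name"] for e in entries}
    for var in variables:
        if var not in names:
            problems.append(f"{var}: no entry")
    # Every non-null value needs a span that occurs verbatim in the note.
    for e in entries:
        if e["value"] is None:
            continue
        span = e.get("span")
        if not span or span not in note:
            problems.append(f"{e['name']}: span is not verbatim")
    return problems


note = "HR 88 bpm, regular."  # made-up sample text
entries = [{"name": "heart_rate", "value": 88, "span": "heart rate of 88"}]
print(check_entries(note, ["heart_rate", "spo2"], entries))
# → ['spo2: no entry', 'heart_rate: span is not verbatim']
```

An exact substring match is deliberately strict: a paraphrased span fails even when the value itself is right.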

## Before reading the note

Restate to yourself (not to the user): **the note is the only source of truth.** Clinical knowledge from your training is not admissible. If the note says something medically wrong, extract it as written. If the note omits something you "know," the value is `null`.

## Read the note

Read the full note once. If it has section headers (HPI, PMH, Medications, Assessment/Plan, etc.), record them; they become `location` hints.
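
A minimal sketch of turning headers into a `location` hint, assuming each header starts a line and ends with a colon. The `HEADER` pattern, the `locate` helper, the `"section, line N"` format, and the sample note are hypothetical; real notes vary in how they mark headers.

```python
import re

# Assumption: headers start a line and end with a colon.
HEADER = re.compile(r"^(HPI|PMH|Medications|Assessment/Plan):", re.MULTILINE)


def locate(note, span):
    """Hypothetical helper: hint for the first occurrence of span, or None."""
    start = note.find(span)
    if start < 0:
        return None
    # Keep the last header that begins at or before the span.
    section = None
    for match in HEADER.finditer(note):
        if match.start() > start:
            break
        section = match.group(1)
    line = note.count("\n", 0, start) + 1  # 1-indexed line number
    return f"{section}, line {line}" if section else f"line {line}"


note = "HPI: cough for 3 days.\nMedications:\nalbuterol PRN\n"  # made-up text
print(locate(note, "albuterol PRN"))  # → Medications, line 3
```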

If the note is too long to process reliably in one pass, say so in the output `flags` and work through it section by section. **Never** silently process only part of it.
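
A minimal sketch of section-by-section processing that cannot skip text silently. It assumes line-initial headers ending in a colon and an `extract` callable that raises `ValueError` on failure; `split_sections`, `process_by_section`, and the flag wording are hypothetical.

```python
import re

# Assumption: headers start a line and end with a colon.
HEADER = re.compile(r"^(HPI|PMH|Medications|Assessment/Plan):", re.MULTILINE)


def split_sections(note):
    """Cut at each header; the chunks concatenate back to the full note."""
    starts = [0] + [m.start() for m in HEADER.finditer(note) if m.start() > 0]
    ends = starts[1:] + [len(note)]
    return [note[s:e] for s, e in zip(starts, ends)]


def process_by_section(note, extract):
    """Hypothetical driver: every chunk is either extracted or flagged."""
    chunks = split_sections(note)
    entries = []
    flags = ["long note: processed section by section"]
    for i, chunk in enumerate(chunks, start=1):
        try:
            entries.extend(extract(chunk))
        except ValueError as exc:  # assumed failure signal from extract
            flags.append(f"section {i} of {len(chunks)} not processed: {exc}")
    return entries, flags
```

Starting the first chunk at offset 0 keeps any text that precedes the first header, so nothing falls outside a chunk.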

## For each schema variable

1. **Find candidate spans.** Scan for text that answers this variable. There may be zero, one, or several.

2. **If zero candidates** → emit:
   ```json
   {"name": "...", "value": null, "null_reason": "not_mentioned"}
   ```

3. **If the span is present but unreadable / redacted / ambiguous** → emit:
   ```json
   {"name": "...", "value": null, "span": "<the unclear text>", "null_reason": "mentioned_unclear"}
   ```

4. **If one or more clear candidates** → emit these fields for the best one (or for each, if `multivalued`):
   - `value`: what the note states (number parsed, date at its stated precision, string trimmed). Do **not** add precision or convert units.
   - `span`: the **verbatim** source text, with enough context to be unambiguous (typically the containing phrase or sentence).
   - `location`: section header and/or approximate line.
   - `presence` / `temporality` / `experiencer`: when the schema marks the field `finding: true`, assign these per `references/assertion-classes.md`, setting only the axes where the note departs from the default. Otherwise omit them.
   - `unit`: for numeric values, the unit as written in the note (or `null` if the note does not state one).

5. **If multiple conflicting candidates** (e.g., two different FEV1 values) — emit the one the schema `description` selects (e.g., "post-bronchodilator"). If the description doesn't disambiguate, emit the most recent / most specific and add a `flag` noting the conflict with both spans.
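
The branching in steps 2 to 5 can be sketched as follows, assuming candidate spans have already been found. The helper `build_entries` and the candidate keys `clear`, `matches_description`, and `recency` are hypothetical, as are the sample values. The sketch breaks ties on recency only and leaves out the assertion axes.

```python
def build_entries(var, candidates):
    """Hypothetical helper: return (entries, flags) for one schema variable."""
    name = var["name"]
    if not candidates:  # step 2
        return [{"name": name, "value": None, "null_reason": "not_mentioned"}], []

    clear = [c for c in candidates if c["clear"]]  # "clear" is an assumed key
    if not clear:  # step 3
        entry = {"name": name, "value": None, "span": candidates[0]["span"],
                 "null_reason": "mentioned_unclear"}
        return [entry], []

    flags = []
    if var.get("multivalued"):  # step 4: keep every clear candidate
        chosen = clear
    else:
        # Step 5: prefer candidates the description selects, if there are any.
        pool = [c for c in clear if c.get("matches_description")] or clear
        if len({c["value"] for c in pool}) > 1:
            spans = " | ".join(c["span"] for c in pool)
            flags.append(f"{name}: conflicting values: {spans}")
        # Assumed key: a larger "recency" means more recent.
        chosen = [max(pool, key=lambda c: c["recency"])]

    keys = ("value", "span", "location", "unit")
    entries = [{"name": name, **{k: c[k] for k in keys if k in c}} for c in chosen]
    return entries, flags


candidates = [  # made-up values
    {"clear": True, "value": 62, "span": "FEV1 62%", "unit": "%", "recency": 1},
    {"clear": True, "value": 68, "span": "FEV1 68%", "unit": "%", "recency": 2},
]
entries, flags = build_entries({"name": "fev1"}, candidates)
print(entries[0]["value"], flags)
# → 68 ['fev1: conflicting values: FEV1 62% | FEV1 68%']
```

The conflict flag is raised only when the description leaves more than one distinct value in play; a description that selects a single value resolves the conflict without a flag.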

## Default numeric plausibility ranges

Use these when the schema omits `range`. They are sanity bounds, not normal ranges: a value outside them is almost certainly a unit or transcription error and should be flagged, not dropped.

| measure | unit | range |
|---|---|---|
| heart rate | bpm | [20, 300] |
| systolic BP | mmHg | [40, 300] |
| diastolic BP | mmHg | [20, 200] |
| temperature | °C | [30, 45] |
| temperature | °F | [86, 113] |
| SpO2 | % | [40, 100] |
| FEV1 % predicted | % | [5, 150] |
| FVC % predicted | % | [5, 150] |
| DLCO % predicted | % | [5, 150] |
| eGFR | mL/min/1.73m² | [1, 200] |
| HbA1c | % | [3, 20] |
| age | years | [0, 130] |
| weight | kg | [0.3, 700] |
| height | cm | [20, 275] |
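
A minimal sketch of applying the table, assuming the bounds are inclusive and a schema `range` takes precedence over the default. Only four rows are copied in; `DEFAULT_RANGES`, `range_flag`, and the flag wording are hypothetical.

```python
# Subset of the table, keyed by (measure, unit) because bounds depend on the unit.
DEFAULT_RANGES = {
    ("heart rate", "bpm"): (20, 300),
    ("temperature", "°C"): (30, 45),
    ("temperature", "°F"): (86, 113),
    ("SpO2", "%"): (40, 100),
}


def range_flag(measure, value, unit, schema_range=None):
    """Hypothetical helper: return flag text, or None. Never alters the value."""
    bounds = schema_range or DEFAULT_RANGES.get((measure, unit))
    if bounds is None:
        return None  # no known bounds, so nothing to check
    low, high = bounds
    if low <= value <= high:  # assumption: bounds are inclusive
        return None
    return f"{measure}: {value} {unit} outside [{low}, {high}]"


print(range_flag("temperature", 98.6, "°F"))  # → None
print(range_flag("temperature", 98.6, "°C"))
# → temperature: 98.6 °C outside [30, 45]
```

The second call shows the typical unit error: 98.6 is plausible in °F but not in °C. The value and unit stay as written, and only a flag is added.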

## Write the extraction

Return the record per the output shape in `rules.md`.

Proceed to Step 3 (code validation) for every field with `type: code`.
