# Step 4 — Review output

Goal: present the extraction in a form a clinical reviewer can verify line by line in seconds, then hand off the structured JSON.

## Render the review table

One row per schema variable, in schema order:

| variable | value | assertion | span | status |
|---|---|---|---|---|
| fev1_percent_predicted | 47 % | — | "FEV1 47% of predicted" | ✓ |
| home_o2 | true | present | "on 2L home O2" | ✓ |
| dlco_percent_predicted | *(null)* | — | — | not mentioned |
| primary_dx_icd10 | J44.1 | — | "COPD with acute exacerbation" | ✓ validated |
| smoking_status | *(null)* | — | "tob: [REDACTED]" | redacted |

Status column legend:

- `✓`: populated.
- `✓ validated`: code confirmed via MCP.
- `⚠ range`: numeric value out of bounds.
- `⚠ unvalidated`: code-typed value, but MCP was unavailable or returned no match.
- `not mentioned` / `unclear` / `redacted`: the reason a value is null.
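
A minimal sketch of how the legend could map to a status and a table row. The `name`, `value`, `span` and `null_reason` attributes and the `null_reason` values match the skill's extraction records. The `Field` class, its other attributes, both helper functions, and the order in which the checks run are for illustration only.

```python
from dataclasses import dataclass
from typing import Optional

# null_reason value -> status label; the legend has no label for out_of_scope
NULL_LABELS = {
    "not_mentioned": "not mentioned",
    "mentioned_unclear": "unclear",
    "redacted": "redacted",
    "out_of_scope": "out_of_scope",
}
EMPTY = "\u2014"  # dash the table uses for an empty cell


@dataclass
class Field:
    """Illustrative shape for one row of the review table."""
    name: str
    value: Optional[str] = None        # display value, None when null
    assertion: Optional[str] = None
    span: Optional[str] = None         # verbatim quote from the note
    null_reason: Optional[str] = None  # required when value is None
    is_code: bool = False              # code-typed variable, e.g. ICD-10
    code_validated: bool = False       # confirmed via MCP
    out_of_range: bool = False


def status(f: Field) -> str:
    """Pick the legend entry for one field (check order is illustrative)."""
    if f.value is None:
        if f.null_reason not in NULL_LABELS:
            raise ValueError(f"{f.name}: null value needs a reason")
        return NULL_LABELS[f.null_reason]
    if f.out_of_range:
        return "⚠ range"
    if f.is_code:
        return "✓ validated" if f.code_validated else "⚠ unvalidated"
    return "✓"


def render_row(f: Field) -> str:
    """Render one markdown table row in the column order of the review table."""
    cells = [
        f.name,
        "*(null)*" if f.value is None else f.value,
        f.assertion or EMPTY,
        f'"{f.span}"' if f.span else EMPTY,
        status(f),
    ]
    # Escape pipes and flatten newlines so a quoted span cannot break the table.
    safe = [c.replace("|", "\\|").replace("\n", " ") for c in cells]
    return "| " + " | ".join(safe) + " |"


print(render_row(Field("home_o2", "true", "present", "on 2L home O2")))
```

Raising on a null with no reason keeps a blank status cell from reaching the reviewer.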

## Below the table

- **Completeness:** a one-line count, e.g. "12 requested · 9 populated · 3 null (2 not mentioned, 1 redacted)".
- **Flags:** a bullet list of range violations, unvalidated codes, conflicts, and the long-note caveat.
- **Files:** offer to write `records.json` and this review to `~/.claude/data/healthcare/clinical-note-extract/<run-id>/` or a path of the user's choosing.
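
The completeness line and the file hand-off can be sketched as follows. The record keys (`value`, `null_reason`) and the `null_reason` values come from the skill's extraction step, and both function names are the example's own; `records.json` and the default directory come from the **Files** bullet.

```python
import json
from collections import Counter
from pathlib import Path
from typing import Optional

DEFAULT_BASE = Path("~/.claude/data/healthcare/clinical-note-extract")
# null_reason value -> label; the legend has no label for out_of_scope
REASON_LABELS = {
    "not_mentioned": "not mentioned",
    "mentioned_unclear": "unclear",
    "redacted": "redacted",
    "out_of_scope": "out_of_scope",
}


def completeness(records: list) -> str:
    """Hypothetical helper: build the one-line completeness count."""
    # Record keys: "value" and "null_reason". Test with `is None` so that
    # False and 0 still count as populated.
    nulls = Counter(r["null_reason"] for r in records if r["value"] is None)
    n_null = sum(nulls.values())
    line = (f"{len(records)} requested · "
            f"{len(records) - n_null} populated · {n_null} null")
    parts = [f"{nulls[k]} {label}" for k, label in REASON_LABELS.items() if nulls[k]]
    return f"{line} ({', '.join(parts)})" if parts else line


def write_outputs(records: list, review_md: str, review_name: str, run_id: str,
                  out_dir: Optional[Path] = None) -> Path:
    """Hypothetical helper: call only after the user accepts the offer."""
    # A user-chosen directory overrides the default per-run location.
    target = (out_dir or DEFAULT_BASE / run_id).expanduser()
    target.mkdir(parents=True, exist_ok=True)
    (target / "records.json").write_text(
        json.dumps(records, indent=2, ensure_ascii=False), encoding="utf-8")
    # The caller picks the filename for the review.
    (target / review_name).write_text(review_md, encoding="utf-8")
    return target
```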

## What the reviewer does with this

The span column lets a reviewer accept or reject each row without re-reading the note. If you are running inside a pipeline that captures accept/reject decisions, preserve them: they are the gold labels for evaluating and improving this skill.
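
One possible way to preserve those decisions is an append-only JSON Lines log, which also makes a per-variable accept rate easy to compute. The log format, entry keys, function names, and the choice of accept rate as a metric are all assumptions; a real pipeline will likely have its own store.

```python
import json
from collections import defaultdict
from pathlib import Path


def record_decision(log: Path, run_id: str, variable: str,
                    value, span, accepted: bool) -> None:
    """Hypothetical helper: append one reviewer decision as a JSON line."""
    # Assumed keys. Keeping value and span ties the label to what was judged.
    entry = {"run_id": run_id, "variable": variable, "value": value,
             "span": span, "accepted": accepted}
    with log.open("a", encoding="utf-8") as fh:
        fh.write(json.dumps(entry, ensure_ascii=False) + "\n")


def accept_rate(log: Path) -> dict:
    """Hypothetical helper: fraction of accepted rows per variable."""
    counts = defaultdict(lambda: [0, 0])  # variable -> [accepted, total]
    with log.open(encoding="utf-8") as fh:
        for line in fh:
            entry = json.loads(line)
            counts[entry["variable"]][0] += int(entry["accepted"])
            counts[entry["variable"]][1] += 1
    return {var: ok / total for var, (ok, total) in counts.items()}
```

Appending rather than overwriting keeps labels from earlier runs intact.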
