# Assertion classification

A clinical finding's relationship to the patient is captured on **three independent axes**, not one label. Set only the axes the note moves off default; omit the rest.

| axis | values | default | what moves it |
|---|---|---|---|
| `presence` | `present` · `absent` · `possible` | `present` | negation ("denies", "no evidence of", "afebrile") → `absent`. Hedging ("possible", "cannot exclude", "?", "borderline") → `possible`. |
| `temporality` | `current` · `historical` · `hypothetical` | `current` | past/resolved ("history of", "prior", "s/p") → `historical`. Conditional, anticipated, monitored-for, prophylaxis-for, rule-out → `hypothetical`. |
| `experiencer` | `patient` · `family_member` · `other` | `patient` | finding asserted of a relative → `family_member`. Asserted of donor, fetus, or other non-patient → `other`. |
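A minimal sketch of the "omit defaults" convention, assuming an assertion is stored as a plain dict keyed by axis name. The axis names, values, and defaults come from the table; the dict layout and the `expand` / `compact` helpers are hypothetical.

```python
# Allowed values per axis; the first entry is that axis's default.
AXES = {
    "presence": ("present", "absent", "possible"),
    "temporality": ("current", "historical", "hypothetical"),
    "experiencer": ("patient", "family_member", "other"),
}


def expand(assertion):
    """Hypothetical helper: validate, then fill omitted axes with defaults."""
    for axis, value in assertion.items():
        # An unknown axis yields an empty tuple, so it is rejected too.
        if value not in AXES.get(axis, ()):
            raise ValueError(f"invalid {axis}={value!r}")
    return {axis: assertion.get(axis, values[0]) for axis, values in AXES.items()}


def compact(assertion):
    """Hypothetical helper: keep only the axes that differ from their default."""
    return {
        axis: value
        for axis, value in expand(assertion).items()
        if value != AXES[axis][0]
    }
```

Under this layout, a present, current finding in the patient compacts to `{}`, and a negated one compacts to `{"presence": "absent"}`.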

The axes are independent: "mother denied prior MI" is `{presence: absent, temporality: historical, experiencer: family_member}`. No axis takes precedence over another, so setting one never discards the information in the other two.
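A toy sketch of what independence means in practice: each axis is scanned on its own and never reads another axis's result. This is plain keyword matching over a single-finding span, not ConText (no scope or termination rules); the regex cue lists and the `classify` name are illustrative assumptions.

```python
import re

# Illustrative, incomplete cue lists (assumption): axis -> [(value, pattern)].
CUES = {
    "presence": [
        ("absent", r"\b(denie[sd]|no evidence of)\b"),
        ("possible", r"\b(possible|cannot exclude|borderline)\b"),
    ],
    "temporality": [
        ("historical", r"\b(history of|prior|s/p)\b"),
        ("hypothetical", r"\b(monitor for|rule out|prophylaxis)\b"),
    ],
    "experiencer": [
        ("family_member", r"\b(mother|father)\b"),
        ("other", r"\b(donor|fetus)\b"),
    ],
}


def classify(span):
    """Hypothetical helper: return only the axes a cue moves off default."""
    result = {}
    for axis, rules in CUES.items():
        for value, pattern in rules:
            if re.search(pattern, span, re.IGNORECASE):
                result[axis] = value
                break  # first match wins within an axis, never across axes
    return result


print(classify("mother denied prior MI"))
# {'presence': 'absent', 'temporality': 'historical', 'experiencer': 'family_member'}
```

Keywords alone are not enough: on "No family history of early CAD." this sketch fires on "history of" and wrongly sets `historical`, while missing both the negation and the family experiencer.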

## Examples

| note text | presence | temporality | experiencer |
|---|---|---|---|
| "Patient reports nausea." | present | current | patient |
| "Denies chest pain." | **absent** | current | patient |
| "Possible pneumonia." | **possible** | current | patient |
| "History of DVT in 2018." | present | **historical** | patient |
| "Monitor for GI bleed." / "Rule out PE." / "for DVT prophylaxis" | present | **hypothetical** | patient |
| "Mother with breast cancer." | present | current | **family_member** |
| "No family history of early CAD." | **absent** | current | **family_member** |
| "Father may have had Huntington's." | **possible** | **historical** | **family_member** |

## Projection to i2b2 2010

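For benchmark scoring against the i2b2/n2c2 2010 assertion task, project the three axes deterministically onto its flat 6-class label. Unlike the axes themselves, the projection is ordered; the first matching rule wins: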

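```python
def to_i2b2(presence="present", temporality="current", experiencer="patient"):
    """Project the axes onto one i2b2 2010 label (function name is illustrative)."""
    if experiencer != "patient":
        return "associated_with_someone_else"
    if temporality == "hypothetical":
        return "hypothetical"
    if presence in ("absent", "possible"):  # same label names in i2b2
        return presence
    return "present"
```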

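(`historical` has no i2b2 class, so the other two axes decide the label: `associated_with_someone_else` for a non-patient experiencer, otherwise `present`/`absent`/`possible`. The sixth i2b2 class, `conditional`, is never emitted, because conditional phrasing is folded into `temporality: hypothetical`.)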
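To see how much the projection discards, this sketch enumerates all 3 × 3 × 3 = 27 axis combinations and counts how many land on each label. It restates the rules above so it runs on its own; the `project` name is an assumption.

```python
from collections import Counter
from itertools import product


def project(presence, temporality, experiencer):
    """Hypothetical helper restating the ordered projection rules."""
    if experiencer != "patient":
        return "associated_with_someone_else"
    if temporality == "hypothetical":
        return "hypothetical"
    return presence  # present / absent / possible keep their names


# One count per (presence, temporality, experiencer) combination.
counts = Counter(
    project(*combo)
    for combo in product(
        ("present", "absent", "possible"),
        ("current", "historical", "hypothetical"),
        ("patient", "family_member", "other"),
    )
)
print(sorted(counts.items()))
```

Of the 27 combinations, 18 collapse to `associated_with_someone_else`, 3 to `hypothetical`, and 2 each to `present`, `absent`, and `possible`. The mapping cannot be inverted, so it is safer to store the axes and project only at scoring time.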

## Provenance

This is the ConText orthogonal-axes model (Harkema, Dowling, Thornblade, Chapman. *J Biomed Inform.* 2009;42(5):839-51) as operationalized in the ShARe/SHARPn schema (Mowery et al., CLEF 2014; Elhadad et al., SemEval-2015 Task 14), with deterministic projection to the i2b2 2010 assertion classes (Uzuner, South, Shen, DuVall. *JAMIA.* 2011;18(5):552-6) for benchmark compatibility. It is the output shape used by cTAKES, MedSpaCy, Amazon Comprehend Medical, and Google Healthcare NLP, and maps directly to SNOMED CT situation-with-explicit-context attributes (408729009 finding context / 408731000 temporal context / 408732007 subject relationship context).
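A minimal sketch of the axis-to-attribute correspondence, assuming the three SNOMED CT attributes pair with the axes in the order listed. The values stay as this schema's strings: resolving them to SNOMED CT value concepts is not covered here and would need a terminology lookup. `to_snomed_attributes` is a hypothetical name.

```python
# axis -> (SNOMED CT attribute ID, default value); the pairing is an assumption.
SNOMED_CONTEXT = {
    "presence": ("408729009", "present"),     # finding context
    "temporality": ("408731000", "current"),  # temporal context
    "experiencer": ("408732007", "patient"),  # subject relationship context
}


def to_snomed_attributes(assertion):
    """Hypothetical helper: re-key a sparse assertion by attribute ID."""
    return {
        attribute_id: assertion.get(axis, default)
        for axis, (attribute_id, default) in SNOMED_CONTEXT.items()
    }
```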
