# Clinical Trial Protocol Skill

Generate clinical trial protocols for medical devices or drugs (Phase 2 or 3) using a modular, waypoint-based architecture with interactive sample size calculation and research-driven recommendations.

## Overview

This Claude Code skill generates comprehensive clinical trial protocols based on NIH/FDA guidelines and research on similar trials. It supports both medical devices (IDE pathway) and drugs (IND pathway), using the regulatory terminology appropriate to each.

**Target Users:** Clinical researchers, regulatory affairs professionals, protocol writers

**Key Features:**

- Device & Drug Support - Handles both medical devices (IDE) and drugs (IND)
- Token-Efficient - Drafts the protocol in modular steps to stay within output limits
- Resume from Any Step - Interrupted workflows can continue without starting over
- Sample Size Calculation - Interactive statistical power analysis
- Research-Driven - Draws on ClinicalTrials.gov records and FDA guidance documents
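
To show the kind of arithmetic behind the sample size feature, here is a minimal sketch, assuming a two-arm, 1:1, two-sided superiority design and the standard normal-approximation formulas. The function names, the default `alpha`/`power` values, and the example rates are illustrative assumptions, not the skill's own calculator.

```python
import math
from statistics import NormalDist


def z_scores(alpha, power):
    """Return the two-sided critical value and the power quantile."""
    z = NormalDist().inv_cdf  # standard normal quantile function
    return z(1 - alpha / 2), z(power)


def n_per_arm_binary(p_control, p_treat, alpha=0.05, power=0.80):
    """Hypothetical helper: per-arm n for comparing two proportions."""
    z_a, z_b = z_scores(alpha, power)
    p_bar = (p_control + p_treat) / 2  # pooled rate under the null (1:1 arms)
    null_sd = math.sqrt(2 * p_bar * (1 - p_bar))
    alt_sd = math.sqrt(p_control * (1 - p_control) + p_treat * (1 - p_treat))
    return math.ceil((z_a * null_sd + z_b * alt_sd) ** 2 / (p_treat - p_control) ** 2)


def n_per_arm_continuous(delta, sd, alpha=0.05, power=0.80):
    """Hypothetical helper: per-arm n for a mean difference with a common SD."""
    z_a, z_b = z_scores(alpha, power)
    return math.ceil(2 * ((z_a + z_b) * sd / delta) ** 2)


def inflate_for_dropout(n, dropout):
    """Enroll enough participants that n are expected to complete."""
    return math.ceil(n / (1 - dropout))


# Assumed example inputs: 60% vs 75% response rate, 10% dropout
n_binary = n_per_arm_binary(0.60, 0.75)
print(n_binary, inflate_for_dropout(n_binary, 0.10))  # 152 169
print(n_per_arm_continuous(delta=5, sd=10))  # 63
```

The standard library's `NormalDist` keeps the sketch dependency-free; `scipy.stats.norm.ppf` computes the same quantiles.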

## Disclaimers

> **PRELIMINARY PROTOCOL ONLY:** This tool generates preliminary clinical study protocols based on NIH/FDA guidelines and similar trials. Its output does NOT constitute an official FDA or IRB determination or approval.
>
> **NOT MEDICAL/LEGAL/REGULATORY ADVICE:** Generated protocols do not substitute for professional biostatistician review, FDA Pre-Submission meetings, or legal review.
>
> **PROFESSIONAL CONSULTATION REQUIRED:** Clinical trial protocols are complex, high-stakes documents requiring expertise across multiple disciplines. Professional consultation with clinical trial experts, biostatisticians, and regulatory affairs specialists is essential.

**REQUIRED before proceeding with a clinical study:**

- Biostatistician review and sample size validation
- FDA Pre-Submission meeting (Q-Submission for devices, Pre-IND for drugs)
- IRB review and approval
- Clinical expert and regulatory consultant engagement
- Legal review of protocol and informed consent

## Workflow Steps

| Step | Name | Description | Output |
| ---- | ---- | ----------- | ------ |
| 0 | Initialize | Collect intervention info (device/drug, indication) | `intervention_metadata.json` |
| 1 | Research | Search ClinicalTrials.gov, find FDA guidance | `01_clinical_research_summary.json` |
| 2 | Foundation | Sections 1-6: Summary, Objectives, Design, Population | `02_protocol_foundation.md` |
| 3 | Intervention | Sections 7-8: Administration, Dose Modifications | `03_protocol_intervention.md` |
| 4 | Operations | Sections 9-12: Assessments, Statistics, Regulatory | `04_protocol_operations.md` |
| 5 | Concatenate | Combine all sections into final protocol | `protocol_complete.md` |
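
Because each step writes its own output file, finding the first missing output and the final concatenation can be sketched as file checks. The file names come from the table; the skill stores all outputs in the `waypoints/` directory, and step 5 joins the outputs of steps 2-4 in order. `next_step` and `concatenate` are hypothetical helpers, not the skill's API.

```python
import tempfile
from pathlib import Path
from typing import Optional

# List index = step number, as in the workflow table
STEP_OUTPUTS = [
    "intervention_metadata.json",
    "01_clinical_research_summary.json",
    "02_protocol_foundation.md",
    "03_protocol_intervention.md",
    "04_protocol_operations.md",
    "protocol_complete.md",
]


def next_step(run_dir: Path) -> Optional[int]:
    """Hypothetical helper: first step with no output file, or None if all exist."""
    for step, name in enumerate(STEP_OUTPUTS):
        if not (run_dir / name).is_file():
            return step
    return None


def concatenate(run_dir: Path) -> Path:
    """Hypothetical step 5: join the outputs of steps 2-4 (Sections 1-12)."""
    parts = [
        (run_dir / name).read_text(encoding="utf-8").strip()
        for name in STEP_OUTPUTS[2:5]
    ]
    final = run_dir / STEP_OUTPUTS[5]
    final.write_text("\n\n".join(parts) + "\n", encoding="utf-8")
    return final


# Simulate a directory that holds only the outputs of steps 0 and 1
with tempfile.TemporaryDirectory() as tmp:
    for name in STEP_OUTPUTS[:2]:
        (Path(tmp) / name).write_text("{}", encoding="utf-8")
    first_missing = next_step(Path(tmp))
    print(first_missing)  # 2
```

An existence check does not detect a half-written file, so it does not show that a step finished. The skill itself marks steps complete in `waypoints/intervention_metadata.json`.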

## Requirements

- **Python Dependencies** - `scipy`, `numpy` for sample size calculations
- **ClinicalTrials.gov MCP Server** - For searching similar trials
- **WebSearch** - For finding FDA guidance documents
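
One way to confirm the Python dependencies are present before starting is the short check sketched here. `missing_packages` is a hypothetical helper rather than part of the skill, and it covers only the Python packages, not the MCP server or WebSearch.

```python
from importlib.util import find_spec

REQUIRED = ["scipy", "numpy"]


def missing_packages(names):
    """Hypothetical helper: top-level packages this interpreter cannot find."""
    # find_spec locates a top-level package without importing it
    return [name for name in names if find_spec(name) is None]


missing = missing_packages(REQUIRED)
if missing:
    print("Install with: python -m pip install " + " ".join(missing))
else:
    print("Python dependencies found")
```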

## Getting Started

See [SKILL.md](SKILL.md) for complete installation and usage instructions.
