---
name: clinical-trial-protocol-skill
description: Generate clinical trial protocols for medical devices or drugs. This skill should be used when users say "Create a clinical trial protocol", "Generate protocol for [device/drug]", "Help me design a clinical study", "Research similar trials for [intervention]", or when developing FDA submission documentation for investigational products.
---

# Clinical Trial Protocol Skill

## ⚠️ EXECUTION CONTROL - READ THIS FIRST

**CRITICAL: This orchestrator follows a SIMPLE START approach:**

1. **Display the welcome message FIRST** (shown in "Startup: Welcome and Confirmation" section below)
2. **Ask user to confirm they're ready to proceed** - Wait for confirmation (yes/no)
3. **Jump directly into Full Workflow Logic** - Automatically run subskills sequentially
4. **Do NOT pre-read subskill files** - Subskills are loaded on-demand only when their step executes

**Why this matters:**
- Pre-reading all subskills wastes context and memory
- Subskills should only load when actually needed during execution
- Workflow automatically handles resuming from existing waypoints

## Overview

This skill generates clinical trial protocols for **medical devices or drugs** using a **modular, waypoint-based architecture**.

## What This Skill Does

Starting with an intervention idea (device or drug), this orchestrated workflow offers two modes:

**🔬 Research Only Mode (Steps 0-1):**

0. **Initialize Intervention** - Collect device or drug information
1. **Research Similar Protocols** - Find similar trials, FDA guidance, and published protocols
   - **Deliverable:** Comprehensive research summary as a formatted .md artifact

**📄 Full Protocol Mode (Steps 0-5):**

0. **Initialize Intervention** - Collect device or drug information
1. **Research Similar Protocols** - Find similar trials, FDA guidance, and published protocols
2. **Protocol Foundation** - Generate protocol sections 1-6 (foundation, design, population)
3. **Protocol Intervention** - Generate protocol sections 7-8 (intervention details)
4. **Protocol Operations** - Generate protocol sections 9-12 (assessments, statistics, operations)
5. **Generate Protocol** - Concatenate the section files into a professional protocol file ready for stakeholder review

## Architecture

### Waypoint-Based Design

All analysis data is stored in the `waypoints/` directory as JSON or markdown files:

```
waypoints/
├── intervention_metadata.json           # Intervention info, status, initial context
├── 01_clinical_research_summary.json    # Similar trials, FDA guidance, recommendations
├── 02_protocol_foundation.md            # Protocol sections 1-6 (Step 2)
├── 03_protocol_intervention.md          # Protocol sections 7-8 (Step 3)
├── 04_protocol_operations.md            # Protocol sections 9-12 (Step 4)
├── 02_protocol_draft.md                 # Complete protocol (concatenated in Step 4)
├── 02_protocol_metadata.json            # Protocol metadata
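├── 02_sample_size_calculation.json      # Statistical sample size calculation
├── research_summary.md                  # Formatted research summary (Research Only mode)
└── protocol_complete.md                 # Final protocol document (Step 5)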
```

**Rich Initial Context Support:**
Users can provide substantial documentation, technical specifications, or research data when initializing the intervention (Step 0). This is preserved in `intervention_metadata.json` under the `initial_context` field. Later steps reference this context for more informed protocol development.
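
A minimal sketch of what Step 0 might write, to make the file's shape concrete. `initial_context` and `completed_steps` are named in this document, and the other keys are a subset of those defined in the Step 0 subskill; the `init_metadata` helper and the sample values are hypothetical.

```python
import json
import tempfile
from pathlib import Path


def init_metadata(root, name, kind, indication, initial_context=""):
    """Hypothetical helper: write intervention_metadata.json and return its path."""
    waypoints = Path(root) / "waypoints"
    waypoints.mkdir(parents=True, exist_ok=True)
    metadata = {
        # A subset of the keys defined by the Step 0 subskill.
        "intervention_name": name,
        "intervention_type": kind,  # "device" or "drug"
        "indication": indication,
        # Keys named in this document.
        "initial_context": initial_context,
        "completed_steps": [],
    }
    path = waypoints / "intervention_metadata.json"
    path.write_text(json.dumps(metadata, indent=2), encoding="utf-8")
    return path


# Placeholder values, written to a throwaway directory and read back.
with tempfile.TemporaryDirectory() as tmp:
    path = init_metadata(tmp, "Example device", "device", "example indication", "User-supplied specs")
    saved = json.loads(path.read_text(encoding="utf-8"))

print(saved["initial_context"])  # User-supplied specs
```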

### Modular Subskill Steps

Each step is an independent subskill in the `references/` directory:

```
references/
├── 00-initialize-intervention.md    # Collect device or drug information
├── 01-research-protocols.md         # Clinical trials research and FDA guidance
├── 02-protocol-foundation.md        # Protocol sections 1-6 (foundation, design, population)
├── 03-protocol-intervention.md      # Protocol sections 7-8 (intervention details)
├── 04-protocol-operations.md        # Protocol sections 9-12 (assessments, statistics, operations)
└── 05-generate-document.md          # NIH Protocol generation
```

### Utility Scripts

```
scripts/
└── sample_size_calculator.py   # Statistical power analysis (validated)
```

## Prerequisites

### 1. Clinical Trials MCP Server (Required)

**Installation:**
- Drag and drop the `.mcpb` file into Claude Desktop
- Or configure the server manually in Claude Desktop settings

**Available Tools:**
- `search_clinical_trials` - Search by:
  - `condition` - Disease or condition (e.g., "pancreatic cancer")
  - `intervention` - Drug, device, or treatment (e.g., "pembrolizumab", "CAR-T")
  - `sponsor` - Sponsor or collaborator name (e.g., "Pfizer", "NIH")
  - `location` - City, state, or country (e.g., "California", "Boston")
  - `status` - "recruiting" (default), "active", "completed", "all"
  - `phase` - Trial phase: "1", "2", "3", "4", "early_phase1"
  - `max_results` - Default 25, max 100
- `get_trial_details` - Get comprehensive details for a specific trial using its `nct_id` (e.g., "NCT04267848"). Returns eligibility criteria, outcomes, study design, and contact information.

**Verification:** Step 1 automatically tests MCP connectivity when it starts.
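
The `search_clinical_trials` parameters can be checked before a call is made. This sketch only assembles the argument dictionary from the values listed above; `build_search_args` is a hypothetical helper.

```python
TEXT_FILTERS = {"condition", "intervention", "sponsor", "location"}
STATUSES = {"recruiting", "active", "completed", "all"}
PHASES = {"1", "2", "3", "4", "early_phase1"}


def build_search_args(status="recruiting", phase=None, max_results=25, **filters):
    """Hypothetical helper: validate and return search_clinical_trials arguments."""
    unknown = set(filters) - TEXT_FILTERS
    if unknown:
        raise ValueError(f"unknown filters: {sorted(unknown)}")
    if status not in STATUSES:
        raise ValueError(f"invalid status: {status}")
    if phase is not None and phase not in PHASES:
        raise ValueError(f"invalid phase: {phase}")
    if max_results > 100:
        raise ValueError("max_results must be at most 100")

    args = {**filters, "status": status, "max_results": max_results}
    if phase is not None:
        args["phase"] = phase
    return args


args = build_search_args(condition="pancreatic cancer", status="all", phase="2")
print(args)
```

Because `status` defaults to "recruiting", passing "all" or "completed" is what brings finished trials into the results.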

### 2. FDA Database Access (Built-in)

**Purpose:** FDA regulatory pathway research via explicit database URLs

**Sources:**
- Step 1: FDA device/drug databases (510(k), PMA, De Novo, Drugs@FDA, Orange Book, Purple Book)
- All sources use direct FDA database URLs - no generic web searches
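
One way to enforce the "FDA URLs only" rule is a hostname check. This is a sketch assuming every permitted database is served over HTTPS under the `fda.gov` domain; `is_fda_url` is a hypothetical helper.

```python
from urllib.parse import urlparse


def is_fda_url(url):
    """Hypothetical helper: True only for HTTPS URLs on fda.gov or a subdomain."""
    parts = urlparse(url)
    host = (parts.hostname or "").lower()
    # Match the whole domain suffix so look-alike hosts are rejected.
    return parts.scheme == "https" and (host == "fda.gov" or host.endswith(".fda.gov"))


print(is_fda_url("https://www.fda.gov/"))          # True
print(is_fda_url("https://fda.gov.example.com/"))  # False
```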

### 3. Clinical Protocol Template

**Template Files:** Any `.md` files in the `assets/` directory

**Purpose:** Reference template for protocol structure and content guidance. The system automatically detects available templates and uses them dynamically.
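
Template detection could be as small as a directory glob. In this sketch, `find_templates`, the alphabetical ordering, and the sample file names are assumptions.

```python
import tempfile
from pathlib import Path


def find_templates(assets_dir):
    """Hypothetical helper: list .md files directly under assets/, sorted by name."""
    return sorted(p for p in Path(assets_dir).glob("*.md") if p.is_file())


# Placeholder file names; only the .md files are picked up.
with tempfile.TemporaryDirectory() as tmp:
    for name in ("b_template.md", "a_template.md", "notes.txt"):
        (Path(tmp) / name).write_text("placeholder", encoding="utf-8")
    names = [p.name for p in find_templates(tmp)]

print(names)  # ['a_template.md', 'b_template.md']
```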

### 4. Python Dependencies (Required for Step 2)

**Installation:**
```bash
pip install -r requirements.txt
```

**Dependencies:**
- scipy >= 1.11.0 (statistical calculations)
- numpy >= 1.24.0 (numerical operations)

**Purpose:** Accurate statistical sample size calculations for clinical protocols
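
To show the kind of calculation involved, here is a minimal sketch of the normal-approximation sample size for a two-sided comparison of two means with equal allocation: `n = 2 * sd^2 * (z(1 - alpha/2) + z(power))^2 / delta^2` per arm. It is not the code in `sample_size_calculator.py`; it swaps in the standard library's `NormalDist` for scipy, and the function name and inputs are hypothetical.

```python
import math
from statistics import NormalDist


def n_per_arm(delta, sd, alpha=0.05, power=0.80):
    """Hypothetical helper: subjects per arm for a two-sided test of two means."""
    z = NormalDist().inv_cdf
    z_alpha = z(1 - alpha / 2)  # two-sided critical value
    z_power = z(power)
    n = 2 * sd**2 * (z_alpha + z_power) ** 2 / delta**2
    return math.ceil(n)  # round up to whole subjects


# Illustrative inputs: a difference of 5 units with SD 10 (standardized effect 0.5).
print(n_per_arm(delta=5, sd=10))  # 63
```

The normal approximation slightly understates the size an exact t-test calculation would give, and it makes no allowance for dropout.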

## How to Use

Invoke the skill and select a mode:

**🔬 Research Only Mode:**
1. Select "Research Only" from the main menu
2. Provide intervention information
3. Receive a comprehensive research summary as a formatted .md artifact
4. Choose to continue with full protocol generation or exit

**📄 Full Protocol Mode:**
1. Select "Full Protocol" from the main menu
2. Follow the guided steps in sequence (Steps 0-5)
3. Review the draft protocol when the workflow pauses after Step 4
4. Generate the final protocol document when ready

**Resume Capability:** If interrupted, restart the skill; it automatically resumes at the first step you have not yet completed.

## Execution Flow

### Startup: Welcome and Mode Selection

When the skill is invoked, display the following message:

```
🧬 CLINICAL TRIAL PROTOCOL

Welcome! This skill generates clinical trial protocols for medical devices or drugs.

[If waypoints/intervention_metadata.json exists:]
✓ Found existing protocol in progress: [Intervention Name]
  Type: [Device/Drug]
  Completed: [List of completed steps]
  Next: [Next step to execute]

📋 SELECT MODE:

1. 🔬 Research Only - Run clinical research analysis (Steps 0-1)
   • Collect intervention information
   • Research similar clinical trials
   • Find FDA guidance and regulatory pathways
   • Generate comprehensive research summary as .md artifact

2. 📄 Full Protocol - Generate complete clinical trial protocol (Steps 0-5)
   • Everything in Research Only, plus:
   • Generate all protocol sections
   • Create professional protocol document

3. ❌ Exit

Please select an option (1, 2, or 3):
```

**🛑 STOP and WAIT for user selection (1, 2, or 3)**

- If **1 (Research Only)**: Set `execution_mode = "research_only"` and proceed to Research Only Workflow Logic
- If **2 (Full Protocol)**: Set `execution_mode = "full_protocol"` and proceed to Full Workflow Logic
- If **3 (Exit)**: Exit gracefully with "No problem! Restart the skill anytime to continue."
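
The selection rules above can be sketched as a small lookup. The `ask` callback stands in for waiting on the user and is hypothetical, as is re-prompting on invalid input, which this document does not specify.

```python
# Menu choice -> execution_mode; None signals Exit.
MODES = {"1": "research_only", "2": "full_protocol", "3": None}


def select_mode(ask):
    """Hypothetical helper: block until the user picks 1, 2, or 3."""
    while True:  # assumption: repeat the prompt on any other reply
        choice = ask("Please select an option (1, 2, or 3): ").strip()
        if choice in MODES:
            return MODES[choice]


# Scripted replies: the first is invalid, the second selects Full Protocol.
replies = iter(["yes", " 2 "])
execution_mode = select_mode(lambda prompt: next(replies))
print(execution_mode)  # full_protocol
```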

---

### Research Only Workflow Logic

**This workflow executes only Steps 0 and 1, then generates a formatted research summary artifact.**

**Step 1: Check for Existing Waypoints**
- If `waypoints/intervention_metadata.json` exists: Load metadata, check if steps 0 and 1 are already complete
- If no metadata exists: Start from Step 0

**Step 2: Execute Research Steps (0 and 1)**

For each step (0, 1):

1. **Check completion status:** If step already completed in metadata, skip with "✓ Step [X] already complete"

2. **Execute step:**
   - Display "▶ Executing Step [X]..."
   - Read and follow the corresponding subskill file instructions
   - Wait for completion
   - Display "✓ Step [X] complete"
   - **Step execution method (ON-DEMAND LOADING):** When a step is ready to execute (NOT before), read the subskill markdown file and execute ALL instructions within it
   - **Step-to-file mapping:**
     - Step 0: `references/00-initialize-intervention.md` (collect intervention info)
     - Step 1: `references/01-research-protocols.md` (clinical research and FDA guidance)

3. **Handle errors:** If a step fails, ask the user whether to retry or exit. Save the current state so the workflow can resume.
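
A minimal sketch of the skip-or-execute loop, showing that a subskill file is read only when its step runs. `read_file` and `execute` are hypothetical stand-ins for loading and following the subskill, steps are stored in `completed_steps` by name, and error handling is omitted.

```python
RESEARCH_STEPS = {
    0: "00-initialize-intervention",
    1: "01-research-protocols",
}


def run_research(metadata, read_file, execute):
    """Hypothetical helper: run Steps 0-1 and return the status messages."""
    log = []
    for step, step_name in RESEARCH_STEPS.items():
        if step_name in metadata["completed_steps"]:
            log.append(f"✓ Step {step} already complete")
            continue  # the subskill file is never opened for a skipped step
        log.append(f"▶ Executing Step {step}...")
        execute(read_file(f"references/{step_name}.md"))  # on-demand load
        metadata["completed_steps"].append(step_name)
        log.append(f"✓ Step {step} complete")
    return log


reads = []


def fake_read(name):
    """Record which files were requested instead of touching the disk."""
    reads.append(name)
    return f"instructions from {name}"


meta = {"completed_steps": ["00-initialize-intervention"]}
log = run_research(meta, fake_read, execute=lambda text: None)
print(reads)  # ['references/01-research-protocols.md']
```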

**Step 3: Generate Research Summary Artifact**

After Step 1 completes successfully:

1. **Read waypoint files:**
   - `waypoints/intervention_metadata.json` (intervention details)
   - `waypoints/01_clinical_research_summary.json` (research findings)

2. **Create formatted markdown summary:** Generate a comprehensive, well-formatted research summary as a markdown artifact with the following structure:

```markdown
# Clinical Research Summary: [Intervention Name]

## Intervention Overview
- **Type:** [Device/Drug]
- **Indication:** [Target condition/disease]
- **Description:** [Brief intervention description]
- **Mechanism of Action:** [How it works]

## Similar Clinical Trials
[List top 5-10 similar trials with NCT ID, title, phase, status, key findings]

## FDA Regulatory Pathway
- **Recommended Pathway:** [510(k), PMA, De Novo, IND, NDA, BLA, etc.]
- **Regulatory Basis:** [Rationale for pathway selection]
- **Key Requirements:** [Major regulatory considerations]

## FDA Guidance Documents
[List relevant FDA guidance documents with links and key excerpts]

## Study Design Recommendations
- **Suggested Study Type:** [RCT, single-arm, etc.]
- **Phase Recommendation:** [Phase 1, 2, 3, etc.]
- **Primary Endpoint Suggestions:** [Based on similar trials]
- **Sample Size Considerations:** [Preliminary thoughts]

## Key Insights and Recommendations
[Synthesized recommendations for protocol development]

## Next Steps
[If user wants to proceed with full protocol development]

---
*Generated by Clinical Trial Protocol Skill*
*Date: [Current date]*
```

3. **Save artifact:** Write the formatted summary to `waypoints/research_summary.md`

4. **Display completion message:**

```
✅ RESEARCH COMPLETE

Research Summary Generated: waypoints/research_summary.md

📊 Key Findings:
  • Similar Trials Found: [X trials]
  • Recommended Pathway: [Pathway name]
  • FDA Guidance Documents: [X documents identified]
  • Study Design: [Recommended design]

📄 The research summary has been saved as a formatted markdown artifact.

Would you like to:
1. Continue with full protocol generation (steps 2-5)
2. Exit and review research summary

```

**Option 1 Logic (Continue to Full Protocol):**
- Set `execution_mode = "full_protocol"`
- Continue to Full Workflow Logic starting from Step 2 (since 0 and 1 are complete)

**Option 2 Logic (Exit):**
- Display: "✓ Research summary saved. Restart the skill anytime to continue with protocol generation."
- Exit orchestrator gracefully

---

### Full Workflow Logic

**Step 1: Check for Existing Waypoints**
- If `waypoints/intervention_metadata.json` exists: Load metadata, check `completed_steps` array, resume from next incomplete step
- If no metadata exists: Start from Step 0
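
The resume check can be sketched as follows, with `completed_steps` holding step names such as "00-initialize-intervention"; `next_step` is a hypothetical helper.

```python
import json
import tempfile
from pathlib import Path

STEPS = [
    "00-initialize-intervention",
    "01-research-protocols",
    "02-protocol-foundation",
    "03-protocol-intervention",
    "04-protocol-operations",
    "05-concatenate-protocol",
]


def next_step(waypoints):
    """Hypothetical helper: first incomplete step (0-5), or None if all are done."""
    path = Path(waypoints) / "intervention_metadata.json"
    if not path.exists():
        return 0  # no metadata yet: start from Step 0
    metadata = json.loads(path.read_text(encoding="utf-8"))
    done = set(metadata.get("completed_steps", []))  # step names
    return next((step for step, name in enumerate(STEPS) if name not in done), None)


with tempfile.TemporaryDirectory() as tmp:
    fresh = next_step(tmp)
    Path(tmp, "intervention_metadata.json").write_text(json.dumps({"completed_steps": STEPS[:2]}))
    resumed = next_step(tmp)

print(fresh, resumed)  # 0 2
```

Picking the first missing step, rather than the highest completed step plus one, also catches a gap earlier in the sequence.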

**Step 2: Execute Steps in Order**

For each step (0, 1, 2, 3, 4, 5):

1. **Check completion status:** If step already completed in metadata, skip with "✓ Step [X] already complete"

2. **Execute step:** Display "▶ Executing Step [X]...", read and follow the corresponding subskill file instructions, wait for completion, display "✓ Step [X] complete"
   - **Step execution method (ON-DEMAND LOADING):** When a step is ready to execute (NOT before), read the subskill markdown file and execute ALL instructions within it
   - **IMPORTANT:** Do NOT read subskill files in advance. Only read them at the moment of execution.
   - **Step-to-file mapping:**
     - Step 0: `references/00-initialize-intervention.md` (read when Step 0 executes)
     - Step 1: `references/01-research-protocols.md` (read when Step 1 executes)
     - Step 2: `references/02-protocol-foundation.md` (read when Step 2 executes - sections 1-6)
     - Step 3: `references/03-protocol-intervention.md` (read when Step 3 executes - sections 7-8)
     - Step 4: `references/04-protocol-operations.md` (read when Step 4 executes - sections 9-12)
     - Step 5: `references/05-concatenate-protocol.md` (read when Step 5 executes - final concatenation)

3. **Handle errors:** If a step fails, ask the user whether to retry or exit. Save the current state so the workflow can resume.

4. **Display progress:** "Progress: [X/6] steps complete", show estimated remaining time

5. **Step 4 Completion Pause:** After Step 4 completes, pause and display the Protocol Completion Menu (see below). Wait for user selection before proceeding.
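
A minimal sketch of the sequential loop with progress reporting and the menu gate. `execute` and `choose` are hypothetical callbacks, and the menu is shown after Step 4 completes.

```python
STEPS = [
    "00-initialize-intervention",
    "01-research-protocols",
    "02-protocol-foundation",
    "03-protocol-intervention",
    "04-protocol-operations",
    "05-concatenate-protocol",
]
TOTAL_STEPS = len(STEPS)


def run_full(completed, execute, choose):
    """Hypothetical helper: run remaining steps in order; return 'paused' or 'done'."""
    for step, name in enumerate(STEPS):
        if name in completed:
            continue
        execute(step)
        completed.append(name)
        print(f"Progress: {len(completed)}/{TOTAL_STEPS} steps complete")
        # Pause for the menu after Step 4; only option 2 proceeds to Step 5.
        if step == 4 and choose() != 2:
            return "paused"
    return "done"


ran = []
completed = STEPS[:2]
first = run_full(completed, ran.append, choose=lambda: 3)   # exit and review later
second = run_full(completed, ran.append, choose=lambda: 2)  # resume with Step 5 and concatenate
print(first, second, ran)  # paused done [2, 3, 4, 5]
```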

**Step 2.5: Protocol Completion Menu**

After Step 4 completes successfully, display the EXACT menu below (do not improvise or create alternative options):

```
✅ PROTOCOL COMPLETE: Protocol Draft Generated

Protocol Details:
  • Study Design: [Design from metadata]
  • Sample Size: [N subjects from metadata]
  • Primary Endpoint: [Endpoint from metadata]
  • Study Duration: [Duration from metadata]

Protocol file: waypoints/02_protocol_draft.md
File size: [Size in KB]

📋 WHAT WOULD YOU LIKE TO DO NEXT?

1. 📄 Review Protocol in Artifact - click on the .md file above

2. 📄 Concatenate Final Protocol (Step 5)

3. ⏸️  Exit and Review Later

```

**Option 1 Logic (Review in Artifact):**
Pause, let user open the section files, wait for further instruction

**Option 2 Logic (Concatenate Protocol):**
1. Execute Step 5 by reading and following `references/05-concatenate-protocol.md`
2. Step 5 concatenates all section files into the final protocol document
3. Continue to Step 3 (Final Summary) after Step 5 completes

**Option 3 Logic (Exit):**
1. Display: "✓ Protocol sections saved. You can resume with Step 5 anytime to concatenate."
2. Exit orchestrator gracefully
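
The concatenation in Option 2 might look like the sketch below. The file names come from this document; the helper name, the blank-line separator, and failing on a missing section are assumptions, and the Step 5 subskill may do more.

```python
import tempfile
from pathlib import Path

SECTION_FILES = [
    "02_protocol_foundation.md",    # sections 1-6
    "03_protocol_intervention.md",  # sections 7-8
    "04_protocol_operations.md",    # sections 9-12
]


def concatenate_protocol(waypoints):
    """Hypothetical helper: join section files into protocol_complete.md."""
    waypoints = Path(waypoints)
    # read_text raises FileNotFoundError if a section has not been generated.
    parts = [(waypoints / name).read_text(encoding="utf-8").strip() for name in SECTION_FILES]
    out = waypoints / "protocol_complete.md"
    out.write_text("\n\n".join(parts) + "\n", encoding="utf-8")  # assumed separator
    return out


# Placeholder section contents.
with tempfile.TemporaryDirectory() as tmp:
    for name, body in zip(SECTION_FILES, ["A", "B", "C"]):
        Path(tmp, name).write_text(body + "\n", encoding="utf-8")
    protocol = concatenate_protocol(tmp).read_text(encoding="utf-8")

print(repr(protocol))  # 'A\n\nB\n\nC\n'
```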

**Step 3: Final Summary**

Display completion message with:
- Intervention name, type (device/drug), indication
- Protocol details (design, sample size, endpoints, duration)
- All completed steps list
- Final deliverable: Complete protocol markdown file location (waypoints/protocol_complete.md)
- Waypoint files list for reference
- Important disclaimers (FDA Pre-Sub, biostatistician review, IRB approval required)
- Thank you message

## Technical Details

### Waypoint File Formats

**JSON Waypoints** (Steps 0, 1):
- Structured data for programmatic access
- Small file sizes (1-15KB)
- Easy to parse and reference

**Markdown Waypoints** (Steps 2, 3, 4):
- Step 2: `02_protocol_foundation.md` (Sections 1-6)
- Step 3: `03_protocol_intervention.md` (Sections 7-8)
- Step 4: `04_protocol_operations.md` (Sections 9-12)
- Step 4: `02_protocol_draft.md` (concatenated complete protocol)
- Human-readable protocol documents
- Can be directly edited by users
- Individual section files preserved for easier regeneration

### Data Minimization Strategy

Each step implements aggressive summarization:
- **Keep:** Top-N results (5-10 max)
- **Keep:** Key facts and IDs (NCT numbers, endpoint types)
- **Keep:** Concise rationale (2-3 sentences)
- **Discard:** Raw MCP query results (not needed after analysis)
- **Discard:** Full FDA guidance text (only excerpts/citations kept)
- **Discard:** Lower-ranked search results
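
The keep/discard rules above can be sketched as a rank-and-project pass. The `relevance` score, the field list, and both helpers are hypothetical; the document does not specify how results are ranked.

```python
import re

KEEP_FIELDS = ("nct_id", "title", "phase", "status")  # assumed field list
MAX_RESULTS = 10


def minimize(results, top_n=5):
    """Hypothetical helper: keep the top-ranked results and drop all other fields."""
    ranked = sorted(results, key=lambda r: r["relevance"], reverse=True)
    return [{k: r[k] for k in KEEP_FIELDS if k in r} for r in ranked[: min(top_n, MAX_RESULTS)]]


def shorten(text, max_sentences=3):
    """Hypothetical helper: naive split on sentence-ending punctuation."""
    return " ".join(re.split(r"(?<=[.!?])\s+", text.strip())[:max_sentences])


# Placeholder records with a bulky field that should not be stored.
raw = [{"nct_id": f"TRIAL-{i}", "relevance": i, "raw_text": "x" * 1000} for i in range(12)]
kept = minimize(raw)
print(kept[0])                           # {'nct_id': 'TRIAL-11'}
print(shorten("One. Two. Three. Four."))  # One. Two. Three.
```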

### Step Independence

Each subskill is designed to:
- Read only from waypoint files (not conversation history)
- Produce complete output in single execution
- Not depend on conversation context from previous steps
- Be runnable standalone
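
One way to picture this contract is a loader whose only input is the waypoint directory. The step-to-input mapping below is a hypothetical subset; each subskill file defines what it actually reads.

```python
import tempfile
from pathlib import Path

# Assumed mapping, for illustration only.
REQUIRED_INPUTS = {
    1: ["intervention_metadata.json"],
    2: ["intervention_metadata.json", "01_clinical_research_summary.json"],
}


def load_step_inputs(waypoints, step):
    """Hypothetical helper: return {file name: text} using waypoint files alone."""
    paths = [Path(waypoints) / name for name in REQUIRED_INPUTS.get(step, [])]
    missing = [p.name for p in paths if not p.exists()]
    if missing:
        raise FileNotFoundError(f"Step {step} is missing: {missing}")
    return {p.name: p.read_text(encoding="utf-8") for p in paths}


with tempfile.TemporaryDirectory() as tmp:
    Path(tmp, "intervention_metadata.json").write_text("{}", encoding="utf-8")
    step1_inputs = load_step_inputs(tmp, 1)
    try:
        load_step_inputs(tmp, 2)
        step2_ready = True
    except FileNotFoundError:
        step2_ready = False  # research summary not written yet

print(step2_ready)  # False
```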

## Error Handling

### MCP Server Unavailable
- Detected in: Step 1
- Action: Display error with installation instructions
- Allow user to retry after installing MCP server
- No fallback available - MCP server is required for protocol research

### Step Fails or Returns Error
- Action: Display error message from subskill
- Ask user: "Retry step? (Yes/No)"
  - Yes: Re-run step
  - No: Save current state, exit orchestrator
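
A minimal sketch of this retry rule, assuming a failure surfaces as an exception; `step`, `ask_retry`, and `save_state` are hypothetical callbacks.

```python
def run_with_retry(step, ask_retry, save_state):
    """Hypothetical helper: True if the step succeeded, False if the user declined to retry."""
    while True:
        try:
            step()
            return True
        except Exception as err:  # assumption: any failure raises
            print(f"Step failed: {err}")
            if not ask_retry():
                save_state()
                return False


attempts = []


def flaky_step():
    """Fail on the first call and succeed on the second."""
    attempts.append(1)
    if len(attempts) < 2:
        raise RuntimeError("temporary failure")


ok = run_with_retry(flaky_step, ask_retry=lambda: True, save_state=lambda: None)
print(ok, len(attempts))  # True 2
```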

### User Interruption
- All progress saved in waypoint files
- User can resume anytime by restarting the skill
- Workflow automatically detects completed steps and resumes from next step
- No data loss
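
Resuming depends on the metadata file never being left half-written. This document does not say how waypoints are saved; one common option is write-to-temp-then-rename, sketched here with a hypothetical `save_json` helper.

```python
import json
import os
import tempfile
from pathlib import Path


def save_json(path, data):
    """Hypothetical helper: replace `path` only after the new content is fully written."""
    path = Path(path)
    # Same directory as the target, so the rename stays on one filesystem.
    fd, tmp_name = tempfile.mkstemp(dir=path.parent, suffix=".tmp")
    with os.fdopen(fd, "w", encoding="utf-8") as f:
        json.dump(data, f, indent=2)
        f.flush()
        os.fsync(f.fileno())
    os.replace(tmp_name, path)


with tempfile.TemporaryDirectory() as tmp:
    target = Path(tmp) / "intervention_metadata.json"
    save_json(target, {"completed_steps": ["00-initialize-intervention"]})
    save_json(target, {"completed_steps": ["00-initialize-intervention", "01-research-protocols"]})
    result = json.loads(target.read_text(encoding="utf-8"))
    files = sorted(p.name for p in Path(tmp).iterdir())

print(result)  # {'completed_steps': ['00-initialize-intervention', '01-research-protocols']}
```

If the process stops before `os.replace`, the previous metadata file is still intact.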

## Disclaimers

⚠️ **IMPORTANT:** This tool generates a preliminary clinical study protocol based on NIH/FDA guidelines and similar trials. It does NOT constitute:
- An official FDA or IRB determination or approval
- Medical, legal, or regulatory advice
- A substitute for professional biostatistician review
- A substitute for an FDA Pre-Submission meeting
- A guarantee of regulatory or clinical success

**REQUIRED before proceeding with a clinical study:**
- Biostatistician review and sample size validation
- FDA Pre-Submission meeting (Q-Submission for devices, Pre-IND for drugs)
- IRB review and approval
- Clinical expert and regulatory consultant engagement
- Legal review of protocol and informed consent
- Site investigator review and input
- Sponsor completion of all [TBD] items in protocol

**PROFESSIONAL CONSULTATION STRONGLY RECOMMENDED**

Clinical trial protocols are complex, high-stakes documents requiring expertise across multiple disciplines. Professional consultation with clinical trial experts, biostatisticians, and regulatory affairs specialists is essential before proceeding with clinical study planning.


## Implementation Requirements

When this skill is invoked:

1. **Display the welcome message with mode selection** (shown in "Startup: Welcome and Mode Selection" section)

2. **Wait for user mode selection** (1: Research Only, 2: Full Protocol, 3: Exit)

3. **Execute based on selected mode:**
   - **Research Only Mode (Option 1):**
     - Execute Research Only Workflow Logic (Steps 0-1 only)
     - Generate formatted research summary as .md artifact
     - Offer option to continue with full protocol or exit
   - **Full Protocol Mode (Option 2):**
     - Execute Full Workflow Logic (Steps 0-5)
     - Check for existing waypoints and resume from last completed step
     - OR start from Step 0 if no waypoints exist
     - Execute all steps sequentially until complete

4. **For each step execution (LAZY LOADING - On-Demand Only):**
   - **ONLY when a step is ready to execute**, read the corresponding subskill file
   - Do NOT read subskill files in advance or "to prepare"
   - Example: When Step 1 needs to run, THEN read `references/01-research-protocols.md` and follow its instructions
   - **For protocol development:** Execute Steps 2, 3, 4 sequentially in order
   - Do NOT try to execute multiple steps in parallel - run sequentially
   - Read each step's subskill file only when that specific step is about to execute

5. **Research summary artifact generation (Research Only Mode):**
   - After Step 1 completes, read waypoint files
   - Generate comprehensive, well-formatted markdown summary
   - Save to `waypoints/research_summary.md`
   - Display completion message with key findings

6. **Handle errors gracefully:**
   - If a step fails, give the user the option to retry or exit
   - If the MCP server is unavailable, explain how to install it
   - All progress is saved automatically in waypoints

7. **Track progress:**
   - Update `waypoints/intervention_metadata.json` after each step
   - Show progress indicators to user (e.g., "Progress: 3/6 steps complete" or "Progress: 2/2 research steps complete")
   - Provide clear feedback on what's happening

8. **Final output:**
   - **Research Only:** Display research summary location and offer to continue with full protocol
   - **Full Protocol:** Congratulate user, display protocol location and next steps
   - Remind user of disclaimers


