**PREFACE**

Remove this **Preface** before finalizing and distributing the clinical trial protocol.

This clinical trial protocol template is a suggested format for Phase 2 and 3 clinical trials funded by the National Institutes of Health (NIH) that are being conducted under a Food and Drug Administration (FDA) Investigational New Drug (IND) or Investigational Device Exemption (IDE) Application. Investigators for such trials are encouraged to use this template when developing protocols for NIH-funded clinical trial(s). This template may also be useful to others developing phase 2 and 3 IND/IDE clinical trials.

The goal of this template is to assist investigators to write a comprehensive clinical trial protocol that meets the standard outlined in the *International Conference on Harmonisation (ICH) Guidance for Industry, E6 Good Clinical Practice: Consolidated Guidance (ICH-E6)*. Its use will also help investigators think through the scientific basis of their assumptions, minimize uncertainty in the interpretation of outcomes, and prevent loss of data. A common protocol structure and organization will facilitate protocol review by oversight entities.

It is important to note that the clinical trial protocol template is just one piece of information required for an IND or IDE submission. For complete details on IND or IDE submissions see 21 CFR Part 312: Investigational New Drug Application or 21 CFR Part 812: Investigational Device Exemptions, respectively.

**How To Use This Template**

It is important to incorporate all sections of the template into your protocol and to do so in the same order. If a particular section is not applicable to your trial, include it, but indicate that it is not applicable.
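
*The completeness and ordering rule can be checked mechanically. The following is a minimal sketch, assuming the headings have already been extracted as lists of strings and are worded exactly as in the template. The function `check_sections` and the sample draft are hypothetical.*

```python
def check_sections(required, draft):
    """Hypothetical helper: return (missing headings, whether order is preserved)."""
    # Template headings that never appear in the draft (exact match assumed).
    missing = [heading for heading in required if heading not in draft]
    # Positions of the headings that do appear must be ascending.
    positions = [draft.index(heading) for heading in required if heading in draft]
    return missing, positions == sorted(positions)


required = ["1.1 Synopsis", "1.2 Schema", "1.3 Schedule of Activities (SoA)"]
draft = ["1.1 Synopsis", "1.3 Schedule of Activities (SoA)"]  # hypothetical draft
print(check_sections(required, draft))  # (['1.2 Schema'], True)
```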

This template contains two types of text: instruction/explanatory and example.

**Instruction/explanatory text** are indicated by *italics* and should deleted. Footnotes to instructional text should also be deleted. This text provides information on the content that should be included. It also notes if a section should be left blank. For example, many headings include the instruction, "*No text is to be entered in this section; rather it should be included under the relevant subheadings below.*"

**Example text** is included to further aid in protocol writing and should either be modified to suit the drug, biologic or device (study intervention), design, and conduct of the planned clinical trial or deleted. Example text is indicated in [regular font]. Within example text, a need for insertion of specific information is notated by <angle brackets>.

Instruction/explanatory text should be deleted. Example text can be incorporated as written or tailored to a particular protocol. If it is not appropriate to the protocol, however, it too should be deleted. The section headers include formatting to generate a table of contents.
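
*These text conventions make it possible to scan a draft for material that was not removed or filled in. The following is a rough sketch, assuming the draft is kept in Markdown with each instruction paragraph on a single italic line. The patterns and the function `find_leftovers` are hypothetical.*

```python
import re

# Assumption: an unfilled placeholder is any text between angle brackets on one line.
PLACEHOLDER = re.compile(r"<[^<>\n]+>")
# Assumption: instruction text is a whole line (optionally bulleted) in single asterisks.
ITALIC_LINE = re.compile(r"^(?:-\s+)?\*(?!\*).+\*$")


def find_leftovers(text):
    """Hypothetical helper: return (line number, kind) for each suspected leftover."""
    hits = []
    for number, line in enumerate(text.splitlines(), start=1):
        line = line.strip()
        if ITALIC_LINE.match(line):
            hits.append((number, "instruction"))
        if PLACEHOLDER.search(line):
            hits.append((number, "placeholder"))
    return hits


sample = "**Version Number: v.<x.x>**\n*State the problem.*\nFinished text."
print(find_leftovers(sample))  # [(1, 'placeholder'), (2, 'instruction')]
```

*The patterns are heuristic: they miss italic text inside table cells and can flag ordinary comparisons such as "<5 or >10", so each hit needs a manual look.*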

Version control is important to track protocol development, revisions, and amendments. It is also necessary to ensure that the correct version of a protocol is used by all staff conducting the study. With each revision, the version number and date located in the footer of each page should be updated. When making changes to an approved and "final" protocol, the protocol amendment history should be maintained (see Section 10.4).
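
*One way to express this rule is that the footer must match the most recent entry of an ordered revision history. The following is a minimal sketch, assuming versions have the form major.minor and the history is listed oldest first. `Revision`, `footer_is_current`, and the sample entries are hypothetical.*

```python
from datetime import date
from typing import NamedTuple, Tuple


class Revision(NamedTuple):
    """Hypothetical record for one protocol version."""
    version: Tuple[int, int]  # assumption: (major, minor), e.g., v.1.1 is (1, 1)
    issued: date


def footer_is_current(history, footer):
    """Return True if the history is ordered and the footer matches its last entry."""
    # Each version must increase, and dates must never go backward.
    ordered = all(
        earlier.version < later.version and earlier.issued <= later.issued
        for earlier, later in zip(history, history[1:])
    )
    return bool(history) and ordered and footer == history[-1]


# Hypothetical history, oldest first.
history = [Revision((1, 0), date(2015, 6, 23)), Revision((1, 1), date(2015, 9, 1))]
print(footer_is_current(history, Revision((1, 0), date(2015, 6, 23))))  # False
```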

**RESOURCES**

Remove **Resources** before finalizing and distributing the clinical trial protocol.

Centers for Medicare & Medicaid Services (CMS)

- [Clinical Laboratory Improvement Amendments](https://www.cms.gov/Regulations-and-Guidance/Legislation/CLIA/index.html?redirect=/clia/)

Code of Federal Regulations (CFR)

- [21 CFR Part 11: Electronic Records, Electronic Signatures](https://www.ecfr.gov/cgi-bin/text-idx?SID=007006046b07c9fc5244ec13ef4a77bb&mc=true&node=pt21.1.11&rgn=div5)

- [21 CFR Part 50: Protection of Human Subjects](https://www.ecfr.gov/cgi-bin/text-idx?SID=6d82202a67ba5bd44148d99f4aaf7198&mc=true&node=pt21.1.50&rgn=div5)

- [21 CFR Part 54: Financial Disclosure by Clinical Investigators](https://www.ecfr.gov/cgi-bin/text-idx?SID=bae2d66180fd49cb11f40a935cd760a7&mc=true&node=pt21.1.54&rgn=div5)

- [21 CFR Part 56: Institutional Review Boards](https://www.ecfr.gov/cgi-bin/text-idx?SID=64724709940d94a34270c77fdb8d307f&mc=true&node=pt21.1.56&rgn=div5)

- [21 CFR Part 58: Good Laboratory Practice for Nonclinical Laboratory Studies](http://www.ecfr.gov/cgi-bin/text-idx?SID=90f8b344173d4c43e0c515d0a0cbc4de&mc=true&node=pt21.1.58&rgn=div5)

- [21 CFR Part 210: Current Good Manufacturing Practice in Manufacturing, Processing, Packing, or Holding of Drugs; General](http://www.ecfr.gov/cgi-bin/text-idx?SID=90f8b344173d4c43e0c515d0a0cbc4de&mc=true&node=pt21.4.210&rgn=div5)

- [21 CFR Part 211: Current Good Manufacturing Practice for Finished Pharmaceuticals](http://www.ecfr.gov/cgi-bin/text-idx?SID=90f8b344173d4c43e0c515d0a0cbc4de&mc=true&node=pt21.4.211&rgn=div5)

- [21 CFR Part 312: Investigational New Drug Application](https://www.ecfr.gov/cgi-bin/text-idx?SID=27a0c0825d11663283856731fb14c8d2&mc=true&node=pt21.5.312&rgn=div5)

- [21 CFR Part 812: Investigational Device Exemptions](https://www.ecfr.gov/cgi-bin/text-idx?SID=0f8fa3b740966b3d21d5501233e2b493&mc=true&node=pt21.8.812&rgn=div5)

- [42 CFR Part 11: Clinical Trials Registration and Results Information Submission](https://www.gpo.gov/fdsys/pkg/CFR-2016-title42-vol1/pdf/CFR-2016-title42-vol1-part11.pdf)

- [45 CFR Part 46: Protection of Human Subjects Research](http://www.hhs.gov/ohrp/humansubjects/guidance/45cfr46.html)

Food and Drug Administration (FDA)

- [Compliance Actions and Activities](http://www.fda.gov/ICECI/EnforcementActions/default.htm)

- [FDA Regulations Relating to Good Clinical Practice and Clinical Trials](http://www.fda.gov/ScienceResearch/SpecialTopics/RunningClinicalTrials/ucm155713.htm)

- [Guidance for Clinical Investigators, Sponsors, and IRBs: Adverse Event Reporting to IRBs - Improving Human Subject Protection](http://www.fda.gov/downloads/RegulatoryInformation/Guidances/UCM126572.pdf)

- [Guidance for Clinical Trial Sponsors: Establishment and Operation of Clinical Trial Data Monitoring Committees](http://www.fda.gov/downloads/RegulatoryInformation/Guidances/ucm127073.pdf)

- [Guidance for Industry: E6 Good Clinical Practice: Consolidated Guidance](https://www.fda.gov/downloads/Drugs/.../Guidances/ucm073122.pdf)

- [Guidance for Industry: Electronic Source Data in Clinical Investigations](http://www.fda.gov/downloads/drugs/guidancecomplianceregulatoryinformation/guidances/ucm328691.pdf)

- [Guidance for Industry: Multiple Endpoints in Clinical Trials](https://www.fda.gov/downloads/Drugs/GuidanceComplianceRegulatoryInformation/Guidances/UCM536750.pdf)

- [Guidance for Industry: Oversight of Clinical Investigations - A Risk-Based Approach to Monitoring](http://www.fda.gov/downloads/Drugs/Guidances/UCM269919.pdf)

- [Guidance for Industry: Providing Regulatory Submissions in Electronic Format - Human Pharmaceutical Product Applications and Related Submissions Using the eCTD Specifications](http://www.fda.gov/downloads/Drugs/GuidanceComplianceRegulatoryInformation/Guidances/UCM333969.pdf)

- [Guidance for Industry: Providing Regulatory Submissions in Electronic Format - Standardized Study Data](http://www.fda.gov/downloads/Drugs/GuidanceComplianceRegulatoryInformation/Guidances/UCM292334.pdf)

- [Guidance for Industry: Safety Assessment for IND Safety Reporting](http://www.fda.gov/downloads/drugs/guidancecomplianceregulatoryinformation/guidances/ucm477584.pdf)

Department of Health and Human Services (HHS)

- [The HIPAA Privacy Rule](http://www.hhs.gov/hipaa/for-professionals/privacy/)

- [HIPAA Privacy Rule: Information for Researchers](https://www.hhs.gov/hipaa/for-professionals/special-topics/research/index.html)

International Conference on Harmonisation of Technical Requirements for Registration of Pharmaceuticals for Human Use (ICH)

- [Guidance for Industry, E6(R2) Good Clinical Practice: Consolidated Guidance](http://www.fda.gov/downloads/Drugs/GuidanceComplianceRegulatoryInformation/Guidances/UCM464506.pdf)

- [Guidance for Industry, M3(R2) Nonclinical Safety Studies for the Conduct of Human Clinical Trials and Marketing Authorization for Pharmaceuticals](http://www.fda.gov/downloads/drugs/guidancecomplianceregulatoryinformation/guidances/ucm073246.pdf)

- [Guideline for Industry, E3 Structure and Content of Clinical Reports](http://www.fda.gov/downloads/drugs/guidancecomplianceregulatoryinformation/guidances/ucm073113.pdf)

- [Guidance for Industry, E9 Statistical Principles for Clinical Trials](http://www.fda.gov/downloads/drugs/guidancecomplianceregulatoryinformation/guidances/ucm073137.pdf)

- [Final Concept Paper E9(R1): Addendum to Statistical Principles for Clinical Trials on Choosing Appropriate Estimands and Defining Sensitivity Analyses in Clinical Trials](http://www.ich.org/fileadmin/Public_Web_Site/ICH_Products/Guidelines/Efficacy/E9/E9__R1__Final_Concept_Paper_October_23_2014.pdf)

International Organization for Standardization (ISO)

- [Clinical Investigation of Medical Devices for Human Subjects - Good Clinical Practice (ISO 14155:2011)](https://www.iso.org/obp/ui/%20-%20iso:std:iso:14155:ed-2:v1:en)

National Institutes of Health (NIH)

- [Certificates of Confidentiality (CoC) Kiosk](http://grants.nih.gov/grants/policy/coc/index.htm)

- [Clinical Trials Registration and Results Information Submission](https://www.federalregister.gov/documents/2016/09/21/2016-22129/clinical-trials-registration-and-results-information-submission)

- [Financial Conflict of Interest](http://grants.nih.gov/grants/policy/coi/)

- [Inclusion of Children - Policy Implementation](https://grants.nih.gov/grants/funding/children/children.htm)

- [Inclusion of Women and Minorities as Participants in Research Involving Human Subjects - Policy Implementation Page](http://grants.nih.gov/grants/funding/women_min/women_min.htm)

- [NIH Data Sharing Policies and Related Guidance on NIH-Funded Research Resources](http://grants.nih.gov/policy/sharing.htm)

- [NIH Data Sharing Policy and Implementation Guidance](http://grants.nih.gov/grants/policy/data_sharing/data_sharing_guidance.htm)

- [NIH Genomic Data Sharing Policy](https://gds.nih.gov/03policy2.html)

- [NIH Grants Policy Statement, Section 8.2 Availability of Research Results: Publications, Intellectual Property Rights, and Sharing Research Resources](http://grants.nih.gov/grants/policy/nihgps/HTML5/section_8/8.2_availability_of_research_results_publications__intellectual_property_rights__and_sharing_research_resources.htm)

- [NIH Policy on the Dissemination of NIH-Funded Clinical Trial Information](https://www.gpo.gov/fdsys/pkg/FR-2016-09-21/pdf/2016-22379.pdf)

- [NIH Public Access Policy Details](http://publicaccess.nih.gov/policy.htm)

- [Policy on Good Clinical Practice Training for NIH Awardees Involved in NIH-funded Clinical Trials](https://grants.nih.gov/grants/guide/notice-files/NOT-OD-16-148.html)

- [Required Education in the Protection of Human Research Participants](http://grants.nih.gov/grants/guide/notice-files/NOT-OD-01-061.html)

Office for Human Research Protections (OHRP)

- [Human Subject Regulations Decision Charts](http://www.hhs.gov/ohrp/policy/checklists/decisioncharts.html)

- [Informed Consent Checklist](http://www.hhs.gov/ohrp/policy/consentckls.html)

- [Informed Consent Tips](http://www.hhs.gov/ohrp/policy/ictips.html)

- [IRBs and Assurances](http://www.hhs.gov/ohrp/assurances/)

- [Regulations & Policy Index](http://www.hhs.gov/ohrp/regulations-and-policy/index.html)

- [Unanticipated Problems Involving Risks and Adverse Events Guidance](http://www.hhs.gov/ohrp/regulations-and-policy/guidance/reviewing-unanticipated-problems/index.html)

- [Vulnerable Populations](http://www.hhs.gov/ohrp/regulations-and-policy/guidance/vulnerable-populations/)

Other

- [Citing Medicine, 2nd edition: The NLM Style Guide for Authors, Editors, and Publishers](http://www.ncbi.nlm.nih.gov/books/NBK7256/)

- [CONSORT statement](http://www.consort-statement.org/)

- [International Committee of Medical Journal Editors (ICMJE): Recommendations](http://www.icmje.org/recommendations/)

- [Practical Aspects of Signal Detection in Pharmacovigilance: Report of CIOMS Working Group VIII](http://cioms.ch/shop/product/practical-aspects-of-signal-detection-in-pharmacovigilance-report-of-cioms-working-group-viii/)

**<Title>**

*The title should be easy to remember, recognizable by administrative support staff, and sufficiently different from other protocol titles to avoid confusion. Brevity with specificity and neutrality is the goal. If there is a "short title" (e.g., an abbreviation used to refer to the study title, include here and that can be used throughout this document in place of the full title).*

**Protocol Number: <Number>**

**National Clinical Trial (NCT) Identifier Number: <Number, if available>**

**Principal Investigator: <Principal investigator>**

**<IND/IDE> Sponsor: <Sponsor name, if applicable>**

*Sponsor means an individual or pharmaceutical or medical device company, governmental agency, academic institution, private organization, or other organization who takes responsibility for and initiates a clinical investigation.*

**Funded by: < NIH Institute or Center (IC)>**

**Version Number: v.<x.x>**

**<Day Month Year>**

*All versions should have a version number and a date. Use the international date format (day month year) and write out the month (e.g., 23 June 2015).*
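
*If the version line is generated automatically, the format can be fixed in one place. The following is a minimal sketch, assuming English month names and no leading zero on the day. The function `version_stamp` and the comma between version and date are hypothetical choices.*

```python
from datetime import date

# Month names are spelled out here so the result does not depend on system locale.
MONTHS = ("January", "February", "March", "April", "May", "June", "July",
          "August", "September", "October", "November", "December")


def version_stamp(major, minor, issued):
    """Hypothetical helper: return 'v.x.x, day month year' with the month written out."""
    return f"v.{major}.{minor}, {issued.day} {MONTHS[issued.month - 1]} {issued.year}"


print(version_stamp(1, 0, date(2015, 6, 23)))  # v.1.0, 23 June 2015
```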

**Summary of Changes from Previous Version:**

| Affected Section(s) | Summary of Revisions Made | Rationale |
|---------------------|---------------------------|-----------|
| | | |
| | | |

**Table of Contents**

STATEMENT OF COMPLIANCE

1 PROTOCOL SUMMARY

1.1 Synopsis

1.2 Schema

1.3 Schedule of Activities (SoA)

2 INTRODUCTION

2.1 Study Rationale

2.2 Background

2.3 Risk/Benefit Assessment

2.3.1 Known Potential Risks

2.3.2 Known Potential Benefits

2.3.3 Assessment of Potential Risks and Benefits

3 OBJECTIVES AND ENDPOINTS

4 STUDY DESIGN

4.1 Overall Design

4.2 Scientific Rationale for Study Design

4.3 Justification for Dose

4.4 End of Study Definition

5 STUDY POPULATION

5.1 Inclusion Criteria

5.2 Exclusion Criteria

5.3 Lifestyle Considerations

5.4 Screen Failures

5.5 Strategies for Recruitment and Retention

6 STUDY INTERVENTION

6.1 Study Intervention(s) Administration

6.1.1 Study Intervention Description

6.1.2 Dosing and Administration

6.2 Preparation/Handling/Storage/Accountability

6.2.1 Acquisition and Accountability

6.2.2 Formulation, Appearance, Packaging, and Labeling

6.2.3 Product Storage and Stability

6.2.4 Preparation

6.3 Measures to Minimize Bias: Randomization and Blinding

6.4 Study Intervention Compliance

6.5 Concomitant Therapy

6.5.1 Rescue Medicine

7 STUDY INTERVENTION DISCONTINUATION AND PARTICIPANT DISCONTINUATION/WITHDRAWAL

7.1 Discontinuation of Study Intervention

7.2 Participant Discontinuation/Withdrawal from the Study

7.3 Lost to Follow-Up

8 STUDY ASSESSMENTS AND PROCEDURES

8.1 Efficacy Assessments

8.2 Safety and Other Assessments

8.3 Adverse Events and Serious Adverse Events

8.3.1 Definition of Adverse Events (AE)

8.3.2 Definition of Serious Adverse Events (SAE)

8.3.3 Classification of an Adverse Event

8.3.4 Time Period and Frequency for Event Assessment and Follow-Up

8.3.5 Adverse Event Reporting

8.3.6 Serious Adverse Event Reporting

8.3.7 Reporting Events to Participants

8.3.8 Events of Special Interest

8.3.9 Reporting of Pregnancy

8.4 Unanticipated Problems

8.4.1 Definition of Unanticipated Problems (UP)

8.4.2 Unanticipated Problem Reporting

8.4.3 Reporting Unanticipated Problems to Participants

9 STATISTICAL CONSIDERATIONS

9.1 Statistical Hypotheses

9.2 Sample Size Determination

9.3 Populations for Analyses

9.4 Statistical Analyses

9.4.1 General Approach

9.4.2 Analysis of the Primary Efficacy Endpoint(s)

9.4.3 Analysis of the Secondary Endpoint(s)

9.4.4 Safety Analyses

9.4.5 Baseline Descriptive Statistics

9.4.6 Planned Interim Analyses

9.4.7 Sub-Group Analyses

9.4.8 Tabulation of Individual Participant Data

9.4.9 Exploratory Analyses

10 SUPPORTING DOCUMENTATION AND OPERATIONAL CONSIDERATIONS

10.1 Regulatory, Ethical, and Study Oversight Considerations

10.1.1 Informed Consent Process

10.1.2 Study Discontinuation and Closure

10.1.3 Confidentiality and Privacy

10.1.4 Future Use of Stored Specimens and Data

10.1.5 Key Roles and Study Governance

10.1.6 Safety Oversight

10.1.7 Clinical Monitoring

10.1.8 Quality Assurance and Quality Control

10.1.9 Data Handling and Record Keeping

10.1.10 Protocol Deviations

10.1.11 Publication and Data Sharing Policy

10.1.12 Conflict of Interest Policy

10.2 Additional Considerations

10.3 Abbreviations

10.4 Protocol Amendment History

11 REFERENCES

# STATEMENT OF COMPLIANCE

*Provide a statement that the trial will be conducted in compliance with the protocol, International Conference on Harmonisation Good Clinical Practice (ICH GCP) and applicable state, local and federal regulatory requirements. Each engaged institution must have a current Federal-Wide Assurance (FWA) issued by the Office for Human Research Protections (OHRP) and must provide this protocol and the associated informed consent documents and recruitment materials for review and approval by an appropriate Institutional Review Board (IRB) or Ethics Committee (EC) registered with OHRP. Any amendments to the protocol or consent materials must also be approved before implementation. Select one of the two statements below:*

(1) [The trial will be carried out in accordance with International Conference on Harmonisation Good Clinical Practice (ICH GCP) and the following:

- United States (US) Code of Federal Regulations (CFR) applicable to clinical studies (45 CFR Part 46, 21 CFR Part 50, 21 CFR Part 56, 21 CFR Part 312, and/or 21 CFR Part 812)

National Institutes of Health (NIH)-funded investigators and clinical trial site staff who are responsible for the conduct, management, or oversight of NIH-funded clinical trials have completed Human Subjects Protection and ICH GCP Training.

The protocol, informed consent form(s), recruitment materials, and all participant materials will be submitted to the Institutional Review Board (IRB) for review and approval. Approval of both the protocol and the consent form must be obtained before any participant is enrolled. Any amendment to the protocol will require review and approval by the IRB before the changes are implemented to the study. In addition, all changes to the consent form will be IRB-approved; a determination will be made regarding whether a new consent needs to be obtained from participants who provided consent, using a previously approved consent form.]

*OR*

(2) [The trial will be conducted in accordance with International Conference on Harmonisation Good Clinical Practice (ICH GCP), applicable United States (US) Code of Federal Regulations (CFR), and the <specify NIH Institute or Center (IC) > Terms and Conditions of Award. The Principal Investigator will assure that no deviation from, or changes to the protocol will take place without prior agreement from the Investigational New Drug (IND) or Investigational Device Exemption (IDE) sponsor, funding agency and documented approval from the Institutional Review Board (IRB), except where necessary to eliminate an immediate hazard(s) to the trial participants. All personnel involved in the conduct of this study have completed Human Subjects Protection and ICH GCP Training.

The protocol, informed consent form(s), recruitment materials, and all participant materials will be submitted to the IRB for review and approval. Approval of both the protocol and the consent form must be obtained before any participant is enrolled. Any amendment to the protocol will require review and approval by the IRB before the changes are implemented to the study. All changes to the consent form will be IRB approved; a determination will be made regarding whether a new consent needs to be obtained from participants who provided consent, using a previously approved consent form.]

# 1 PROTOCOL SUMMARY

*No text is to be entered in this section; rather, it should be included under the relevant subheadings below.*

## 1.1 Synopsis

| Field | Description |
|-------|-------------|
| **Title:** | <Full title> |
| **Study Description:** | *Provide a short description of the protocol, including a brief statement of the study hypothesis. This should be only a few sentences in length. A detailed schematic describing all visits and a schedule of assessments should be included in the Schema and Schedule of Activities, Sections 1.2 and 1.3, respectively.* |
| **Objectives:** | *Include the primary and secondary objectives. These objectives should be the same as the objectives contained in the body of the protocol. These align with Primary Purpose in ClinicalTrials.gov[^1].* |
| | Primary Objective: <Insert text> |
| | Secondary Objectives: <Insert text> |
| **Endpoints:** | *Include the primary endpoint and secondary endpoints. These endpoints should be the same as the endpoints contained in the body of the protocol. These align with Outcome Measures in ClinicalTrials.gov.* |
| | Primary Endpoint: <Insert text> |
| | Secondary Endpoints: <Insert text> |
| **Study Population:** | *Specify the sample size, gender, age, demographic group, general health status, and geographic location.* |
| **Phase:** | <2 or 3 or N/A> *Phase applies to drugs and biologics[^2].* |
| **Description of Sites/Facilities Enrolling Participants:** | *Provide a brief description of planned facilities/participating sites enrolling participants. Indicate general number (quantity) of sites only and if the study is intended to include sites outside of the United States.* |
| **Description of Study Intervention:** | *Describe the study intervention. If the study intervention is a drug or biologic, include dose and route of administration. For devices, provide a description of each important component, ingredient, property and the principle of operation of the device.* |
| **Study Duration:** | *Estimated time (in months) from when the study opens to enrollment until completion of data analyses.* |
| **Participant Duration:** | *Time (e.g., in months) it will take for each individual participant to complete all participant visits.* |
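
*The two durations in the synopsis are related. As a rough sketch, assume the last participant enrolls at the end of the enrollment period, completes all visits, and data analyses begin only afterward. The symbols and the numbers (in months) are hypothetical.*

$$
T_{\text{study}} \approx T_{\text{enrollment}} + T_{\text{participant}} + T_{\text{analysis}}, \qquad \text{e.g., } 12 + 3 + 4 = 19 \text{ months}
$$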

## 1.2 Schema

*This section should include a diagram that provides a quick "snapshot" of the study and ideally be limited to 1 page. Below are examples of schematics that show the level of detail needed to convey an overview of the study design. Depending on the nature of your study, one example may be more appropriate than another. Regardless, the examples included here are intended to guide the development of a schematic that is appropriate to the planned study design and will need to be customized for the protocol. Revise with study-specific information and adapt the diagram to illustrate your study design (e.g., changing method of assignment to study group, adding study arms, visits, etc.). The time point(s) indicated in the schematic should correspond to the time point(s) in **Section 1.3, Schedule of Activities**, e.g., Visit 1, Day 0; Visit 2, Day 30 ± 7; etc.*

***Example #1 Flow diagram** (e.g., randomized controlled trial)*

[Flow diagram: Prior to Enrollment → Randomize → Visit 1 (Time Point) → Visit 2 (Time Point) → Visit 3 (Time Point) → Visit 4 (Time Point) → Visit X (Time Point): **Final Assessments** <list analyses to be performed OR refer to **Section 1.3, Schedule of Activities**>]

***Example #2 provided as a guide, customize as needed: Process diagram** (e.g., randomized controlled trial)*

***Example #3 provided as a guide, customize as needed: Timeline diagram** (e.g., randomized controlled trial)*
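
*The requirement that schematic time points match the Schedule of Activities can be sketched as a simple comparison. This assumes each visit is recorded as a (target day, window in days) pair. The schematic values come from the example in the instructions for this section; the SoA values and the function `time_point_mismatches` are hypothetical.*

```python
def time_point_mismatches(schema, soa):
    """Hypothetical helper: list schematic visits whose time point differs from the SoA."""
    # A visit absent from the SoA yields None and is therefore reported too.
    return [visit for visit, point in schema.items() if soa.get(visit) != point]


schema = {"Visit 1": (0, 0), "Visit 2": (30, 7)}  # Day 0; Day 30 +/- 7
soa = {"Visit 1": (0, 0), "Visit 2": (28, 7)}     # hypothetical, deliberately off
print(time_point_mismatches(schema, soa))  # ['Visit 2']
```

*Only visits shown in the schematic are checked.*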

## 1.3 Schedule of Activities (SoA)

***The schedule below is provided as an example and should be modified as appropriate.***

*The schedule of activities must capture the procedures that will be accomplished at each study visit, and all contact, with study participants e.g., telephone contacts. This includes any tests that are used for eligibility, participant randomization or stratification, or decisions on study intervention discontinuation. Only include procedures that contribute to participant eligibility and study objectives and endpoints. Other procedures should be done sparingly and with consideration, as they may add unnecessary complexity and detract from recruitment.*

*Allowable windows should be stated for all visits. To determine the appropriate windows, consider feasibility and relevance of the visit time points to study endpoints (e.g., pharmacokinetic (PK) studies may allow little or no variation, with required time points measured in minutes or hours, whereas a 6-month follow-up visit might have a window of several weeks).*
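
*To show how a stated window translates into calendar dates, the following is a minimal sketch. It assumes Day 1 is the date of Visit 1, that there is no Day 0 (the example schedule in this section goes from Day -1 to Day 1), and that windows are symmetric and counted in calendar days. The function names and the start date are hypothetical.*

```python
from datetime import date, timedelta


def study_day_to_date(day1, study_day):
    """Hypothetical helper: convert a study day to a calendar date."""
    if study_day == 0:
        raise ValueError("no Day 0 under the assumed numbering")
    # Day 1 is offset 0; Day -1 is the calendar day before Day 1.
    offset = study_day - 1 if study_day > 0 else study_day
    return day1 + timedelta(days=offset)


def visit_window(day1, study_day, window_days):
    """Return the earliest and latest allowable dates (both inclusive)."""
    target = study_day_to_date(day1, study_day)
    margin = timedelta(days=window_days)
    return target - margin, target + margin


day1 = date(2015, 6, 23)  # hypothetical Visit 1 date
earliest, latest = visit_window(day1, 7, 1)  # Visit 2: Day 7 +/- 1
print(earliest, latest)  # 2015-06-28 2015-06-30
```

*A protocol that numbers the first visit as Day 0 would use the study day directly as the offset, so the convention is worth stating explicitly.*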

| Procedures | Screening (Day -7 to -1) | Visit 1 (Day 1) | Visit 2 (Day 7 ±1 day) | Visit 3 (Day 14 ±1 day) | Visit 4 (Day 21 ±1 day) | Visit 5 (Day 28 ±1 day) | Visit 6 (Day 35 ±1 day) | Visit 7 (Day 42 ±1 day) | Visit 8 (Day 49 ±1 day) | Visit 9 (Day 56 ±1 day) | Visit 10 (Day 63 ±1 day) | Visit 11 (Day 70 ±1 day) | Visit 12 (Day 77 ±1 day) | Visit 13, Final (Day 84 ±1 day) |
|---|:---:|:---:|:---:|:---:|:---:|:---:|:---:|:---:|:---:|:---:|:---:|:---:|:---:|:---:|
| Informed consent | X | | | | | | | | | | | | | |
| Demographics | X | | | | | | | | | | | | | |
| Medical history | X | | | | | | | | | | | | | |
| Randomization | | X | | | | | | | | | | | | |
| Administer study intervention | | X | | | X | | | X | | | X | | | |
| Concomitant medication review | X | X | X | X | X | X | X | X | X | X | X | X | X | X |
| Physical exam (including height and weight) | X | X | | | X | | | X | | | X | | | X |
| Vital signs | X | X | | | X | | | X | | | X | | | X |
| Height | X | | | | | | | | | | | | | |
| Weight | X | X | X | X | X | X | X | X | | | | | | |
| Performance status | X | X | X | X | X | X | X | X | | | | | | |
| Hematology | X | X | X | X | X | X | X | X | X | X | X | X | X | X |
| Serum chemistry^a^ | X | X | X | X | X | X | X | X | X | X | X | X | X | X |
| Pregnancy test^b^ | X | | | | | | | | | | | | | |
| EKG (as indicated) | X | | | | | | | | | | | | | |
| Adverse event review and evaluation | X | X | X | X | X | X | X | X | X | X | X | X | X | X |
| Radiologic/Imaging assessment | X | | | X | | | X | | | | | | | X |
| Other assessments (e.g., immunology assays, pharmacokinetic) | X | X | X | X | X | X | X | X | X | X | X | X | X | X |
| Complete Case Report Forms (CRFs) | X | X | X | X | X | X | X | X | X | X | X | X | X | X |

**Footnotes:**

^a^ Serum chemistry includes albumin, alkaline phosphatase, total bilirubin, bicarbonate, BUN, calcium, chloride, creatinine, glucose, LDH, phosphorus, potassium, total protein, AST, ALT, and sodium.

^b^ Serum pregnancy test (women of childbearing potential).
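
*Reading the schedule column by column gives the checklist for each visit. The following is a minimal sketch, assuming the schedule is a Markdown table with leading and trailing pipes and "X" as the only marker. The excerpt uses three rows of the example schedule with shortened headers; the function `procedures_by_visit` is hypothetical.*

```python
def procedures_by_visit(table):
    """Hypothetical helper: map each visit column to the procedures marked 'X'."""
    # Drop the empty strings produced by the leading and trailing pipes.
    rows = [[cell.strip() for cell in line.strip().split("|")[1:-1]]
            for line in table.strip().splitlines()]
    visits, body = rows[0][1:], rows[2:]  # rows[1] is the alignment row
    checklist = {visit: [] for visit in visits}
    for procedure, *marks in body:
        for visit, mark in zip(visits, marks):
            if mark == "X":
                checklist[visit].append(procedure)
    return checklist


excerpt = """
| Procedures | Screening | Visit 1 | Visit 2 |
|---|:---:|:---:|:---:|
| Informed consent | X | | |
| Randomization | | X | |
| Hematology | X | X | X |
"""
print(procedures_by_visit(excerpt)["Visit 1"])  # ['Randomization', 'Hematology']
```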

<Insert table>

# 2 INTRODUCTION

*No text is to be entered in this section; rather, it should be included under the relevant subheadings below.*

*The following subsections should include relevant background information and rationale for the clinical trial. This should be a brief overview (e.g., approximately 3-7 pages). Referring to the Investigator's Brochure (IB) for more detail is also appropriate.*

## 2.1 Study Rationale

*State the problem or question (e.g., describe the population, the disease, the current standard of care if one exists, and limitations of knowledge or available therapy) and the reason for conducting the clinical trial.*

<Insert text>

## 2.2 Background

*This section should include:*

- *A summary of findings from nonclinical in vitro or in vivo studies that have potential clinical significance*

- *A summary of relevant clinical research and any history of human use or exposure to the study intervention, including use in other countries, and clinical pharmacology studies*

- *Discussion of important literature and data that are relevant to the trial and that provide background for the trial (reference citations should be listed in **Section 11, References**)*

- *Applicable clinical, epidemiological, or public health background or context of the clinical trial*

- *Importance of the clinical trial and any relevant treatment issues or controversies*

<Insert text>

## 2.3 Risk/Benefit Assessment

*No text is to be entered in this section; rather, it should be included under the relevant subheadings below.*

*The following subsections should include a discussion of known risks and benefits, if any, to human participants.*

### 2.3.1 Known Potential Risks

*Include a discussion of known potential risks from either clinical or nonclinical studies. If a package insert or device labeling from a licensed or approved product is available, it should be used as the primary source of risk information. If the product is investigational, the IB should be the primary source of the risk information. In addition, relevant published literature can also provide relevant risk information. If the risk profile cannot be described from the package insert, device labeling, or the IB, the risk information discussion will result from published literature and should be included and referenced appropriately.*

*Describe any physical, psychological, social, legal, economic, or any other risks to participants by participating in the study that the Principal Investigator (PI) foresees, addressing each of the following:*

- *Immediate risks*

- *Long-range risks*

- *If risk is related to proposed procedures included in the protocol, describe alternative procedures that have been considered and explain why alternative procedures are not included*

<Insert text>

### 2.3.2 Known Potential Benefits

*Include a discussion of known potential benefits from either clinical or nonclinical studies. If a package insert or device labeling from a licensed or approved product is available, it should be used as the primary source of potential benefit information. If the product is investigational, the IB should be the primary source of the potential benefit information. In addition, relevant published literature can also provide potential relevant benefit information. If the potential benefit cannot be described from the package insert, device labeling, or the IB, the potential benefit information discussion will result from published literature and should be included and referenced appropriately.*

*Describe any physical, psychological, social, legal, or any other potential benefits to individual participants or society in general, as a result of participating in the study, addressing each of the following:*

- *Immediate potential benefits*

- *Long-range potential benefits*

*Note that payment to participants, whether as an inducement to participate or as compensation for time and inconvenience, is not considered a "benefit." Provision of incidental care is also not to be considered a benefit.*

<Insert text>

### 2.3.3 Assessment of Potential Risks and Benefits

*Include an assessment of known potential risks and benefits, addressing each of the following:*

- *Rationale for the necessity of exposing participants to risks and a summary of the ways that risks to participants were minimized in the study design*

- *Justification as to why the risks of participation in the study outweigh the value of the information to be gained*

<Insert text>

# 3 OBJECTIVES AND ENDPOINTS

*For purposes of registration and reporting to ClinicalTrials.gov, the terms Objectives and Endpoints as used in this template align with the terms Primary Purpose and Outcome Measures in ClinicalTrials.gov, respectively. Provide a description of the study objectives and endpoints, as well as a justification for selecting the particular endpoints, in the table format included below*. *This will provide clear articulation of how the selected primary and secondary endpoint(s) are linked to achieving the primary and secondary objectives and an explanation of why endpoint(s) were chosen.* *Data points collected in the study should support an objective or have a regulatory purpose. Therefore, careful consideration should be given prospectively to the amount of data needed to support the study's objectives.*

An objective is the purpose for performing the study in terms of the scientific question to be answered. Express each objective as a statement of purpose (e.g., to assess, to determine, to compare, to evaluate) and include the general purpose (e.g., efficacy, effectiveness, safety) and/or specific purpose (e.g., dose-response, superiority to placebo, effect of an intervention on disease incidence, disease severity, or health behavior).

*A study endpoint is a specific measurement or observation to assess the effect of the study variable (study intervention). Study endpoints should be prioritized and should correspond to the study objectives and hypotheses being tested. Give succinct, but precise definitions of the study endpoints used to address the study's primary objective and secondary objectives (e.g., specific laboratory tests that define safety or efficacy, clinical assessments of disease status, assessments of psychological characteristics, patient reported outcomes, behaviors or health outcomes). Include the study visits or time points at which data will be recorded or samples will be obtained. Describe how endpoint(s) will be adjudicated, if applicable.*

*Primary and secondary endpoints should be adjusted for multiplicity. If a claim is sought for the secondary endpoints, the statistical plan for adjustment for multiplicity should be aligned with those objectives.*
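
*Illustrative sketch, not protocol text: one way to adjust a family of endpoints for multiplicity is the Holm step-down procedure. The template does not prescribe this method; the function name `holm_adjust`, the endpoint names, the p-values, and the 0.05 alpha level are all hypothetical.*

```python
ALPHA = 0.05  # assumed familywise alpha level


def holm_adjust(p_values):
    """Return Holm step-down adjusted p-values for one family of endpoints."""
    m = len(p_values)
    adjusted = {}
    running_max = 0.0
    # Work from the smallest raw p-value to the largest.
    ordered = sorted(p_values.items(), key=lambda item: item[1])
    for rank, (name, p) in enumerate(ordered):
        # Multiply by the number of hypotheses not yet passed, cap at 1,
        # and carry the maximum forward so adjusted values never decrease.
        running_max = max(running_max, min(1.0, (m - rank) * p))
        adjusted[name] = running_max
    return adjusted


# Hypothetical endpoints and raw p-values.
raw = {"pain_score": 0.010, "function_score": 0.030, "rescue_use": 0.040}
adjusted = holm_adjust(raw)
significant = [name for name, p in adjusted.items() if p <= ALPHA]
print(significant)  # ['pain_score']
```

*All three hypothetical raw p-values are below 0.05, but only one remains significant after adjustment.*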


| OBJECTIVES | ENDPOINTS | JUSTIFICATION FOR ENDPOINTS |
|------------|-----------|----------------------------|
| **Primary** | | |
| *The primary objective is the main question. This objective generally drives statistical planning for the trial (e.g., calculation of the sample size to provide the appropriate power for statistical testing).* | *The primary endpoint(s) should be clearly specified and its importance and role in the analysis and interpretation of study results should be defined. The primary endpoint(s) is the basis for concluding that the study met its objective (e.g., "the study wins"). Often Phase 2 and 3 trials include primary objectives, and therefore primary endpoints, to demonstrate effectiveness. Generally, there should be just one primary endpoint that will provide a clinically relevant, valid, and reliable measure of the primary objective. Additional primary endpoints may require an adjustment to the sample size calculations and p-value threshold. However, this is not always the case. For example, in many trials of medical devices there are primary endpoints for both safety and effectiveness.* | *Briefly explain why the endpoint(s) were chosen. In a trial designed to establish efficacy, a primary endpoint should measure a clinically meaningful therapeutic effect or should have demonstrated ability to predict clinical benefit.* |
| **Secondary** | | |
| *The secondary objective(s) are goals that will provide further information on the use of the intervention.* | *Secondary endpoints should be clearly specified and may include, for example, endpoints related to efficacy, safety, or both. Secondary endpoints are those that may provide supportive information about the study intervention's effect on the primary endpoint or demonstrate additional effects on the disease or condition. It is recommended that the list of secondary endpoints be short, because the chance of demonstrating an effect on any secondary endpoint after appropriate correction for multiplicity becomes increasingly small as the number of endpoints increases.* | *Briefly explain why the endpoint(s) were chosen.* |
| **Tertiary/Exploratory** | | |
| *Tertiary/exploratory objective(s) serve as a basis for explaining or supporting findings of primary analyses and for suggesting further hypotheses for later research.* | *Exploratory endpoints should be specified. Exploratory endpoints may include clinically important events that are expected to occur too infrequently to show a treatment effect or endpoints that for other reasons are thought to be less likely to show an effect but are included to explore new hypotheses.* | *Briefly explain why the endpoint(s) were chosen.* |

*Endpoints that are not listed in an alpha-conserving plan will be considered exploratory.*
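
*Illustrative sketch, not protocol text: a fixed-sequence (hierarchical) test is one example of a plan that conserves alpha. Endpoints are tested in a prespecified order at the full alpha level, and formal testing stops at the first non-significant result. The choice of this method, the function name `fixed_sequence`, the endpoint names, and the p-values are assumptions made for illustration.*

```python
ALPHA = 0.05  # assumed alpha level


def fixed_sequence(order, p_values, alpha=ALPHA):
    """Label each endpoint under a prespecified fixed-sequence testing plan."""
    # Anything not listed in the plan stays exploratory.
    status = {name: "exploratory" for name in p_values}
    gate_open = True
    for name in order:
        if not gate_open:
            status[name] = "not formally tested"
        elif p_values[name] <= alpha:
            status[name] = "significant"
        else:
            # The first non-significant result closes the gate for later endpoints.
            status[name] = "not significant"
            gate_open = False
    return status


# Hypothetical plan and p-values; "biomarker" is not in the plan.
plan = ["primary", "key_secondary_1", "key_secondary_2"]
observed = {
    "primary": 0.012,
    "key_secondary_1": 0.080,
    "key_secondary_2": 0.003,
    "biomarker": 0.001,
}
result = fixed_sequence(plan, observed)
```

*In this example `key_secondary_2` cannot support a claim despite its small p-value, because the endpoint ranked ahead of it was not significant.*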


# 4 STUDY DESIGN

*No text is to be entered in this section; rather it should be included under the relevant subheadings below.*

## 4.1 Overall Design

*The scientific integrity of the trial and the credibility of the data from the trial depend substantially on the trial design. A description of the trial design should be consistent with the **Protocol Synopsis (Section 1.1)** and **Protocol Schema (Section 1.2)** and include:*

- *A statement of the hypothesis*

- *Phase of the trial*

- *A description of the type/design of trial to be conducted (e.g., randomized, placebo-controlled, double-blinded, parallel design, open-label, dose escalation, dose-ranging, adaptive, cluster randomized, group sequential, multi-regional, superiority or non-inferiority design)*

- *A description of methods to be used to minimize bias*

- *Dose escalation or dose-ranging details should be contained in **Section 6.1.2, Dosing and Administration***

- *The number of study groups/arms and study intervention duration*

- *Indicate if single site or multi-site*

- *Name of study intervention(s)*

- *Note if interim analysis is planned and refer to details in **Section 9.4.6, Planned Interim Analysis***

- *Note if the study includes any stratifications and if so, identify the stratification planned (e.g. sex, race/ethnicity, age, dose) and refer to details **in Section 9.4.7, Sub-Group Analyses***

- *Name of sub-studies, if any, included in this protocol*

<Insert text>

## 4.2 Scientific Rationale for Study Design

*Describe the rationale for the type and selection of control (e.g. placebo, active drug, dose-response, historical) and study design (e.g., non-inferiority as opposed to superiority). Discuss known or potential problems associated with the control group chosen in light of the specific disease and intervention(s) being studied.*

<Insert text>

## 4.3 Justification for Dose

*Provide a justification for the route of administration, planned maximum dosage, and dosing regimen, including starting dose, of the study intervention(s) and control product(s).*

<Insert text>

## 4.4 End of Study Definition

*A clinical trial is considered completed when participants are no longer being examined or the last participant's last study visit has occurred.*

*Example text provided as a guide, customize as needed:*

[A participant is considered to have completed the study if he or she has completed all phases of the study, including the last visit or the last scheduled procedure shown in the Schedule of Activities (SoA), Section 1.3.

The end of the study is defined as completion of the last visit or procedure shown in the SoA in the trial globally.]

<Insert text>

# 5 STUDY POPULATION

No text is to be entered in this section; rather it should be included under the relevant subheadings below.

The following subsections should include a description of the study population and participant recruitment. The study population should be appropriate for clinical trial phase and the development stage of the study intervention. Given the continuing challenges in achieving clinically relevant demographic inclusion in clinical trials, it is important to focus on clinically relevant potential participants at the earliest stages of protocol development. Therefore, it is essential that the population's characteristics be considered during the trial planning phase to ensure the trial can adequately meet its objectives and provide evidence for the total population that will potentially utilize the study intervention under evaluation (e.g., elderly and pediatric populations, women, and minorities).

Use the following guidelines when developing participant eligibility criteria to be listed in **Sections 5.1 Inclusion Criteria and 5.2 Exclusion Criteria**:

- The eligibility criteria should provide a definition of participant characteristics required for study entry/enrollment.

- If participants require screening, distinguish between screening participants vs enrolling participants. Determine if screening procedures will be performed under a separate screening consent form.

- The risks of the study intervention should be considered in the development of the inclusion/exclusion criteria so that risks are minimized.

- The same criterion should not be listed as both an inclusion and exclusion criterion (e.g., do not state age >18 years old as an inclusion criterion and age ≤18 years old as an exclusion criterion).

- Identify specific laboratory tests or clinical characteristics that will be used as criteria for enrollment or exclusion.

- If reproductive status (e.g., pregnancy, lactation, reproductive potential) is an eligibility criterion, provide specific contraception requirements (e.g., licensed hormonal or barrier methods).

- If you have more than one study population, please define the common inclusion and exclusion criteria followed by the specific inclusion and exclusion criteria for each subpopulation.
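
*Illustrative sketch, not protocol text: the guidelines above imply that a candidate is eligible only if every inclusion criterion is met and no exclusion criterion is met, with common criteria applied alongside those for the subpopulation. The names `CriteriaSet` and `screen`, the candidate fields, and every threshold are hypothetical.*

```python
from dataclasses import dataclass, field


@dataclass
class CriteriaSet:
    """Named rules; each rule takes a candidate record and returns a bool."""
    inclusion: dict = field(default_factory=dict)
    exclusion: dict = field(default_factory=dict)


def screen(candidate, *criteria_sets):
    """Return the reasons for ineligibility; an empty list means eligible."""
    reasons = []
    for criteria in criteria_sets:
        # Every inclusion rule must hold.
        reasons += [f"inclusion not met: {name}"
                    for name, rule in criteria.inclusion.items() if not rule(candidate)]
        # No exclusion rule may hold.
        reasons += [f"exclusion met: {name}"
                    for name, rule in criteria.exclusion.items() if rule(candidate)]
    return reasons


# Hypothetical criteria. Age appears once, as an inclusion criterion only.
common = CriteriaSet(
    inclusion={"consent signed": lambda c: c["consent"],
               "age 18 to 65": lambda c: 18 <= c["age"] <= 65},
    exclusion={"febrile illness": lambda c: c["febrile"]},
)
cohort_b = CriteriaSet(
    inclusion={"lab result 4.0 to 10.0": lambda c: 4.0 <= c["lab"] <= 10.0},
)

candidate = {"consent": True, "age": 42, "febrile": False, "lab": 11.2}
print(screen(candidate, common, cohort_b))
# ['inclusion not met: lab result 4.0 to 10.0']
```

*Returning the failed criteria, rather than a single yes or no, keeps the reason for ineligibility available for screen failure records.*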

## 5.1 Inclusion Criteria

Inclusion criteria are characteristics that define the population under study, e.g., those criteria that every potential participant must satisfy, to qualify for study entry. Provide a statement that individuals must meet all of the inclusion criteria in order to be eligible to participate in the study and then list each criterion. Women and members of minority groups must be included in accordance with the NIH Policy on Inclusion of Women and Minorities as Participants In Research Involving Human Subjects.

Some criteria to consider for inclusion are: provision of appropriate consent and assent, willingness and ability to participate in study procedures, age range, health status, specific clinical diagnosis or symptoms, background medical treatment, laboratory ranges, and use of appropriate contraception. Additional criteria should be included as appropriate for the study design and risk.

Example text provided as a guide, customize as needed:

[In order to be eligible to participate in this study, an individual must meet all of the following criteria:

1.  Provision of signed and dated informed consent form

2.  Stated willingness to comply with all study procedures and availability for the duration of the study

3.  Male or female, aged <specify range>

4.  In good general health as evidenced by medical history or diagnosed with <specify condition/disease> or exhibiting <specify clinical signs or symptoms or physical/oral examination findings>

5.  <Specify laboratory test> results between <specify range>

6.  Ability to take oral medication and be willing to adhere to the <study intervention> regimen

7.  For females of reproductive potential: use of highly effective contraception for at least 1 month prior to screening and agreement to use such a method during study participation and for an additional <specify duration> weeks after the end of <study intervention> administration

8.  For males of reproductive potential: use of condoms or other methods to ensure effective contraception with partner

9.  Agreement to adhere to Lifestyle Considerations (see section 5.3) throughout study duration]

<Insert text>

## 5.2 Exclusion Criteria

Exclusion criteria are characteristics that make an individual ineligible for study participation. Provide a statement that all individuals meeting any of the exclusion criteria at baseline will be excluded from study participation and then list each criterion. If specific populations are excluded (e.g., elderly or pediatric populations, women or minorities), provide a clear and compelling rationale and justification, to establish that inclusion is inappropriate with respect to the health of the participants or the purpose of the research. Limited English proficiency cannot be an exclusion criterion.

Some criteria to consider for exclusion are: pre-existing conditions or concurrent diagnoses, concomitant use of other medication(s) or devices, known allergies, other factors that would cause harm or increased risk to the participant or close contacts, or preclude the participant's full adherence with or completion of the study. Additional criteria should be included as appropriate for the study design and risk.

*Include a statement regarding equitable selection or justification for excluding a specific population.*

*Example text provided as a guide, customize as needed (including adding a statement about equitable selection):*

[An individual who meets any of the following criteria will be excluded from participation in this study:

1.  Current use of <specify disallowed concomitant medications>

2.  Presence of <specific devices (e.g., cardiac pacemaker)>

3.  Pregnancy or lactation

4.  Known allergic reactions to components of the <study intervention>, <specify components/allergens>

5.  Febrile illness within <specify time frame*>*

6.  Treatment with another investigational drug or other intervention within *<*specify time frame*>*

7.  Current smoker or tobacco use within *<*specify timeframe*>*

8.  < Specify any condition(s) or diagnosis, both physical or psychological, or physical exam finding that precludes participation>]

<Insert text>

## 5.3 Lifestyle Considerations

*Include content in this section if applicable; otherwise, note as not applicable.*

*Describe any restrictions during any part of the study pertaining to lifestyle and/or diet (e.g., food and drink restrictions, timing of meals relative to dosing, intake of caffeine, alcohol, or tobacco, or limits on activity), and considerations for household contacts. Describe what action will be taken if prohibited medications, treatments, or procedures are indicated for care (e.g., early withdrawal).*

*Example text provided as a guide, customize as needed:*

[During this study, participants are asked to:

- Refrain from consumption of red wine, Seville oranges, grapefruit or grapefruit juice, [pomelos, exotic citrus fruits, grapefruit hybrids, or fruit juices] from [X days] before the start of <study intervention> until after the final dose.

- Abstain from caffeine- or xanthine-containing products (e.g., coffee, tea, cola drinks, and chocolate) for [x hours] before the start of each dosing session until after collection of the final pharmacokinetic (PK) and/or pharmacodynamic sample.

- Abstain from alcohol for 24 hours before the start of each dosing session until after collection of the final PK and/or pharmacodynamic sample.

- Participants who use tobacco products will be instructed that use of nicotine-containing products (including nicotine patches) will not be permitted while they are in the clinical unit.

- Abstain from strenuous exercise for [x hours] before each blood collection for clinical laboratory tests. Participants may participate in light recreational activities during studies (e.g., watching television, reading).

- Minimize interactions with household contacts who may be immunocompromised.]

<Insert text>

## 5.4 Screen Failures

Participants who are consented to participate in the clinical trial, who do not meet one or more criteria required for participation in the trial during the screening procedures, are considered screen failures. Indicate how screen failures will be handled in the trial, including conditions and criteria upon which re-screening is acceptable, when applicable.

Example text provided as a guide, customize as needed:

[Screen failures are defined as participants who consent to participate in the clinical trial but are not subsequently randomly assigned to the study intervention or entered in the study. A minimal set of screen failure information is required to ensure transparent reporting of screen failure participants, to meet the Consolidated Standards of Reporting Trials (CONSORT) publishing requirements and to respond to queries from regulatory authorities. Minimal information includes demography, screen failure details, eligibility criteria, and any serious adverse event (SAE).

Individuals who do not meet the criteria for participation in this trial (screen failure) because of a <specify modifiable factor> may be rescreened. Rescreened participants should be assigned the same participant number as for the initial screening.]

<Insert text>

## 5.5 Strategies for Recruitment and Retention

Identify general strategies for participant recruitment and retention. This section may refer to a separate detailed recruitment and retention plan in the manual of procedures (MOP) and site specific plans could be included in a site-specific standard operating procedure (SOP). Consider inclusion of the information below either in this section or the MOP.

- *Target study sample size by gender, race and ethnicity, and age; identify anticipated number to be screened including women and minorities in order to reach the target enrollment* (should be consistent with information contained in **Section 9.2, Sample Size Determination**)

- Anticipated accrual rate

- Anticipated number of sites and participants to be enrolled from the U.S. and outside the U.S.

- Source of participants *(e.g., inpatient hospital setting, outpatient clinics, student health service, or general public)*

- Recruitment venues

- How potential participants will be identified and approached

- Types of recruitment strategies planned (e.g. patient advocacy groups, national newspaper, local flyers; social media, specific names of where advertisements may be planned are not needed)

- If the study requires long-term participation, describe procedures that will be used to enhance participant retention (e.g., multiple methods for contacting participants, visit reminders, incentives for visit attendance).

- *Specific strategies that will be used to recruit and retain historically under-represented populations in order to meet target sample size and* conform with the NIH Policy on Inclusion of Women and Minorities as Participants In Research Involving Human Subjects. Include the number of women and minorities expected to be recruited, or provide justification on those rare occasions where women and/or minorities will not be recruited.

  In addition, this section should address:

- If appropriate, include justification for inclusion of vulnerable participants and recruitment strategy. Vulnerable participants include, but are not limited to pregnant women, those who lack consent capacity, including the mentally ill, prisoners, cognitively impaired participants, children, and employee volunteers. Include safeguards for protecting vulnerable populations. Please refer to OHRP guidelines when choosing the study population. Note that these regulations apply if any participants are members of the designated population, even if it is not the target population (e.g., if a participant becomes a prisoner during the study).

- *If participants will be compensated or provided any incentives* (e.g. vouchers, gift cards,) *for study participation, describe amount, form and timing of such compensation in relation to study activities (include financial and non-financial incentives). Describe who will receive incentives (if not the participant). For example, if minors, state whether the minor or the parent/guardian will receive the incentive. If incapacitated adults, state if payment will be provided to the participant or to a legally authorized representative or guardian.*
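
*Illustrative sketch, not protocol text: the anticipated number to be screened and the accrual period can be estimated from the target sample size. This assumes a constant screen failure rate and a constant per-site accrual rate; the function names and all numbers are hypothetical.*

```python
import math
from fractions import Fraction


def number_to_screen(target, screen_fail_pct):
    """Participants to screen so the expected number enrolled reaches target."""
    # Fraction avoids floating-point error before rounding up.
    return math.ceil(Fraction(target * 100, 100 - screen_fail_pct))


def accrual_months(target, sites, per_site_per_month):
    """Whole months needed to enroll target at a constant accrual rate."""
    return math.ceil(Fraction(target) / (sites * Fraction(per_site_per_month)))


# Hypothetical enrollment targets and an assumed 20% screen failure rate.
targets = {"women": 110, "men": 90}
to_screen = {group: number_to_screen(n, 20) for group, n in targets.items()}
months = accrual_months(sum(targets.values()), sites=8, per_site_per_month=2)
print(to_screen, months)  # {'women': 138, 'men': 113} 13
```

*Rounding up within each group keeps each subgroup target reachable; use group-specific screen failure rates where they are expected to differ.*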

<Insert text>

# 6 STUDY INTERVENTION

No text is to be entered in this section; rather it should be included under the relevant subheadings below.

*The following subsections should describe the study intervention that is being tested for safety and effectiveness in the clinical trial, and any control product being used in the trial. The study intervention may be a drug (including a biological product), imaging intervention, or device subject to regulation under the Federal Food, Drug, and Cosmetic Act that is intended for administration to humans or use in humans, and that has been or has not yet been approved by the Food and Drug Administration (FDA). This also includes a product with a marketing authorization when used or assembled (formulated or packaged) in a way different from the approved form, when used for an unapproved indication or when used to gain further information about an approved use.*

*If multiple study interventions are to be evaluated in the trial, **Section 6.1*** ***Study Intervention(s) Administration** and **Section 6.2 Preparation/Handling/Storage/Accountability** and their accompanying subsections, should clearly differentiate between each product. Address placebo or control product within each part of **Section 6.1** and **Section 6.2**. If the control product is handled differently than the study intervention, be sure to state how they are each handled, separately. If the control product is handled the same as the study intervention, state as such. **In addition, all sections may not be relevant for the trial. If not relevant, note as not applicable in that section.***

## 6.1 Study Intervention(s) Administration

*No text is to be entered in this section; rather it should be included under the relevant subheadings below.*

### 6.1.1 Study Intervention Description

*Describe the study intervention(s) and control product. Product information can usually be obtained from the:*

- *IB for an investigational drug or biologic*

- *Package insert for a licensed or approved drug or biologic or device labeling for a licensed device*

- *Proposed labeling and/or material safety data sheet (MSDS) for an investigational device*

- *Final labeling for a marketed device*

*In addition:*

- *If a device study is being conducted under an IDE and is determined to be non-significant risk, such that only abbreviated IDE requirements apply, provide justification here.*

- *Indicate if the study intervention is commercially available and is being used in accordance with approved labeling. For a device, note if any modifications have been performed for the study.*

- *If conducting a study with a device, the following information should be included:*

  - *Device size(s)*

  - *Device model(s)*

  - *Description of each component*

  - *Device settings and programming (if applicable)*

  - *Duration of implant or exposure (if applicable)*

  - *Frequency of exposure (if applicable)*

  - *If a device has not been approved or cleared for the indications the protocol is designed to investigate, then a summary/report of test validation studies should accompany this protocol*

<Insert text>

### 6.1.2 Dosing and Administration

*Describe the procedures for selecting each participant's dose of study intervention and control product. For drugs, that includes the timing of dosing (e.g., time of day, interval), the duration (e.g., the length of time study participants will be administered the study intervention), the planned route of administration (e.g., oral, nasal, intramuscular), and the relation of dosing to meals.*

*State the starting dose and schedule of the study intervention and control product, including the maximum and minimum duration for those participants who continue in the study. For example, in some oncology trials for participants with no available therapeutic alternatives, intervention continues even after disease progression. In this instance, consider alternative designs that enable participants to roll over to a continued treatment arm, and include appropriate instructions to guide this implementation.*

*If applicable, describe the dose escalation scheme and dose regimen (using exact dose, rather than percentages). State any minimum period required before a participant's dose might be raised to the next higher dose or dose range. If applicable, the protocol should state the conditions under which a dose change will be made, particularly in regard to failure to respond or to toxic or untoward changes in stipulated indicators (e.g., white blood cell count in cancer chemotherapy). Address dose modifications for specific abnormal laboratory values of concern or other adverse events (AEs) that are known to be associated with the planned study intervention. The protocol must state explicitly the dose-limiting effects that are anticipated. Provide criteria that will be used to determine dose escalations. If a participant is responding positively to the intervention, the protocol should specify whether study intervention administration would progress to still higher doses. If appropriate, provide a dose de-escalation schema with intervention modifications. Do not restate reasons for withdrawal of participants. Cross-reference relevant sections, as appropriate.*
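
*Illustrative sketch, not protocol text: explicit escalation criteria can be written as a decision rule over exact doses. This example uses a simplified cohort-level 3+3 rule, which is only one possible scheme and is not required by this template. The dose levels, the function name `next_step`, and its parameters are hypothetical, and rules for declaring a maximum tolerated dose are omitted.*

```python
DOSE_LEVELS_MG = [10, 20, 40, 80]  # hypothetical exact doses


def next_step(level, treated, dlts, highest_allowed=None):
    """Return (action, next dose in mg) under a simplified 3+3 rule.

    level: index of the current dose; treated: 3 or 6 evaluable participants;
    dlts: participants with a dose-limiting toxicity at this level;
    highest_allowed: index of the highest level not yet found too toxic.
    """
    if treated not in (3, 6):
        raise ValueError("rule is defined for cohorts of 3 or 6")
    if highest_allowed is None:
        highest_allowed = len(DOSE_LEVELS_MG) - 1
    if dlts >= 2:
        # Too toxic: step down, or stop if already at the lowest dose.
        if level == 0:
            return "stop", None
        return "de-escalate", DOSE_LEVELS_MG[level - 1]
    if treated == 3 and dlts == 1:
        # One DLT in three: treat three more at the same dose.
        return "expand to 6", DOSE_LEVELS_MG[level]
    if level >= highest_allowed:
        return "hold", DOSE_LEVELS_MG[level]
    # 0 of 3, or at most 1 of 6: move to the next higher dose.
    return "escalate", DOSE_LEVELS_MG[level + 1]


print(next_step(level=1, treated=3, dlts=1))  # ('expand to 6', 20)
```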

*Any specific instructions to study participants about when or how to prepare and take the dose(s) should be described, including how delayed or missed doses should be handled. Include any specific instructions or safety precautions for administration of the study intervention. Discuss the maximum hold time once thawed/mixed, if appropriate, before administration.*

*While much of the above section is specific to drugs, similar considerations apply to certain devices. For example, some devices have adjustable settings including those related to energy delivery to participants. Other devices must be sized correctly for individual participants. Similar to the discussion above for dosage of drugs, such considerations should be described for devices, as applicable.*

<Insert text>

## 6.2 Preparation/Handling/Storage/Accountability

*No text is to be entered in this section; rather it should be included under the relevant subheadings below.*

### 6.2.1 Acquisition and accountability

*State how the study intervention and control product will be provided to the investigator. Describe plans about how and by whom the study intervention will be distributed, including participation of a drug repository or pharmacy, and plans for disposal of expired or return of unused product. Detailed information may be provided in a MOP or a separate SOP.*
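
*Illustrative sketch, not protocol text: accountability can be checked by reconciling a site's ledger for one lot against a physical count. The `LotLedger` fields and the unit counts are hypothetical and would need to match the categories in the site's own accountability log.*

```python
from dataclasses import dataclass


@dataclass(frozen=True)
class LotLedger:
    """Hypothetical unit counts for one lot at one site."""
    received: int
    dispensed: int
    returned_by_participants: int
    destroyed: int
    returned_to_sponsor: int

    def expected_on_hand(self):
        # Units coming in minus units going out.
        units_in = self.received + self.returned_by_participants
        units_out = self.dispensed + self.destroyed + self.returned_to_sponsor
        return units_in - units_out

    def discrepancy(self, physical_count):
        # Negative means units are missing; positive means surplus units.
        return physical_count - self.expected_on_hand()


lot = LotLedger(received=100, dispensed=60, returned_by_participants=8,
                destroyed=5, returned_to_sponsor=3)
print(lot.expected_on_hand(), lot.discrepancy(39))  # 40 -1
```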

<Insert text>

### 6.2.2 Formulation, Appearance, Packaging, and Labeling

*Describe the formulation, appearance, packaging, and labeling of the study intervention and control product, as supplied. Information in this section can usually be obtained from the IB or the package insert, or device labeling. This section should include the name of the manufacturer of the study intervention and control product.*

<Insert text>

### 6.2.3 Product Storage and Stability

*Describe storage and stability requirements (e.g., protection from light, temperature, humidity) for the study intervention and control product. For studies in which multi-dose vials are used, provide additional information regarding stability and expiration time after initial use (e.g., once the seal is broken).*
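
*Illustrative sketch, not protocol text: for a multi-dose vial, the discard time can be taken as the earlier of the labeled expiration and the end of the in-use period. The function name `discard_after`, the dates, and the 6-hour in-use period are assumptions; the actual period should come from the product's stability information.*

```python
from datetime import datetime, timedelta


def discard_after(label_expiry, first_opened, in_use_period):
    """Return the earlier of the labeled expiry and the end of the in-use period."""
    return min(label_expiry, first_opened + in_use_period)


# Hypothetical vial with an assumed 6-hour in-use period.
deadline = discard_after(
    label_expiry=datetime(2030, 6, 30, 23, 59),
    first_opened=datetime(2030, 6, 1, 9, 0),
    in_use_period=timedelta(hours=6),
)
print(deadline)  # 2030-06-01 15:00:00
```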

<Insert text>

### 6.2.4 Preparation

*Describe the preparation of the study intervention and control product, including any preparation required by study staff and/or study participants. Include thawing, diluting, mixing, and reconstitution/preparation instructions in this section, as appropriate, or within a MOP or SOP. For devices, include any relevant assembly or use instructions.*

<Insert text>

## 6.3 Measures to Minimize Bias: Randomization and Blinding

*This section should contain a description of randomization and blinding procedures (if applicable to the study design). It should include text or a table that describes how study participants will be assigned to study groups, without being so specific that blinding or randomization might be compromised (e.g., the ratio between intervention and placebo groups may be stated). If adaptive randomization or other methods of covariate balancing/minimization are employed, include a cross-reference to the methods of analysis in **Section 9, Statistical Considerations**. In addition, details regarding the implementation of procedures to minimize bias should be included in this section. DO NOT include details that might compromise these strategies. Design techniques to avoid bias can be found in the ICH Guidance for Industry E9 Statistical Principles for Clinical Trials.*
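
*Illustrative sketch, not protocol text: stratified permuted-block randomization with varying block sizes is one common way to assign participants in a fixed ratio. The template does not require this method; the function name `block_schedule`, the strata, the block sizes, and the seed are hypothetical.*

```python
import random


def block_schedule(n_min, arms, block_sizes, rng):
    """Return at least n_min assignments built from complete shuffled blocks."""
    if any(size % len(arms) for size in block_sizes):
        raise ValueError("each block size must be a multiple of len(arms)")
    schedule = []
    while len(schedule) < n_min:
        # Varying the block size makes the next assignment harder to predict.
        size = rng.choice(block_sizes)
        block = list(arms) * (size // len(arms))
        rng.shuffle(block)
        schedule.extend(block)
    return schedule


# Hypothetical 1:1 ratio; ["A", "A", "B"] would give 2:1.
rng = random.Random(20240101)  # hypothetical seed for reproducibility
strata = ["site 1, age < 65", "site 1, age >= 65"]
schedules = {s: block_schedule(20, ["A", "B"], [2, 4, 6], rng) for s in strata}
```

*The allocation ratio may appear in the protocol, but block sizes, the seed, and the generated schedule are the kind of detail that could compromise randomization and should be kept out of it.*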

*Plans for the maintenance of trial randomization codes and appropriate blinding for the study should be discussed. The timing and procedures for planned and unplanned breaking of randomization codes should be included. Include a statement regarding when unblinding may occur and who may unblind. Provide the criteria for breaking the study blind or participant code. Discuss the circumstances in which the blind would be broken for an individual or for all participants (e.g., for serious adverse events (SAEs)). Indicate to whom the intentional and unintentional breaking of the blind should be reported.*

*Sometimes blinding is attempted but is known to be imperfect because of obvious effects related to study intervention or control product in some participants (e.g., dry mouth, bradycardia, fever, injection site reactions, and changes in laboratory data). Such problems or potential problems should be identified and, if there are plans to assess the magnitude of the problem or manage it, these should be described (e.g., having endpoint measurements carried out by study staff shielded from information that might reveal study group assignment).*
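
*Illustrative sketch, not protocol text: one way to assess the magnitude of imperfect blinding is to ask participants to guess their assignment and compute Bang's blinding index for each arm. The template does not name this method; the function name `blinding_index` and the counts are hypothetical, and only the point estimate is shown.*

```python
def blinding_index(correct, incorrect, dont_know):
    """Bang's blinding index for one arm, ranging from -1 to 1."""
    total = correct + incorrect + dont_know
    if total == 0:
        raise ValueError("no responses recorded")
    # "Don't know" answers count in the denominator only.
    return (correct - incorrect) / total


# Hypothetical guesses from 100 participants per arm.
intervention = blinding_index(correct=45, incorrect=15, dont_know=40)
control = blinding_index(correct=30, incorrect=28, dont_know=42)
print(intervention, control)  # 0.3 0.02
```

*Values near 0 are consistent with random guessing, positive values suggest more correct guesses than chance, and negative values suggest guesses of the opposite assignment.*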

*If the study allows for some investigators to remain unblinded (e.g., to allow them to adjust medication), the means of shielding other investigators should be explained. Describe efforts to ensure that the study intervention and control/placebo are as indistinguishable as possible. Measures to prevent unblinding by laboratory measurements, if used, should be described.*

*Describe plans to manage and report inadvertent unblinding. If blinding is considered unnecessary to reduce bias for some or all of the observations, this should be explained (e.g., use of a random-zero sphygmomanometer eliminates possible observer bias in reading blood pressure, and Holter tapes are often read by automated systems that are presumably immune to observer bias). If blinding is considered desirable but not feasible, the reasons and implications should be discussed.*

<Insert text>

## 6.4 Study Intervention Compliance

*Define how adherence to the protocol (e.g., administration of study intervention, use of device) will be assessed and, if applicable, verified (e.g., plasma assays, electronic monitoring devices, daily diaries). Include a discussion of which documents must be completed (e.g., participant drug log) and which source documents/records will be used to calculate study intervention compliance.*
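
*Illustrative sketch, not protocol text: for an oral product, compliance can be calculated from a pill count. This assumes that unreturned units were taken; the function name `compliance_pct`, the counts, and the 80% to 120% acceptable range are hypothetical.*

```python
def compliance_pct(dispensed, returned, units_per_day, days):
    """Units presumed taken as a percentage of units expected to be taken."""
    expected = units_per_day * days
    if expected <= 0:
        raise ValueError("expected units must be positive")
    # Assumption: every unit not returned was taken as directed.
    return 100 * (dispensed - returned) / expected


# Hypothetical visit: 60 dispensed, 8 returned, 2 units daily for 28 days.
pct = compliance_pct(dispensed=60, returned=8, units_per_day=2, days=28)
within_range = 80 <= pct <= 120  # assumed acceptable range
print(round(pct, 1), within_range)  # 92.9 True
```

*A pill count cannot confirm that doses were actually taken, which is why verification methods such as plasma assays or electronic monitoring may also be needed.*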

<Insert text>

## 6.5 Concomitant Therapy

*Include content in this section if applicable; otherwise, note as not applicable.*

*This section should be consistent with the medication restrictions in the inclusion/exclusion criteria previously listed. Describe the data that will be recorded related to permitted concomitant medications, supplements, complementary and alternative therapies, treatments, and/or procedures. Include details about when the information will be collected (e.g., screening, all study visits). Describe how allowed concomitant therapy might affect the outcome (e.g., drug-drug interaction, direct effects on the study endpoints) and how the independent effects of concomitant and study interventions could be ascertained.*

*Example text provided as a guide, customize as needed:*

[For this protocol, a prescription medication is defined as a medication that can be prescribed only by a properly authorized/licensed clinician. Medications to be reported in the Case Report Form (CRF) are concomitant prescription medications, over-the-counter medications and supplements.]

<Insert text>

### 6.5.1 Rescue Medicine

*Include content in this section if applicable; otherwise, note as not applicable.*

*List all medications, treatments, and/or procedures that may be provided during the study for "rescue therapy" and relevant instructions about administration of rescue medications.*

*Example text provided as a guide, customize as needed:*

[The study site <will/will not> supply <specify type> rescue medication that will be <provided by the sponsor/obtained locally>. The following rescue medications may be used <specify name(s)>.

Although the use of rescue medications is allowable <at any time during the study>, the use of rescue medications should be delayed, if possible, for at least <insert timeframe> following the administration of <study intervention>. The date and time of rescue medication administration as well as the name and dosage regimen of the rescue medication must be recorded.]
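*Recording the date and time of each rescue dose makes it possible to flag doses given before the preferred delay has elapsed. The following is a minimal sketch of such a check; the `RescueDose` record, the function name, the medication details, and the 2-hour delay are hypothetical, and the delay is assumed to run from the most recent administration of study intervention.*

```python
from dataclasses import dataclass
from datetime import datetime, timedelta


@dataclass
class RescueDose:
    """Hypothetical record of the items the example text requires."""
    name: str
    regimen: str
    given_at: datetime


def given_before_delay(rescue: RescueDose, dose_times: list[datetime],
                       min_delay: timedelta) -> bool:
    """Return True if rescue was given sooner than min_delay after the last dose."""
    prior = [t for t in dose_times if t <= rescue.given_at]
    if not prior:
        return False  # No study intervention given yet, so no delay applies.
    # Assumption: the delay is measured from the most recent prior dose.
    return rescue.given_at - max(prior) < min_delay


doses = [datetime(2024, 1, 10, 8, 0), datetime(2024, 1, 11, 8, 0)]
rescue = RescueDose("rescue drug A", "1 tablet", datetime(2024, 1, 11, 9, 15))
print(given_before_delay(rescue, doses, timedelta(hours=2)))  # True
```

*Because the delay applies only "if possible," a flagged dose would presumably be reviewed rather than treated automatically as a deviation.*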

<Insert text>

# 7 STUDY INTERVENTION DISCONTINUATION AND PARTICIPANT DISCONTINUATION/WITHDRAWAL

*No text is to be entered in this section; rather it should be included under the relevant subheadings below.*

*Participants may withdraw voluntarily from the study, or the PI may discontinue a participant from the study. This section should state which adverse events would result in discontinuation of study intervention or participant discontinuation/withdrawal. Participants may also discontinue the study intervention but remain in the study for follow-up, especially for safety and efficacy study endpoints (if applicable). Consider requiring separate documentation for study intervention discontinuation and for participant discontinuation/withdrawal from the study. In addition, a dedicated Case Report Form (CRF) page should capture the date of, and the specific underlying reason for, discontinuation of study intervention or participant discontinuation/withdrawal.*

## 7.1 Discontinuation of Study Intervention

Describe the criteria for discontinuing the study intervention (e.g., halting rules), including any monitoring test(s) and associated clinical decision point(s). Include reasons for temporary discontinuation of the study intervention (e.g., type and quantity of adverse events), clearly stating the length of time, if applicable, and describe the data to be collected at the time of study intervention discontinuation and approaches for restarting administration of or rechallenging with study intervention.

Describe efforts that will be made to continue follow-up of participants who discontinue the study intervention, but remain in the study for follow-up, especially for safety and efficacy study endpoints (if applicable). Reasonable efforts must be made to undertake protocol-specified safety follow-up procedures to capture adverse events (AE), serious adverse events (SAE), and unanticipated problems (UPs).

Example text provided as a guide, customize as needed:

[Discontinuation from <study intervention> does not mean discontinuation from the study, and remaining study procedures should be completed as indicated by the study protocol. If a clinically significant finding is identified (including, but not limited to changes from baseline) after enrollment, the investigator or qualified designee will determine if any change in participant management is needed. Any new clinically relevant finding will be reported as an adverse event (AE).

The data to be collected at the time of study intervention discontinuation will include the following:

- <Describe the procedures and data to be collected, as well as any follow-up evaluations>]

<Insert text>

## 7.2 Participant Discontinuation/Withdrawal from the Study

*Provide a list of reasons participation may be discontinued. It may be appropriate to provide distinct discontinuation criteria for participants and cohorts. If so, list the two sets of criteria separately and state the distinction between them clearly. Also note that participants may withdraw voluntarily from the study or discontinue the study intervention at any time. However, investigators should seek to minimize participant discontinuation/withdrawal from the study except for safety reasons.*

*In studies of implantable devices, discuss any pertinent information that will be provided to withdrawn or discontinued participants (e.g., whether and how the device can be removed, how to replace batteries, how to obtain replacement parts, whom to contact). In addition, it is important to capture the reason for withdrawal or discontinuation, as this may affect inclusion of participant data in the analysis of results (see **Section 9, Statistical Analyses**).*

*This section should discuss replacement of participants who withdraw or discontinue early, if replacement is allowed. It should not discuss how these participants will be handled in the analysis of study data; that should be captured in **Section 9, Statistical Analyses**.*

*Example text provided as a guide, customize as needed:*

[Participants are free to withdraw from participation in the study at any time upon request.

An investigator may discontinue or withdraw a participant from the study for the following reasons:

- Pregnancy

- Significant study intervention non-compliance

- If any clinical adverse event (AE), laboratory abnormality, or other medical condition or situation occurs such that continued participation in the study would not be in the best interest of the participant

- Disease progression which requires discontinuation of the study intervention

- If the participant meets an exclusion criterion (either newly developed or not previously recognized) that precludes further study participation

- Participant unable to receive <study intervention> for [x] days/weeks.]

The reason for participant discontinuation or withdrawal from the study will be recorded on the <specify> Case Report Form (CRF). Subjects who sign the informed consent form and are randomized but do not receive the study intervention may be replaced. Subjects who sign the informed consent form, and are randomized and receive the study intervention, and subsequently withdraw, or are withdrawn or discontinued from the study, <will> *or* <will not> be replaced.]
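*The replacement rule in the example text can be read as a short decision sequence for a participant who signed the informed consent form, was randomized, and has left the study. The sketch below is one possible reading; the function and parameter names are hypothetical, and `replace_after_dosing` stands in for the will/will not choice.*

```python
def may_replace(received_intervention: bool, replace_after_dosing: bool) -> bool:
    """Hypothetical replacement check for a consented, randomized participant who has left the study."""
    if not received_intervention:
        return True  # Randomized but never received the study intervention.
    # Received the study intervention: depends on the protocol's will/will not choice.
    return replace_after_dosing


print(may_replace(False, replace_after_dosing=False))  # True
print(may_replace(True, replace_after_dosing=False))   # False
```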

<Insert text>

## 7.3 Lost to Follow-Up

The protocol should describe the nature and duration of study follow-up. Validity of the study is a potential issue when participants are lost to follow-up, as information that is important to the endpoint evaluation is then lost. Participants are considered lost to follow-up when they stop reporting to scheduled study visits and cannot be reached to complete all protocol-required study procedures. Describe the plans to minimize loss to follow-up and missing data.

Example text provided as a guide, customize as needed:

[A participant will be considered lost to follow-up if he or she fails to return for <specify number of visits> scheduled visits and is unable to be contacted by the study site staff.

The following actions must be taken if a participant fails to return to the clinic for a required study visit:

- The site will attempt to contact the participant and reschedule the missed visit <specify time frame> and counsel the participant on the importance of maintaining the assigned visit schedule and ascertain if the participant wishes to and/or should continue in the study.

- Before a participant is deemed lost to follow-up, the investigator or designee will make every effort to regain contact with the participant (where possible, 3 telephone calls and, if necessary, a certified letter to the participant's last known mailing address or local equivalent methods). These contact attempts should be documented in the participant's medical record or study file.

- Should the participant continue to be unreachable, he or she will be considered to have withdrawn from the study with a primary reason of lost to follow-up.]
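*The actions above can be sketched as an ordered check that returns the site's next step. The function name, parameters, and returned labels are hypothetical, and the sketch assumes the certified letter becomes necessary once 3 telephone calls have failed; local equivalent methods are not modeled.*

```python
REQUIRED_CALLS = 3  # From the example text ("where possible, 3 telephone calls").


def next_action(missed_visits: int, missed_threshold: int, reached: bool,
                calls_documented: int, letter_documented: bool) -> str:
    """Hypothetical next step after a participant misses a required visit."""
    if missed_visits == 0:
        return "none"
    if reached:
        return "reschedule and counsel"
    if calls_documented < REQUIRED_CALLS:
        return "telephone call"
    if not letter_documented:
        # Assumption: the letter is required once all calls have failed.
        return "certified letter"
    if missed_visits >= missed_threshold:
        return "record as lost to follow-up"
    return "continue contact attempts"


print(next_action(2, 2, False, 3, True))  # record as lost to follow-up
```

*Counting only documented attempts reflects the expectation that contact attempts appear in the medical record or study file.*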

<Insert text>

# 8 STUDY ASSESSMENTS AND PROCEDURES

*No text is to be entered in this section; rather it should be included under the relevant subheadings below.*

## 8.1 Efficacy Assessments

*List and describe all study procedures and evaluations to be done as part of the study to support the determination of efficacy, per the primary and secondary objectives outlined in this protocol. Discuss the sequence of events that should occur during the screening process and any decision points regarding participant eligibility. Include the time frame prior to enrollment within which screening procedures/evaluations must be performed (e.g., within 28 days prior to enrollment). If a separate screening protocol is developed, describe how the screening protocol will be used to identify participants for this study. In addition, discuss any special conditions that must be achieved during the enrollment and/or initial administration of study intervention. Include the procedures for administering the study intervention and follow-up procedures after administration (e.g., assessment of vital signs), as well as any specifics about subsequent follow-up visits and unscheduled visits. Also note if a specifically qualified person (e.g., physician, psychologist) should perform any of the assessments. Fully explain any definitions used to characterize outcomes (e.g., criteria for determining occurrence of acute myocardial infarction, characterization of a stroke as thrombotic or hemorrhagic, distinction between transient ischemic attack and stroke).*
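*A screening time frame such as "within 28 days prior to enrollment" is easier to apply consistently once its boundaries are explicit. The minimal sketch below lists assessments that fall outside the window; the function name, assessment names, and dates are hypothetical, and counting both the 28th day before enrollment and the enrollment date itself as inside the window is an assumption the protocol should confirm.*

```python
from datetime import date, timedelta


def outside_window(assessments: dict[str, date], enrollment: date,
                   window_days: int = 28) -> list[str]:
    """Return the names of screening assessments outside the allowed window."""
    earliest = enrollment - timedelta(days=window_days)
    # Assumption: both boundary dates are inclusive.
    return sorted(name for name, done in assessments.items()
                  if not earliest <= done <= enrollment)


screening = {
    "EKG": date(2024, 2, 28),            # 30 days before enrollment
    "labs": date(2024, 3, 1),            # exactly 28 days before enrollment
    "physical exam": date(2024, 3, 20),  # 9 days before enrollment
}
print(outside_window(screening, date(2024, 3, 29)))  # ['EKG']
```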

*For participants who discontinue or withdraw early, it is important to capture the rationale during the final visit. See **Section 7, Study Intervention Discontinuation and Participant Discontinuation/Withdrawal**, for details.*

*Note that the protocol should provide a high-level discussion of all procedures; detailed information can be provided in a MOP or SOP. Provide justification for any sensitive procedures (e.g., provocative testing, deception). In addition, note where approaches to decrease variability, such as centralized laboratory assessments, are being employed. The specific timing of procedures/evaluations to be done at each study visit is captured in **Section 1.3, Schedule of Activities (SoA)**, so the time points of these procedures do not need to be included here. Where appropriate, indicate that procedures/evaluations will be performed by qualified personnel.*

*This section may include a list and description of the following procedures/evaluations, as applicable:*

- ***Physical examination** (e.g., height and weight, organ systems, motor or vision assessment, or other functional abilities). If appropriate, discuss what constitutes a targeted physical examination.*

- ***Radiographic or other imaging assessments**. State the specific imaging required and, as appropriate, describe what is needed to perform the specialized imaging. Equipment specifications and details on how to perform the imaging in a standard fashion may be described in the study's MOP or a separate SOP.*

- ***Biological specimen collection and laboratory evaluations**. Include specific test components and the estimated volume and type of specimens needed for each test. Specify laboratory methods that provide for appropriate longitudinal and cross-sectional comparison (e.g., use of a consistent laboratory method throughout the study, use of a single, central laboratory for multi-site studies). If more than one laboratory will be used, specify which evaluations will be done by each laboratory. Address compliance with the Clinical Laboratory Improvement Amendments (CLIA) of 1988; if such compliance is not required, briefly explain why. In addition, discuss whether any laboratory tests (e.g., diagnostics) that will be used are being developed concurrently or are commercially available. Special instructions for the preparation, handling, storage, and shipment of specimens should be briefly explained in this section, with detailed discussion in the study's MOP.*

- ***Special assays or procedures required** (e.g., immunology assays, pharmacokinetic studies, flow cytometry assays, microarray, DNA sequencing). For research laboratory assays, include the specific assays and the estimated volume and type of specimen needed for each test. If more than one laboratory will be used, specify which assays will be done by each laboratory. Special instructions for the preparation, handling, storage, and shipment of specimens should be briefly explained in this section, with detailed discussion in the study's MOP.*

- ***Administration of questionnaires or other instruments** for patient-reported outcomes, such as a daily diary.*

- ***Procedures that will be completed during the study as part of regular standard of clinical care**.*

*Include in this section a discussion of the results of any study-specific procedures that will be provided to participants (e.g., radiographic or other imaging or laboratory evaluations). Address when endpoints will be assessed with respect to dosing of rescue medication, if applicable.*

*If an individual's medical chart or results of diagnostic tests performed as part of an individual's regular medical care are going to be used for screening or as a part of collection of trial data, Health Insurance Portability and Accountability Act (HIPAA) rules, other relevant federal or state laws, and local institutional requirements should be followed, as applicable. If this is the case, this section should note which information is to be obtained through review of existing data.*

<Insert text>

## 8.2 Safety and Other Assessments

*List and describe all study procedures and evaluations to be done as part of the study to monitor safety and support the understanding of the study intervention's safety or that are done for other purposes (e.g., screening, eligibility, enrollment).*

*Discuss the sequence of events that should occur during the screening process and any decision points regarding participant eligibility. Include the time frame prior to enrollment within which screening procedures/ evaluations must be performed (e.g., within 28 days prior to enrollment). If a separate screening protocol is developed, describe how the screening protocol will be used to identify participants for this study. In addition, discuss any special conditions that must be achieved during the enrollment and/or initial administration of study intervention.*

*Note that the protocol should provide a high-level discussion of all procedures and detailed information can be further provided in a MOP or SOP. In addition, note where approaches to decrease variability, such as centralized laboratory assessments, are being employed. The specific timing of procedures/evaluations to be done at each study visit are captured in **Section 1.3, Schedule of Activities (SoA)** and the time points of these procedures do not need to be included here.* *In addition, indicate where appropriate, that procedures/evaluations will be performed by qualified personnel.*

*This section may include a list and description of the following procedures/evaluations, as applicable:*

- ***Physical examination** (e.g., height and weight, organ systems, motor or vision assessment, or other functional abilities). If appropriate, discuss what constitutes a targeted physical examination.*

- ***Vital signs** (e.g., temperature, pulse, respirations, blood pressure). Carefully consider which vital signs (if any) should be measured to ensure that only essential data are collected. Include any specific instructions with respect to the collection and interpretation of vital signs.*

- ***Electrocardiograms (EKGs)**: specify if the EKG is for screening purposes only. Include any specific instructions for the collection and interpretation of the EKG (e.g., time points relative to dosing with study intervention or other evaluations). If EKGs will be analyzed at a central laboratory, instructions for the collection (e.g., equipment), transmission and archiving of the EKG data should be summarized in this protocol, and further outlined in the MOP. If the EKG will be read locally, indicate how these will be handled and in what format (e.g., digital or paper), as well as instructions with respect to local review.*

- ***Radiographic or other imaging assessments.** State the specific imaging required and, as appropriate, provide description of what is needed to perform the specialized imaging. Details describing how to perform the imaging in a standard fashion and equipment specifications may be described in the study's MOP or a separate SOP.*

- ***Biological specimen collection and laboratory evaluations**. Include specific test components and estimated volume and type of specimens needed for each test. Specify laboratory methods to provide for appropriate longitudinal and cross-sectional comparison (e.g., use of consistent laboratory method throughout study, use of single, central laboratory for multi-site studies). If more than one laboratory will be used, specify which evaluations will be done by each laboratory. In addition, compliance with Clinical Laboratory Improvement Amendments (CLIA) of 1988 should be addressed. If such compliance is not required, a brief discussion should be included explaining why this is the case. In addition, discussion should include whether any laboratory tests (e.g., diagnostics) that will be used are being developed concurrently or are commercially available. Special instructions for the preparation, handling, storage, and shipment of specimens may be briefly explained in this section; detailed discussion should be included in the study's MOP.*

- ***Special assays or procedures required** (e.g., immunology assays, pharmacokinetic studies, flow cytometry assays, microarray, DNA sequencing). For research laboratory assays, include specific assays, estimated volume and type of specimen needed for each test. If more than one laboratory will be used, specify which assays will be done by each laboratory. Special instructions for the preparation, handling, storage, and shipment of specimens should be briefly explained in this section with detailed discussion in the study's MOP.*

- ***Counseling procedures, including any dietary or activity considerations** that need to be adhered to during study participation.*

- ***Assessment of study intervention adherence**, or see **Section 6.4, Study Intervention Compliance**.*

- ***Administration of questionnaires or other instruments** for patient-reported outcomes, such as a daily diary.*

- ***Assessment of adverse events.** Describe provisions for follow-up of ongoing AEs/SAEs.*

*Include in this section a discussion of the results of any study-specific procedures that will be provided to participants (e.g., radiographic or other imaging or laboratory evaluations).*

*As previously noted, if an individual's medical chart or results of diagnostic tests performed as part of an individual's regular medical care are going to be used for screening or as a part of collection of trial data, Health Insurance Portability and Accountability Act (HIPAA) rules, other relevant federal or state laws, and local institutional requirements should be followed, as applicable. If this is the case, this section should note which information is to be obtained through review of existing data.*

<Insert text>

## 8.3 Adverse Events and Serious Adverse Events

*No text is to be entered in this section; rather it should be included under the relevant subheadings below.*

*The following subsections are intended to highlight the specific assessments related to safety and the aspects of the study which are proposed to ensure the safety of trial participants. Consider developing this section in consultation with the study Medical Monitor. Consider the risks of the study intervention and other study procedures and the characteristics of the study population (e.g., vulnerable populations such as children). This section should be tailored for specific study characteristics, including but not limited to the following:*

- *The study involves an investigational new drug or investigational device*

- *The study involves washout from current medication regimen*

- *The study involves the use of placebo in a population with a diagnosed disease*

- *The study requires selection of an appropriate toxicity grading scale*

- *The study involves risks to individuals other than research participants (e.g., household or intimate contacts or communities, study clinicians, pharmacists or interventionists, etc.)*

- *Reporting of certain events (e.g., suspected child abuse or substance abuse) is mandatory because of the study population or study design characteristics*

- *The study is conducted at multiple sites and will require centralized safety oversight*

*In developing this section, consider the risks of the study intervention. Review and reference the applicable sources of information, such as the IB, package insert, device labeling, literature, and other sources that describe the study intervention.*

### 8.3.1 Definition of Adverse Events (AE)

*Provide the definition of an AE being used for the clinical trial. The FDA definition of an AE is used in this template since this template is for phase 2 or 3 IND and IDE studies. For some studies, definitions from the OHRP Guidance on Reviewing and Reporting Unanticipated Problems Involving Risks to Subjects or Others and Adverse Events; or ICH GCP definition may be more appropriate. However, it is important to note that FDA regulations require reporting based on the definition included in 21 CFR 312.32 (a) for studies performed under an IND, regardless of the definition of AE used in the protocol.*

*Example text provided as a guide, customize as needed:*

[Adverse event means any untoward medical occurrence associated with the use of an intervention in humans, whether or not considered intervention-related (21 CFR 312.32 (a)).]

<Insert text>

### 8.3.2 Definition of Serious Adverse Events (SAE)

*Provide the definition of an SAE being used for the clinical trial. The FDA definition of an SAE is used in this template since this template is for phase 2 or 3 IND and IDE studies. It is important to note that FDA regulations require reporting based on the definition included in 21 CFR 312.32 (a) for studies performed under an IND, regardless of the definition of SAE used in the protocol. Note that the example text provided is from the drug regulations (21 CFR 312.32 (a)). There is no definition for SAE in the device regulations. Therefore, investigators should develop an appropriate definition for their study. This definition could include an unanticipated adverse device effect, but an SAE is broader than that definition. According to 21 CFR 812.3(s), an "unanticipated adverse device effect means any serious adverse effect on health or safety or any life-threatening problem or death caused by, or associated with, a device, if that effect, problem, or death was not previously identified in nature, severity, or degree of incidence in the investigational plan or application (including a supplementary plan or application), or any other unanticipated serious problem associated with a device that relates to the rights, safety, or welfare of subjects."*

*Example text provided as a guide, customize as needed:*

[An adverse event (AE) or suspected adverse reaction is considered "serious" if, in the view of either the investigator or sponsor, it results in any of the following outcomes: death, a life-threatening adverse event, inpatient hospitalization or prolongation of existing hospitalization, a persistent or significant incapacity or substantial disruption of the ability to conduct normal life functions, or a congenital anomaly/birth defect. Important medical events that may not result in death, be life-threatening, or require hospitalization may be considered serious when, based upon appropriate medical judgment, they may jeopardize the participant and may require medical or surgical intervention to prevent one of the outcomes listed in this definition. Examples of such medical events include allergic bronchospasm requiring intensive treatment in an emergency room or at home, blood dyscrasias or convulsions that do not result in inpatient hospitalization, or the development of drug dependency or drug abuse.]
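*The definition has an "any outcome, in the view of either party" structure that a CRF edit check might mirror. The sketch below is illustrative only; the outcome codes and function name are hypothetical, and it assumes the important medical event code is entered only after the medical judgment described above has been made.*

```python
# Hypothetical codes for the outcomes listed in the example definition.
SERIOUS_OUTCOMES = {
    "death",
    "life_threatening",
    "hospitalization",          # Initial or prolonged inpatient hospitalization.
    "incapacity",               # Incapacity or disruption of normal life functions.
    "congenital_anomaly",
    "important_medical_event",  # Assumption: coded only after medical judgment.
}


def is_serious(investigator_view: set[str], sponsor_view: set[str]) -> bool:
    """Serious if either party records at least one listed outcome."""
    combined = investigator_view | sponsor_view
    unknown = combined - SERIOUS_OUTCOMES
    if unknown:
        # Reject unrecognized codes so a typo cannot hide a serious event.
        raise ValueError(f"unrecognized outcome codes: {sorted(unknown)}")
    return bool(combined)


print(is_serious(set(), {"hospitalization"}))  # True
print(is_serious(set(), set()))                # False
```

*Taking the union of both views means that one party cannot downgrade an event the other considers serious.*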

<Insert text>

### 8.3.3 Classification of an Adverse Event

*No text is to be entered in this section; rather it should be included under the relevant subheadings below.*

*The following subsections will include a discussion of how AEs will be classified.*

#### 8.3.3.1 Severity of Event

*All AEs will be assessed by the study clinician using a protocol defined grading system. Describe the method of grading an AE for severity. For example, many toxicity tables are available for use and are adaptable to various study designs. Selection of a toxicity table or severity scale should be made in consultation with the study Medical Monitor.*

*Example text provided as a guide, customize as needed:*

[For adverse events (AEs) not included in the protocol-defined grading system, the following guidelines will be used to describe severity.

- **Mild** -- Events require minimal or no treatment and do not interfere with the participant's daily activities.

- **Moderate** -- Events result in a low level of inconvenience or concern with the therapeutic measures. Moderate events may cause some interference with functioning.

- **Severe** -- Events interrupt a participant's usual daily activity and may require systemic drug therapy or other treatment. Severe events are usually potentially life-threatening or incapacitating. Of note, the term "severe" does not necessarily equate to "serious".]

<Insert text>

#### 8.3.3.2 Relationship to Study Intervention

*All AEs will have their relationship to study intervention or study participation assessed with a level of specificity appropriate to the study design. The clinician's assessment of an AE's relationship to study intervention (drug, biologic, device) is part of the documentation process, but it is not a factor in determining what is or is not reported in the study. Describe the method of determining the relationship of an AE to a study intervention. If there is any doubt as to whether a clinical observation is an AE, the event should be reported. Some protocols may use a binary assessment (related/not related); others may have a scale of relatedness. Evaluation of relatedness must consider etiologies such as natural history of the underlying disease, concurrent illness, concomitant therapy, study-related procedures, accidents, and other external factors. In a clinical trial, the study intervention must always be suspect.*

*Example text provided as a guide, customize as needed:*

[All adverse events (AEs) must have their relationship to study intervention assessed by the clinician who examines and evaluates the participant based on temporal relationship and his/her clinical judgment. The degree of certainty about causality will be graded using the categories below. In a clinical trial, the study product must always be suspect.

- **Related** -- The AE is known to occur with the study intervention, there is a reasonable possibility that the study intervention caused the AE, or there is a temporal relationship between the study intervention and event. Reasonable possibility means that there is evidence to suggest a causal relationship between the study intervention and the AE.

- **Not Related** -- There is not a reasonable possibility that the administration of the study intervention caused the event, there is no temporal relationship between the study intervention and event onset, or an alternate etiology has been established.

*OR*

- **Definitely Related** -- There is clear evidence to suggest a causal relationship, and other possible contributing factors can be ruled out. The clinical event, including an abnormal laboratory test result, occurs in a plausible time relationship to study intervention administration and cannot be explained by concurrent disease or other drugs or chemicals. The response to withdrawal of the study intervention (dechallenge) should be clinically plausible. The event must be pharmacologically or phenomenologically definitive, with use of a satisfactory rechallenge procedure if necessary.

- **Probably Related** -- There is evidence to suggest a causal relationship, and the influence of other factors is unlikely. The clinical event, including an abnormal laboratory test result, occurs within a reasonable time after administration of the study intervention, is unlikely to be attributed to concurrent disease or other drugs or chemicals, and follows a clinically reasonable response on withdrawal (dechallenge). Rechallenge information is not required to fulfill this definition.

- **Potentially Related** -- There is some evidence to suggest a causal relationship (e.g., the event occurred within a reasonable time after administration of the trial medication). However, other factors may have contributed to the event (e.g., the participant's clinical condition, other concomitant events). Although an AE may rate only as "possibly related" soon after discovery, it can be flagged as requiring more information and later be upgraded to "probably related" or "definitely related", as appropriate.

- **Unlikely to be related** -- A clinical event, including an abnormal laboratory test result, whose temporal relationship to study intervention administration makes a causal relationship improbable (e.g., the event did not occur within a reasonable time after administration of the study intervention) and in which other drugs or chemicals or underlying disease provides plausible explanations (e.g., the participant's clinical condition, other concomitant treatments).

- **Not Related** -- The AE is completely independent of study intervention administration, and/or evidence exists that the event is definitely related to another etiology. There must be an alternative, definitive etiology documented by the clinician.]
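*A protocol that records the five-level scale may also want a binary summary. The sketch below shows one possible mapping; the cut point (potentially related or stronger counts as related), the handling of a missing assessment as related, and all names are assumptions that the template does not prescribe and that should be prespecified if used.*

```python
from typing import Optional

# Assumption: "potentially related" or stronger maps to "related".
BINARY_RELATEDNESS = {
    "definitely related": "related",
    "probably related": "related",
    "potentially related": "related",
    "unlikely to be related": "not related",
    "not related": "not related",
}


def to_binary(category: Optional[str]) -> str:
    """Collapse a five-level assessment to related/not related (hypothetical)."""
    if category is None:
        # Assumption: a missing assessment is treated as related, since the
        # study intervention must always be suspect.
        return "related"
    # An unrecognized category raises KeyError rather than being guessed.
    return BINARY_RELATEDNESS[category.strip().lower()]


print(to_binary("Potentially Related"))  # related
```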

<Insert text>

#### 8.3.3.3 Expectedness

*Expected adverse reactions are AEs that are known to occur for the study intervention being studied and should be collected in a standard, systematic format using a grading scale based on functional assessment or magnitude of reaction. Identify the source of the reference safety information used to determine the expectedness of the AE (e.g., IB, approved labeling). Expectedness is assessed based on the awareness of AEs previously observed, not on the basis of what might be anticipated from the properties of the study intervention.*

*An AE or suspected adverse reaction is considered "unexpected" if it is not listed in the IB, package insert, or device labeling or is not listed at the specificity or severity that has been observed; or, if an IB is not required or available, is not consistent with the risk information described in the protocol, as amended. For example, under this definition, hepatic necrosis would be unexpected (by virtue of greater severity) if the IB or package insert referred only to elevated hepatic enzymes or hepatitis. Similarly, cerebral thromboembolism and cerebral vasculitis would be unexpected (by virtue of greater specificity) if the IB or package insert listed only cerebral vascular accidents. "Unexpected," as used in this definition, also refers to AEs or suspected adverse reactions that are mentioned in the IB, package insert, or device labeling as occurring with a class of drugs (or other medical products) or as anticipated from the pharmacological properties or other characteristics of the study intervention, but are not specifically mentioned as occurring with the particular study intervention under investigation.*
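*The "not listed, or not listed at the observed specificity or severity" test can be sketched as a lookup against the reference safety information. The table, grades, and function name below are hypothetical; exact term matching is an assumed stand-in for specificity, and the table is assumed to contain only events listed for the particular study intervention, not class effects. A check like this could support, but not replace, the determination by the responsible role.*

```python
# Hypothetical reference table: listed term -> highest severity grade listed.
# Assumption: class effects are excluded, so they fall through as unexpected.
REFERENCE_SAFETY_INFO = {
    "elevated hepatic enzymes": 2,
    "hepatitis": 2,
    "cerebral vascular accident": 3,
}


def is_unexpected(term: str, grade: int, reference: dict[str, int]) -> bool:
    """Flag an event that is not listed, or is more severe than listed."""
    listed_grade = reference.get(term.strip().lower())
    if listed_grade is None:
        return True  # Not listed, or listed only under a less specific term.
    return grade > listed_grade  # Listed, but observed at greater severity.


print(is_unexpected("cerebral vasculitis", 3, REFERENCE_SAFETY_INFO))  # True
print(is_unexpected("hepatitis", 2, REFERENCE_SAFETY_INFO))            # False
```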

*Example text provided as a guide, customize as needed:*

[<Insert role> will be responsible for determining whether an adverse event (AE) is expected or unexpected. An AE will be considered unexpected if the nature, severity, or frequency of the event is not consistent with the risk information previously described for the study intervention.]

<Insert text>

### 8.3.4 Time Period and Frequency for Event Assessment and Follow-Up

*Describe how AEs and SAEs will be identified and followed until resolved or considered stable. Specify procedures for recording and follow-up of AEs and SAEs that are consistent with the information contained within **Section 8.2, Safety and Other Assessments** including what assessment tools will be used to monitor AEs. Include duration of follow-up after appearance of events (e.g., 1 week, 2 months).*

*An unsolicited AE would occur without any prompting or in response to a general question such as "Have you noticed anything different since you started the study; began the study intervention, etc." A solicited AE is one that is specifically solicited such as "Have you noticed any dry mouth since you started the study medication?"*

- *Describe which AEs will be collected as solicited events. Plan the reporting and data collection system to avoid double capture (captured both as an unsolicited and a solicited AE).*

- *Describe how unsolicited events will be captured.*

- *Include the time period of collection (e.g., Days 0-28) and note how long SAEs are collected (usually throughout the entire study).*

*Example text provided as a guide, customize as needed:*

[The occurrence of an adverse event (AE) or serious adverse event (SAE) may come to the attention of study personnel during study visits and interviews of a study participant presenting for medical care, or upon review by a study monitor.

All AEs including local and systemic reactions not meeting the criteria for SAEs will be captured on the appropriate case report form (CRF). Information to be collected includes event description, time of onset, clinician's assessment of severity, relationship to study product (assessed only by those with the training and authority to make a diagnosis), and time of resolution/stabilization of the event. All AEs occurring while on study must be documented appropriately regardless of relationship. All AEs will be followed to adequate resolution.

Any medical condition that is present at the time that the participant is screened will be considered as baseline and not reported as an AE. However, if the study participant's condition deteriorates at any time during the study, it will be recorded as an AE.

Changes in the severity of an AE will be documented to allow an assessment of the duration of the event at each level of severity to be performed. AEs characterized as intermittent require documentation of onset and duration of each episode.

<Insert role or name> will record all reportable events with start dates occurring any time after informed consent is obtained until 7 (for non-serious AEs) or 30 days (for SAEs) after the last day of study participation. At each study visit, the investigator will inquire about the occurrence of AE/SAEs since the last visit. Events will be followed for outcome information until resolution or stabilization.]
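
*The collection window in the example text can be expressed as a date check. This is a minimal sketch, assuming calendar days and that both ends of the window are inclusive; the function name and dates are hypothetical.*

```python
from datetime import date, timedelta


def in_collection_window(onset: date, consent: date, last_day: date,
                         serious: bool) -> bool:
    """Return True if the event start date falls in the recording period."""
    # 30 days after the last day of participation for SAEs, 7 days otherwise.
    follow_up = timedelta(days=30 if serious else 7)
    # Assumption: the consent date and the final follow-up day both count.
    return consent <= onset <= last_day + follow_up


# Hypothetical participant dates.
consent, last_day = date(2024, 1, 10), date(2024, 6, 30)
onset = date(2024, 7, 15)  # 15 days after the last day of participation

print(in_collection_window(onset, consent, last_day, serious=False))  # False
print(in_collection_window(onset, consent, last_day, serious=True))   # True
```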

<Insert text>

### 8.3.5 Adverse Event Reporting

*This section addresses investigators' responsibilities for reporting AEs. Sponsors have additional regulatory responsibilities that are not described in this template and should be incorporated into relevant SOPs.*

*Describe the AE reporting procedures, including timeframes. Further details should be included in a MOP or SOP, including a description and a flow chart of when events are reported to various oversight groups (e.g., Data and Safety Monitoring Board (DSMB), safety monitoring committee, independent safety monitor) and regulatory groups, which study staff are responsible for completing and signing off on the AE reports, and who will receive notification of AEs. According to 21 CFR 312.64(b), "...The investigator must record nonserious adverse events and report them to the sponsor according to the timetable for reporting specified in the protocol".*

*In addition, as applicable, list any disease-related events (DREs) that are common (e.g., expected) in the study population and will not be reported through the standard reporting process. Describe how these events will be recorded and monitored.*

<Insert text>

### 8.3.6 Serious Adverse Event Reporting

*This section addresses investigators' responsibilities for reporting SAEs. Sponsors have additional regulatory responsibilities that are not described in this template and should be incorporated into relevant SOPs.*

*Describe the SAE reporting procedures, including timeframes. Further details should be included in a MOP or SOP, including a description and a flow chart of when events are reported to various oversight and regulatory groups, which study staff are responsible for completing and signing off on the SAE reports, and who will receive notification of SAEs.*

*Generally, any AE that is considered serious by the PI or Sub-investigator, or that meets the definition of an SAE included in **Section 8.3.2, Definition of Serious Adverse Events**, must be submitted on an SAE form to the Data Coordinating Center (DCC), if one exists for the study. Studies overseen by a DSMB or other independent oversight body (e.g., safety monitoring committee, independent safety monitor) may be required to submit expedited notification either of all SAEs or only of SAEs thought to be related to the study intervention.*

*According to 21 CFR 312.64(b), "An investigator must immediately report to the sponsor any serious adverse event, whether or not considered drug related, including those listed in the protocol or investigator brochure and must include an assessment of whether there is a reasonable possibility that the drug caused the event. Study endpoints that are serious adverse events (e.g., all-cause mortality) must be reported in accordance with the protocol unless there is evidence suggesting a causal relationship between the drug and the event (e.g., death from anaphylaxis). In that case, the investigator must immediately report the event to the sponsor..."*

*According to 21 CFR 312.32(c)(1), "the sponsor must notify FDA and all participating investigators...in an IND safety report of potential serious risks, from clinical trials or any other source, as soon as possible, but in no case later than 15 calendar days after the sponsor determines that the information qualifies for reporting... In each IND safety report, the sponsor must identify all IND safety reports previously submitted to FDA concerning a similar suspected adverse reaction, and must analyze the significance of the suspected adverse reaction in light of previous, similar reports or any other relevant information. The sponsor must report any suspected adverse reaction that is both serious and unexpected. The sponsor must report an adverse event as a suspected adverse reaction only if there is evidence to suggest a causal relationship between the drug and the adverse event, such as:*

*(A) A single occurrence of an event that is uncommon and known to be strongly associated with drug exposure (e.g., angioedema, hepatic injury, Stevens-Johnson Syndrome);*

*(B) One or more occurrences of an event that is not commonly associated with drug exposure, but is otherwise uncommon in the population exposed to the drug (e.g., tendon rupture);*

*(C) An aggregate analysis of specific events observed in a clinical trial (such as known consequences of the underlying disease or condition under investigation or other events that commonly occur in the study population independent of drug therapy) that indicates those events occur more frequently in the drug treatment group than in a concurrent or historical control group."*

*Furthermore, according to 21 CFR 312.32(c)(2), "the sponsor must also notify FDA of any unexpected fatal or life-threatening suspected adverse reaction as soon as possible but in no case later than 7 calendar days after the sponsor's initial receipt of the information."*

*As noted previously, an unanticipated adverse device effect could be considered an SAE (**Section 8.3.2, Definition of Serious Adverse Events**). For IDE studies, according to 21 CFR 812.150(a)(1), "an investigator shall submit to the sponsor and to the reviewing IRB a report of any unanticipated adverse device effect occurring during an investigation as soon as possible, but in no event later than 10 working days after the investigator first learns of the effect." In addition, according to 21 CFR 812.150(b)(1), "A sponsor who conducts an evaluation of an unanticipated adverse device effect under 812.46(b) shall report the results of such evaluation to FDA and to all reviewing IRB's and participating investigators within 10 working days after the sponsor first receives notice of the effect. Thereafter the sponsor shall submit such additional reports concerning the effect as FDA requests."*
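
*The limits quoted above mix calendar days (IND) and working days (IDE). This minimal sketch shows how the two counts differ, assuming the triggering date is Day 0, working days are Monday through Friday, and holidays are supplied by the user; the helper name and dates are hypothetical.*

```python
from datetime import date, timedelta


def add_working_days(start: date, n: int, holidays=frozenset()) -> date:
    """Return the date n working days after start (start itself is Day 0)."""
    day = start
    while n > 0:
        day += timedelta(days=1)
        # weekday(): Monday is 0, so 0-4 are weekdays (assumed working days).
        if day.weekday() < 5 and day not in holidays:
            n -= 1
    return day


day0 = date(2024, 3, 1)  # hypothetical triggering date (a Friday)

# 312.32(c)(2): clock starts at the sponsor's initial receipt of information.
due_7_day = day0 + timedelta(days=7)
# 312.32(c)(1): clock starts when the sponsor determines it qualifies.
due_15_day = day0 + timedelta(days=15)
# 812.150(a)(1): clock starts when the investigator first learns of the effect.
due_device = add_working_days(day0, 10)

print(due_7_day, due_15_day, due_device)  # 2024-03-08 2024-03-16 2024-03-15
```

*Each clock starts from a different triggering event, and each date is an outer limit on a duty to report as soon as possible.*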

*Example text provided as a guide, customize as needed:*

*Example 1, applicable for a drug or biologic protocol:*

[The study clinician will immediately report to the sponsor any serious adverse event, whether or not considered study intervention related, including those listed in the protocol or investigator brochure and must include an assessment of whether there is a reasonable possibility that the study intervention caused the event. Study endpoints that are serious adverse events (e.g., all-cause mortality) must be reported in accordance with the protocol unless there is evidence suggesting a causal relationship between the study intervention and the event (e.g., death from anaphylaxis). In that case, the investigator must immediately report the event to the sponsor.

All serious adverse events (SAEs) will be followed until satisfactory resolution or until the site investigator deems the event to be chronic or the participant is stable. Other supporting documentation of the event may be requested by the Data Coordinating Center (DCC)/study sponsor and should be provided as soon as possible.

The study sponsor will be responsible for notifying the Food and Drug Administration (FDA) of any unexpected fatal or life-threatening suspected adverse reaction as soon as possible, but in no case later than 7 calendar days after the sponsor's initial receipt of the information. In addition, the sponsor must notify FDA and all participating investigators in an Investigational New Drug (IND) safety report of potential serious risks, from clinical trials or any other source, as soon as possible, but in no case later than 15 calendar days after the sponsor determines that the information qualifies for reporting.]

*OR*

*Example 2, applicable for a device protocol:*

[The study investigator shall complete an Unanticipated Adverse Device Effect Form and submit it to the study sponsor and to the reviewing Institutional Review Board (IRB) as soon as possible, but in no event later than 10 working days after the investigator first learns of the effect. The study sponsor is responsible for conducting an evaluation of an unanticipated adverse device effect and shall report the results of such evaluation to the Food and Drug Administration (FDA) and to all reviewing IRBs and participating investigators within 10 working days after the sponsor first receives notice of the effect. Thereafter, the sponsor shall submit such additional reports concerning the effect as FDA requests.]

<Insert text>

### 8.3.7 Reporting Events to Participants

*Include content in this section if applicable; otherwise, note as not applicable.*

*Describe how participants will be informed about AEs, SAEs, and study-related results on an individual or aggregate level. In addition, describe plans for detecting and managing incidental findings associated with study procedures.*

<Insert text>

### 8.3.8 Events of Special Interest

*Include content in this section if applicable; otherwise, note as not applicable.*

*Describe any other events that merit reporting to the sponsor, study leadership, IRB, and regulatory agencies. For example, in oncology trials, secondary malignancies are often captured.*

*Include any other reportable events not already included in the previous sections, such as cardiovascular and death events, medical device incidents (including malfunctions), laboratory test abnormalities, and study intervention overdose.*

<Insert text>

### 8.3.9 Reporting of Pregnancy

*Include content in this section if applicable; otherwise, note as not applicable. Pregnancy is not an adverse event, but some studies will require unique considerations if a pregnancy were to occur during the study.*

*State the study's pregnancy-related policy and procedure. Include appropriate mechanisms for reporting to the DCC or NIH, the IND or IDE sponsor, study leadership, IRB, and regulatory agencies. Provide appropriate modifications to study procedures (e.g., discontinuing the study intervention while continuing safety follow-up, requesting permission to follow pregnant women to pregnancy outcome).*

<Insert text>

## 8.4 Unanticipated Problems

*No text is to be entered in this section; rather it should be included under the relevant subheadings below.*

### 8.4.1 Definition of Unanticipated Problems (UP)

*The reporting of UPs applies to non-exempt human subjects research conducted or supported by HHS. Provide the definition of a UP being used for this clinical trial. An incident, experience, or outcome that meets the definition of a UP will generally warrant consideration of changes to the protocol or consent to protect the safety, welfare, or rights of participants or others. Other UPs may warrant corrective actions at a specific study site. Examples of corrective actions or changes that might need to be considered in response to a UP include:*

- *Modification of inclusion or exclusion criteria to mitigate the newly identified risks*

- *Implementation of additional safety monitoring procedures*

- *Suspension of enrollment of new participants or halting of study procedures for enrolled participants*

- *Modification of informed consent documents to include a description of newly recognized risks*

- *Provision of additional information about newly recognized risks to previously enrolled participants*

*Example text provided as a guide, customize as needed:*

[The Office for Human Research Protections (OHRP) considers unanticipated problems involving risks to participants or others to include, in general, any incident, experience, or outcome that meets **all** of the following criteria:

- Unexpected in terms of nature, severity, or frequency given (a) the research procedures that are described in the protocol-related documents, such as the Institutional Review Board (IRB)-approved research protocol and informed consent document; and (b) the characteristics of the participant population being studied;

- Related or possibly related to participation in the research ("possibly related" means there is a reasonable possibility that the incident, experience, or outcome may have been caused by the procedures involved in the research); and

- Suggests that the research places participants or others at a greater risk of harm (including physical, psychological, economic, or social harm) than was previously known or recognized.]

*Additional example text, applicable for device protocols:*

[This definition could include an unanticipated adverse device effect, that is, any serious adverse effect on health or safety or any life-threatening problem or death caused by, or associated with, a device, if that effect, problem, or death was not previously identified in nature, severity, or degree of incidence in the investigational plan or application (including a supplementary plan or application), or any other unanticipated serious problem associated with a device that relates to the rights, safety, or welfare of subjects (21 CFR 812.3(s)).]
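
*The three OHRP criteria are conjunctive, which can be sketched as a simple check. This is a minimal sketch, assuming a qualified reviewer has already answered each criterion yes or no; the class, field names, and events are hypothetical.*

```python
from dataclasses import dataclass


@dataclass
class EventAssessment:  # hypothetical record of reviewer judgments
    unexpected: bool        # in nature, severity, or frequency
    possibly_related: bool  # related or possibly related to participation
    greater_risk: bool      # greater risk of harm than previously recognized


def is_unanticipated_problem(event: EventAssessment) -> bool:
    """A UP must meet all three criteria; failing any one rules it out."""
    return event.unexpected and event.possibly_related and event.greater_risk


# Hypothetical events.
known_reaction = EventAssessment(False, True, False)
new_reaction = EventAssessment(True, True, True)

print(is_unanticipated_problem(known_reaction))  # False
print(is_unanticipated_problem(new_reaction))    # True
```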

<Insert text>

### 8.4.2 Unanticipated Problem Reporting

*This section addresses investigators' responsibilities for reporting UPs. Describe the UP reporting procedures, including timeframes. Further details should be included in a MOP or SOP, including a description and a flow chart of when events are reported to various oversight groups (e.g., DSMB, safety monitoring committee, independent safety monitor) and regulatory groups, and which study staff are responsible for completing and signing off on the UP report forms.*

*Institutions engaged in human subjects research conducted or supported by the Department of Health and Human Services (DHHS) must have written procedures for ensuring prompt reporting to the IRB, appropriate institutional officials, and any supporting department or agency head of any unanticipated problem involving risks to subjects or others (45 CFR 46.103(b)(5)). Furthermore, for research covered by an assurance approved for federalwide use by OHRP, DHHS regulations at 45 CFR 46.103(a) require that institutions promptly report any unanticipated problems to OHRP.*

*Example text provided as a guide, customize as needed:*

[The investigator will report unanticipated problems (UPs) to the reviewing Institutional Review Board (IRB) and to the Data Coordinating Center (DCC)/lead principal investigator (PI). The UP report will include the following information:

- Protocol identifying information: protocol title and number, PI's name, and the IRB project number;

- A detailed description of the event, incident, experience, or outcome;

- An explanation of the basis for determining that the event, incident, experience, or outcome represents a UP;

- A description of any changes to the protocol or other corrective actions that have been taken or are proposed in response to the UP.

To satisfy the requirement for prompt reporting, UPs will be reported using the following timeline:

- UPs that are serious adverse events (SAEs) will be reported to the IRB and to the DCC/study sponsor within <insert timeline in accordance with policy> of the investigator becoming aware of the event.

- Any other UP will be reported to the IRB and to the DCC/study sponsor within <insert timeline in accordance with policy> of the investigator becoming aware of the problem.

- All UPs should be reported to appropriate institutional officials (as required by an institution's written reporting procedures), the supporting agency head (or designee), and the Office for Human Research Protections (OHRP) within <insert timeline in accordance with policy> of the IRB's receipt of the report of the problem from the investigator.]

*Additional example text, applicable for device protocols:*

[An investigator shall submit to the sponsor and to the reviewing Institutional Review Board (IRB) a report of any unanticipated adverse device effect occurring during an investigation as soon as possible, but in no event later than 10 working days after the investigator first learns of the effect (21 CFR 812.150(a)(1)). A sponsor who conducts an evaluation of an unanticipated adverse device effect under 812.46(b) shall report the results of such evaluation to the Food and Drug Administration (FDA) and to all reviewing IRBs and participating investigators within 10 working days after the sponsor first receives notice of the effect. Thereafter, the sponsor shall submit such additional reports concerning the effect as FDA requests (21 CFR 812.150(b)(1)).]

<Insert text>

### 8.4.3 Reporting Unanticipated Problems to Participants

*Include content in this section if applicable; otherwise, note as not applicable.*

*Describe how participants will be informed about UPs on an individual or aggregate level.*

<Insert text>

# 9 STATISTICAL CONSIDERATIONS

*No text is to be entered in this section; rather it should be included under the relevant subheadings below.*

*The following subsections should describe the statistical tests and analysis plans for the protocol. They should indicate how the study will answer the most important questions with precision and minimal bias while remaining feasible. Many elements below can be found in ICH Guidance for Industry E9 Statistical Principles for Clinical Trials and in the CONSORT statement, which describes standards for improving the quality of reporting of randomized controlled trials.*

*State whether there will be a formal Statistical Analysis Plan (SAP). A formal SAP should be completed prior to database lock and unblinding of the study data. The SAP generally includes additional statistical analysis detail (e.g., more detail of analysis populations, summary of statistical strategies). If a separate SAP will be developed, subsections below can be summarized.*

## 9.1 Statistical Hypotheses

*State the formal, testable null and alternative hypotheses for primary and key secondary endpoints, specifying the type of comparison (e.g., superiority, equivalence or non-inferiority, dose response) and the time period over which each endpoint will be analyzed.*
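
*As a sketch of how the type of comparison changes the hypotheses, assume a continuous endpoint where higher values are better, with $\mu_T$ and $\mu_C$ the treatment and control means, $\delta = \mu_T - \mu_C$, and $\Delta > 0$ a pre-specified margin (all symbols are illustrative):*

$$
\begin{aligned}
\text{Superiority (two-sided):}\quad & H_0: \delta = 0 && H_1: \delta \neq 0 \\
\text{Non-inferiority:}\quad & H_0: \delta \le -\Delta && H_1: \delta > -\Delta \\
\text{Equivalence:}\quad & H_0: |\delta| \ge \Delta && H_1: |\delta| < \Delta
\end{aligned}
$$

*If lower values are better, the inequalities and the sign of the margin in the non-inferiority hypotheses reverse.*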

- Primary Efficacy Endpoint(s):

<Insert text>

- Secondary Efficacy Endpoint(s):

<Insert text>

## 9.2 Sample Size Determination

*Include the number of participants to recruit, screen, and enroll so that the study has adequate power to test its key hypotheses. Provide all information needed to validate your calculations and judge the feasibility of enrolling and following the necessary number of participants. In particular, specify all of the following:*

- *Outcome measure used for calculations (almost always the primary variable)*

- *Test statistic*

- *Null and alternative hypotheses*

- *Type I error rate (alpha)*

- *Power level (e.g., 80% power)*

- *Assumed event rate for dichotomous outcome (or mean and variance of continuous outcome) for each study arm, justified and referenced by historical data as much as possible*

- *Statistical method used to calculate the sample size, with a reference for it and for any software utilized*

- *Anticipated impact of dropout rates, withdrawal, cross-over to other study arms, missing data, etc. on study power (see also **Section 9.4.2, Analysis of the Primary Efficacy Endpoint(s)** and **Section 9.4.3, Analysis of the Secondary Endpoint(s)**)*

- *Method for adjusting calculations for planned interim analyses, if any (**Section 9.4.6, Planned Interim Analyses**).*

*Further, present calculations from a suitable range of assumptions to gauge the robustness of the proposed sample size.*
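
*One way to present such a range is sketched here for a dichotomous outcome. It assumes two equal arms, a two-sided z-test of proportions (normal approximation, no continuity correction), and no interim analyses; the event rates, dropout rates, and function name are hypothetical.*

```python
from math import ceil, sqrt
from statistics import NormalDist


def n_per_arm(p_control: float, p_treat: float, alpha: float = 0.05,
              power: float = 0.80, dropout: float = 0.0) -> int:
    """Participants to enroll per arm for a two-proportion comparison."""
    z = NormalDist().inv_cdf
    p_bar = (p_control + p_treat) / 2  # pooled rate under the null
    null_sd = sqrt(2 * p_bar * (1 - p_bar))
    alt_sd = sqrt(p_control * (1 - p_control) + p_treat * (1 - p_treat))
    numerator = (z(1 - alpha / 2) * null_sd + z(power) * alt_sd) ** 2
    evaluable = ceil(numerator / (p_treat - p_control) ** 2)
    # Inflate so the evaluable count remains after the assumed dropout.
    return ceil(evaluable / (1 - dropout))


print(n_per_arm(0.30, 0.45))                # 163
print(n_per_arm(0.30, 0.45, dropout=0.10))  # 182

# Sensitivity grid over hypothetical treatment rates and dropout rates.
for p_treat in (0.40, 0.45, 0.50):
    row = [n_per_arm(0.30, p_treat, dropout=d) for d in (0.0, 0.10, 0.20)]
    print(p_treat, row)
```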

*Discuss whether the sample size provides sufficient power for addressing secondary endpoints or exploratory analyses (e.g., subgroup analyses or moderator analyses involving an interaction term, **Section 9.4.9, Exploratory Analyses**).*
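
*This minimal sketch shows why a trial with good power for an overall effect may have little power for an interaction of the same size. It assumes a continuous endpoint with known standard deviation, a two-sided z-test, and two equally sized subgroups; all numbers and names are hypothetical.*

```python
from math import sqrt
from statistics import NormalDist


def power(effect: float, se: float, alpha: float = 0.05) -> float:
    """Approximate two-sided power, ignoring the negligible opposite tail."""
    nd = NormalDist()
    return nd.cdf(abs(effect) / se - nd.inv_cdf(1 - alpha / 2))


n, sd, effect = 150, 10.0, 4.0  # hypothetical per-arm n, SD, and difference

# Standard error of the overall treatment difference.
se_main = sd * sqrt(2 / n)
# Each subgroup has n/2 per arm; the interaction is a difference of two
# independent subgroup differences, so their variances add.
se_subgroup = sd * sqrt(2 / (n / 2))
se_interaction = sqrt(2) * se_subgroup

print(round(power(effect, se_main), 2))         # 0.93
print(round(power(effect, se_interaction), 2))  # 0.41
```

*Under these assumptions the interaction standard error is twice the overall one, so matching the power would take about four times the sample size.*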

<Insert text>

## 9.3 Populations for Analyses

*Clearly identify and describe the analysis datasets (e.g., which participants will be included in each). As a guide, this may include, but is not limited to, any or all of the following:*

- *Intention-to-Treat (ITT) Analysis Dataset (i.e., all randomized participants)*

- *Modified Intention-to-Treat Analysis Dataset (e.g., participants who took at least one dose of study intervention and/or have some particular amount of follow-up outcome data)*

- *Safety Analysis Dataset: defines the subset of participants for whom safety analyses will be conducted (e.g., participants who took at least one dose of study intervention)*

- *Per-Protocol Analysis Dataset: defines a subset of the participants in the full analysis (ITT) set who complied with the protocol sufficiently to ensure that these data would be likely to represent the effects of study intervention according to the underlying scientific model (e.g., participants who took at least 80% of study intervention for 80% of the days within the maintenance period)*

- *Other datasets that may be used for sensitivity analyses*
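
*The example definitions above can be sketched as dataset flags. This is a minimal sketch, assuming the modified ITT set requires both a dose and follow-up data; the field names and participants are hypothetical.*

```python
from dataclasses import dataclass


@dataclass
class Participant:  # hypothetical record layout
    pid: str
    randomized: bool
    doses_taken: int
    has_follow_up: bool
    adherent_days: int     # days on which at least 80% was taken
    maintenance_days: int  # length of the maintenance period


def datasets(p: Participant) -> set:
    """Return the analysis datasets that include this participant."""
    dosed = p.doses_taken >= 1
    flags = {
        "ITT": p.randomized,
        "mITT": p.randomized and dosed and p.has_follow_up,  # assumption
        "Safety": dosed,
        "PP": p.randomized and p.adherent_days / p.maintenance_days >= 0.80,
    }
    return {name for name, included in flags.items() if included}


cohort = [
    Participant("P01", True, 90, True, 85, 90),  # adherent
    Participant("P02", True, 40, True, 40, 90),  # below the 80% threshold
    Participant("P03", True, 2, False, 2, 90),   # no follow-up data
    Participant("P04", True, 0, False, 0, 90),   # never dosed
]
for p in cohort:
    print(p.pid, sorted(datasets(p)))
```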

<Insert text>

## 9.4 Statistical Analyses

*No text is to be entered in this section; rather it should be included under the relevant subheadings below.*

*The following subsections should include a description of the planned statistical methods.*

### 9.4.1 General Approach

*As a guide, the following should be addressed, as appropriate:*

- *For descriptive statistics, describe how categorical and continuous data will be presented (e.g., percentages, means with standard deviations, median, range).*

- *For inferential tests, indicate the p-value and confidence intervals for statistical significance (Type I error) and whether one or two-tailed.*

- *Indicate whether covariates will be pre-specified in the sections below or later in a SAP.*

- *State whether checks of assumptions (e.g., normality) underlying statistical procedures will be performed and whether any corrective procedures will be applied (e.g., transformation or nonparametric tests).*

<Insert text>

### 9.4.2 Analysis of the Primary Efficacy Endpoint(s)

*For each primary endpoint:*

- *Define the measurement or observation and describe how it is calculated, if not readily apparent*

- *Describe the scale (nominal/binary/categorical, ordinal, interval); state if it is measured as a single endpoint/summary measure or repeated measure*

- *Describe the statistical procedure(s) that will be used to analyze the primary endpoint (e.g., multiple regression, repeated measures mixed models, logistic regression, Analysis of Covariance (ANCOVA)). Describe the covariates and factors in the model. Provide your rationale for covariates and how they will be selected to achieve a parsimonious model. If the decision to specify covariates is deferred for the SAP, indicate here.*

- *Describe how results of statistical procedure(s) will be presented (e.g., adjusted means (Least-squares means (LSMEANS)) with standard errors, odds ratios with 95% confidence intervals, prevalence rates, number-needed-to-treat)*

- *Describe details to check assumptions required for certain types of analyses (e.g., proportional hazards, transformations or, when appropriate, nonparametric tests)*

- *Describe the Populations for which the analysis will be conducted, as discussed in **Section 9.3, Populations for Analyses***

- *Describe how missing data will be handled (e.g., type of imputation technique, if any, and provide justification), and approach to handling outliers, nonadherence and lost to follow-up*

- *If there is more than one primary endpoint or more than one analysis of a particular endpoint, state the statistical adjustment used for Type I error criteria or give reasons why it was considered unnecessary.*
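
*As a sketch of a fully stated model, assume a continuous primary endpoint analyzed by ANCOVA with a single covariate. Here $Y_i$ is the outcome for participant $i$, $T_i$ is 1 for treatment and 0 for control, $X_i$ is the baseline value, and $\bar{X}$ is the overall baseline mean (all symbols are illustrative):*

$$
\begin{aligned}
Y_i &= \beta_0 + \beta_1 T_i + \beta_2 X_i + \varepsilon_i, \qquad \varepsilon_i \sim N(0, \sigma^2) \\
\text{LSMEAN}(t) &= \hat{\beta}_0 + \hat{\beta}_1 t + \hat{\beta}_2 \bar{X}, \qquad t \in \{0, 1\} \\
\text{LSMEAN}(1) - \text{LSMEAN}(0) &= \hat{\beta}_1
\end{aligned}
$$

*Both adjusted means are evaluated at the same baseline value, so their difference is the baseline-adjusted treatment effect.*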

*Note: if there is more than one endpoint, the statistical approach for endpoints with the same analytic issues can be described as a group.*
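
*For a binary endpoint, two of the presentation formats listed above can be sketched from a 2x2 table. This minimal sketch assumes an unadjusted odds ratio with a Wald interval on the log scale and no zero cells; the counts and function name are hypothetical.*

```python
from math import exp, log, sqrt
from statistics import NormalDist


def summarize_binary(x_t: int, n_t: int, x_c: int, n_c: int,
                     level: float = 0.95) -> tuple:
    """Return (odds ratio, lower limit, upper limit, NNT) for responders."""
    a, b, c, d = x_t, n_t - x_t, x_c, n_c - x_c
    odds_ratio = (a * d) / (b * c)
    se_log = sqrt(1 / a + 1 / b + 1 / c + 1 / d)  # SE of the log odds ratio
    half_width = NormalDist().inv_cdf(0.5 + level / 2) * se_log
    lower = exp(log(odds_ratio) - half_width)
    upper = exp(log(odds_ratio) + half_width)
    nnt = 1 / (x_t / n_t - x_c / n_c)  # reciprocal of the risk difference
    return odds_ratio, lower, upper, nnt


# Hypothetical responders: 75/150 on treatment, 45/150 on control.
or_, lo, hi, nnt = summarize_binary(75, 150, 45, 150)
print(f"OR {or_:.2f} (95% CI {lo:.2f} to {hi:.2f}), NNT {nnt:.1f}")
# OR 2.33 (95% CI 1.45 to 3.75), NNT 5.0
```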

<Insert text>

### 9.4.3 Analysis of the Secondary Endpoint(s)

*For each secondary endpoint:*

- *Note if analysis of secondary endpoint(s) are dependent on findings of primary endpoint*

- *Define the measurement or observation and describe how it is calculated, if not readily apparent*

- *Describe the scale (nominal/binary/categorical, ordinal, and interval); state if it is measured as a single endpoint/summary measure or repeated measure.*

- *Describe the statistical procedure(s) that will be used to analyze the secondary endpoint (e.g., multiple regression, repeated measures mixed models, logistic regression, ANCOVA). Describe the covariates and factors in the model. Provide rationale for covariates and how they will be selected to achieve a parsimonious model. If decision to specify covariates is deferred for the SAP, indicate here.*

- *Describe how results of statistical procedure(s) will be presented (e.g., adjusted means (LSMEANS) with standard errors, odds ratios with 95% confidence intervals, prevalence rates, and number-needed-to-treat).*

- *Describe details to check assumptions required for certain types of analyses (e.g., proportional hazards, transformations or, when appropriate, nonparametric tests).*

- *Describe the Populations for which the analysis will be conducted as discussed in **Section 9.3, Populations for Analyses.***

- *Describe how missing data will be handled (e.g., type of imputation technique, if any, and provide justification), and approach to handling outliers, nonadherence and lost to follow-up.*

- *If there is more than one primary endpoint or more than one analysis of a particular endpoint, state the statistical adjustment used for Type I error criteria or give reasons why it was considered unnecessary.*

*Note if more than one endpoint: the statistical approach for endpoints with the same analytic issues can be described as a group.*
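
*One possible way to combine dependence on the primary endpoint with a Type I error adjustment is serial gatekeeping followed by the Holm procedure. The template does not prescribe either method; this is a minimal sketch with hypothetical endpoint names and p-values.*

```python
def holm(p_values: dict, alpha: float) -> set:
    """Holm step-down procedure: return the endpoints declared significant."""
    ordered = sorted(p_values, key=p_values.get)  # smallest p-value first
    significant = set()
    for k, name in enumerate(ordered):
        if p_values[name] > alpha / (len(ordered) - k):
            break  # stop at the first hypothesis that is not rejected
        significant.add(name)
    return significant


def gatekept_secondaries(p_primary: float, p_secondary: dict,
                         alpha: float = 0.05) -> set:
    """Test secondary endpoints only if the primary endpoint is significant."""
    return holm(p_secondary, alpha) if p_primary <= alpha else set()


secondary = {"S1": 0.010, "S2": 0.030, "S3": 0.040}  # hypothetical p-values

print(gatekept_secondaries(0.012, secondary))  # {'S1'}
print(gatekept_secondaries(0.080, secondary))  # set()
```

*S2 and S3 are both below 0.05, but S2 misses its Holm threshold of 0.025, so testing stops there.*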

<Insert text>

### 9.4.4 Safety Analyses

*Describe how safety endpoints will be analyzed (e.g., as summary statistics during treatment and/or as change scores from baselines such as shift tables). If your study is evaluating a formal safety endpoint, all of the factors to be included in **Section 9.4.2, Analysis of the Primary Efficacy Endpoint(s)** should be included here. Describe how AEs will be coded (e.g., Medical Dictionary for Regulatory Activities (MedDRA)), calculated (e.g., each AE will be counted once only for a given participant), presented (e.g., severity, frequency, and relationship of AEs to study intervention will be presented by System Organ Class (SOC) and preferred term groupings) and what information will be reported about each AE (e.g., start date, stop date, severity, relationship, expectedness, outcome, and duration). Adverse events leading to premature discontinuation from the study intervention and serious treatment-emergent AEs should be presented either in a table or a listing. The information included here should be consistent with the information contained within **Section 8.2, Safety and Other Assessments**.*
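
*Counting each AE once per participant can be sketched as follows. This minimal sketch assumes AEs are already coded to an SOC and preferred term and that the safety dataset supplies the denominators; the records and arm sizes are hypothetical.*

```python
from collections import defaultdict

# Hypothetical coded AE records: (participant, arm, SOC, preferred term).
records = [
    ("P01", "A", "Gastrointestinal disorders", "Nausea"),
    ("P01", "A", "Gastrointestinal disorders", "Nausea"),  # repeat episode
    ("P02", "A", "Gastrointestinal disorders", "Nausea"),
    ("P03", "B", "Nervous system disorders", "Headache"),
]
arm_size = {"A": 10, "B": 10}  # hypothetical safety dataset counts


def ae_incidence(rows: list, denominators: dict) -> dict:
    """Map (arm, SOC, term) to (participants affected, percent of arm)."""
    affected = defaultdict(set)
    for pid, arm, soc, term in rows:
        affected[(arm, soc, term)].add(pid)  # a set drops repeat episodes
    return {key: (len(pids), 100 * len(pids) / denominators[key[0]])
            for key, pids in affected.items()}


table = ae_incidence(records, arm_size)
for (arm, soc, term), (count, pct) in sorted(table.items()):
    print(f"{arm} | {soc} | {term} | {count} ({pct:.1f}%)")
```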

<Insert text>

### 9.4.5 Baseline Descriptive Statistics

*Include content in this section if applicable; otherwise, note as not applicable.*

*Intervention groups should be compared on baseline characteristics, including demographics and laboratory measurements, using descriptive statistics. Discuss the planned baseline descriptive statistics and indicate whether inferential statistics will be used.*
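
*A purely descriptive baseline summary by group might look like this minimal sketch, assuming one continuous and one categorical characteristic with no missing values; the data and helper names are hypothetical.*

```python
from collections import Counter
from statistics import mean, median, stdev


def describe_continuous(values: list) -> dict:
    """n, mean, sample standard deviation, median, and range."""
    return {"n": len(values), "mean": mean(values), "sd": stdev(values),
            "median": median(values), "range": (min(values), max(values))}


def describe_categorical(values: list) -> dict:
    """Count and percentage for each category."""
    return {level: (count, 100 * count / len(values))
            for level, count in Counter(values).items()}


# Hypothetical baseline data by intervention group.
baseline = {
    "A": {"age": [54, 61, 47, 66, 58], "sex": ["F", "M", "F", "F", "M"]},
    "B": {"age": [50, 63, 59, 45, 60], "sex": ["M", "M", "F", "M", "F"]},
}
for arm, data in baseline.items():
    print(arm, describe_continuous(data["age"]))
    print(arm, describe_categorical(data["sex"]))
```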

<Insert text>

### 9.4.6 Planned Interim Analyses

*Include content in this section if applicable, otherwise note as not-applicable.*

*This section should describe the types of statistical interim analyses and halting guidelines (if any) that are proposed, including their timing and who reviews the interim analyses. In addition, if the interim analyses could result in an adjusted sample size, discuss the statistical algorithm to be used when evaluating results. Pre-specify, to the extent possible, the criteria that would prompt an interim review of safety and efficacy data and trial futility. Describe who performs the statistical analysis and who reviews the analysis. In addition, discuss whether they are unblinded and how the blinding will be preserved.*

*If statistical rules will be used to halt enrollment into all or a portion of the study (e.g., for safety or futility), describe the statistical techniques and their operating characteristics. If formal interim analyses will be performed, provide unambiguous and complete instructions so that an independent statistician could perform the analyses.*

*Describe safety findings that would prompt temporary suspension of enrollment and/or study intervention use until a safety review is convened (either routine or ad hoc). Provide details of the proposed rules for halting study enrollment or study intervention/administration of study product for safety, including whether they pertain to the entire study, specific study arms or participant subgroups, or other components of the study.*

*State how endpoints will be monitored, the frequency of monitoring, and the specific definitions of proposed halting guidelines. Examples of findings that might trigger a safety review are the number of SAEs overall, the number of occurrences of a particular type of SAE, severe AEs/reactions, or increased frequency of events.*
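
*The operating characteristics of a count-based trigger can be sketched with the binomial distribution. This minimal sketch assumes independent participants and a hypothetical rule that pauses enrollment if 4 or more of the first 20 treated participants have a particular SAE; the event rates are also hypothetical.*

```python
from math import comb


def prob_trigger(n: int, k: int, p: float) -> float:
    """P(at least k of n participants have the event) at true event rate p."""
    return sum(comb(n, x) * p**x * (1 - p) ** (n - x) for x in range(k, n + 1))


N, K = 20, 4  # hypothetical halting rule

false_alarm = prob_trigger(N, K, 0.05)  # assumed acceptable rate
detection = prob_trigger(N, K, 0.25)    # assumed unacceptable rate

print(round(false_alarm, 3), round(detection, 3))  # 0.016 0.775
```

*Reporting both probabilities shows how often the rule would pause a safe intervention and how often it would catch an unsafe one.*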

*Also, discuss the impact of the interim analysis (if being done) on the final efficacy analyses, particularly on Type I error.*
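
*Illustrative sketch (instructional, delete before finalizing): testing at the full nominal level at both an interim and a final look inflates the overall Type I error rate. This example quantifies the inflation and shows one common remedy, the Lan-DeMets O'Brien-Fleming-type spending function. It assumes normally distributed test statistics and one interim look at information fraction `t`; the choice of spending function and the function names are assumptions.*

```python
from math import sqrt
from statistics import NormalDist

N = NormalDist()


def naive_type1(t, alpha=0.05, steps=2000):
    """Overall two-sided Type I error if both looks use the unadjusted alpha."""
    c = N.inv_cdf(1 - alpha / 2)
    rho, s = sqrt(t), sqrt(1 - t)  # under H0, Z2 | Z1 = z ~ N(rho * z, s ** 2)
    h = 2 * c / steps
    total = alpha  # probability of rejecting at the interim look
    for i in range(steps):  # midpoint rule over the continuation region
        z = -c + (i + 0.5) * h
        reject_final = N.cdf((-c - rho * z) / s) + 1 - N.cdf((c - rho * z) / s)
        total += N.pdf(z) * reject_final * h
    return total


def obf_spent(t, alpha=0.025):
    """Cumulative one-sided alpha spent by information fraction t."""
    return 2 - 2 * N.cdf(N.inv_cdf(1 - alpha / 2) / sqrt(t))


# Hypothetical interim look halfway through the planned information.
print(round(naive_type1(0.5), 3))  # 0.083
print(round(obf_spent(0.5), 4))    # 0.0015
```

*The spending function gives only the cumulative alpha available at each look; the corresponding stopping boundaries would be derived with validated group sequential software.*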

*This section should be consistent with **Section 7, Study Intervention Discontinuation and Participant Discontinuation/Withdrawal.***

<Insert text>

### 9.4.7 Sub-Group Analyses

*Describe how the primary endpoint will be analyzed based on age, sex, race/ethnicity or other demographic characteristic(s) or provide justification for why such analyses are not warranted (e.g., study intervention only for use in men or children).*

*Describe how the secondary endpoint(s) will be analyzed based on age, sex, race/ethnicity or other demographic characteristic(s) or provide justification for why such analyses are not warranted (e.g., study intervention only for use in men or children).*
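
*Illustrative sketch (instructional, delete before finalizing): one way to ask whether a treatment effect differs between two subgroups is to test the difference between the effects directly (an interaction test), rather than comparing separate p-values. This example assumes independent subgroups and approximately normal estimates; the function name and numbers are hypothetical.*

```python
from math import sqrt
from statistics import NormalDist


def interaction_test(effect_1, se_1, effect_2, se_2, level=0.95):
    """Difference between two independent subgroup effects, with CI and p-value."""
    normal = NormalDist()
    diff = effect_1 - effect_2
    se = sqrt(se_1 ** 2 + se_2 ** 2)  # variances add for independent estimates
    margin = normal.inv_cdf(0.5 + level / 2) * se
    p_value = 2 * (1 - normal.cdf(abs(diff) / se))  # two-sided
    return {"diff": diff, "ci": (diff - margin, diff + margin), "p": p_value}


# Hypothetical treatment effects and standard errors in two subgroups.
result = interaction_test(effect_1=5.0, se_1=3.0, effect_2=1.0, se_2=4.0)
print(result)
```

*For ratio measures (e.g., odds or hazard ratios), the same calculation would be applied on the log scale.*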

<Insert text>

### 9.4.8 Tabulation of Individual Participant Data

*State whether individual participant data will be listed by measure and time point.*

<Insert text>

### 9.4.9 Exploratory Analyses

*Exploratory analyses cannot be used as confirmatory proof for registration trials. All planned exploratory analyses should be specified in the protocol.*

<Insert text>

# 10 SUPPORTING DOCUMENTATION AND OPERATIONAL CONSIDERATIONS

*No text is to be entered in this section; rather it should be included under the relevant subheadings below.*

## 10.1 Regulatory, Ethical, and Study Oversight Considerations

*No text is to be entered in this section; rather it should be included under the relevant subheadings below.*

*The following subsections should include a description of the regulatory and ethical considerations, and context for the conduct of the trial. Of note, the guiding ethical principles being followed by this study are included in the **Statement of Compliance** at the beginning of this protocol. For NIH Intramural Research Program studies only: A statement referencing compliance with NIH Human Research Protections Program policies and procedures is adequate for **Subsection 10.1.1, Informed Consent Process.***

### 10.1.1 Informed Consent Process

*No text is to be entered in this section; rather it should be included under the relevant subheadings below.*

*The following subsections should describe the procedures for obtaining and documenting informed consent of study participants. State if a separate screening consent will be used. If a separate screening consent will not be used, the study consent must be signed prior to conducting study screening procedures.*

*In obtaining and documenting informed consent, the investigator must comply with applicable regulatory requirements (e.g., 45 CFR Part 46, 21 CFR Part 50, 21 CFR Part 56) and should adhere to ICH GCP. Prior to the beginning of the trial, the investigator should have the IRB's written approval for the protocol and the written informed consent form(s) and any other written information to be provided to the participants.*

#### 10.1.1.1 Consent/Assent and Other Informational Documents Provided to Participants

*This section should demonstrate that the consent form contains all required regulatory elements. List all consent and/or assent documents and materials submitted with this protocol. Include consent and/or assent forms, printed or web-based materials, phone scripts, and any other related material.*

*If needed, describe special documents or materials (e.g., Braille, another language, audio recording).*

*Example text provided as a guide, customize as needed:*

[Consent forms describing in detail the study intervention, study procedures, and risks are given to the participant and written documentation of informed consent is required prior to starting intervention/administering study intervention. The following consent materials are submitted with this protocol <insert list>.]

<Insert text>

#### 10.1.1.2 Consent Procedures and Documentation

*Describe how informed consent will be administered. Describe any proposed waivers or alterations to informed consent. Describe any special circumstances regarding obtaining consent. Describe plans for obtaining consent from speakers of languages other than English. Describe procedures for obtaining surrogate consent for those unable to consent on their own behalf. This section should be consistent with **Section 5.5, Strategies for Recruitment and Retention** when describing consent plans and special considerations for children or other vulnerable participants. Address re-consent processes for children who become adults or are emancipated during the study.*

*Example text provided as a guide, customize as needed:*

[Informed consent is a process that is initiated prior to the individual's agreeing to participate in the study and continues throughout the individual's study participation. Consent forms will be Institutional Review Board (IRB)-approved and the participant will be asked to read and review the document. The investigator will explain the research study to the participant and answer any questions that may arise. A verbal explanation will be provided in terms suited to the participant's comprehension of the purposes, procedures, and potential risks of the study and of their rights as research participants. Participants will have the opportunity to carefully review the written consent form and ask questions prior to signing. The participants should have the opportunity to discuss the study with their family or surrogates or think about it prior to agreeing to participate. The participant will sign the informed consent document prior to any procedures being done specifically for the study. Participants must be informed that participation is voluntary and that they may withdraw from the study at any time, without prejudice. A copy of the informed consent document will be given to the participants for their records. The informed consent process will be conducted and documented in the source document (including the date), and the form signed, before the participant undergoes any study-specific procedures. The rights and welfare of the participants will be protected by emphasizing to them that the quality of their medical care will not be adversely affected if they decline to participate in this study.]

<Insert text>

### 10.1.2 Study Discontinuation and Closure

*List possible reasons for termination or temporary suspension of the study (e.g., study closure based on PI decision, sponsor/funder decision, regulatory or other oversight bodies; review of serious, unexpected, and related AEs; noncompliance; futility). For any study that is prematurely terminated or temporarily suspended, the PI will promptly inform study participants, the IRB, and sponsor and provide the reason(s) for the termination or temporary suspension.*

*When a study is prematurely terminated, refer to **Section 7, Study Intervention Discontinuation and Participant Discontinuation/Withdrawal**, for handling of enrolled study participants.*

*Example text provided as a guide, customize as needed:*

[This study may be temporarily suspended or prematurely terminated if there is sufficient reasonable cause. Written notification, documenting the reason for study suspension or termination, will be provided by the suspending or terminating party to <study participants, investigator, funding agency, the Investigational New Drug (IND) or Investigational Device Exemption (IDE) sponsor, and regulatory authorities>. If the study is prematurely terminated or suspended, the Principal Investigator (PI) will promptly inform study participants, the Institutional Review Board (IRB), and the sponsor and will provide the reason(s) for the termination or suspension. Study participants will be contacted, as applicable, and informed of changes to the study visit schedule.

Circumstances that may warrant termination or suspension include, but are not limited to:

- Determination of unexpected, significant, or unacceptable risk to participants

- Demonstration of efficacy that would warrant stopping

- Insufficient compliance with protocol requirements

- Data that are not sufficiently complete and/or evaluable

- Determination that the primary endpoint has been met

- Determination of futility

Study may resume once concerns about safety, protocol compliance, and data quality are addressed, and satisfy the sponsor, IRB and/or Food and Drug Administration (FDA).]

<Insert text>

### 10.1.3 Confidentiality and Privacy

*This section will describe protections for maintaining confidentiality of participant data, including, but not limited to forms, records and samples and participant privacy.*

*Include procedures for maintaining participant confidentiality, privacy protections, any special data security requirements, and record retention per the sponsor's requirements. Describe who would have access to records, including the investigator and other study staff, the clinical monitor, funding institutions, representatives of the NIH Institute or Center (IC), IND/IDE sponsor, representatives from the IRB, regulatory agencies, and representatives of the pharmaceutical company supplying product to be tested. In addition, consider inclusion of the following information:*

- *Describe whether identifiers will be attached to data/samples, or whether data will be coded or unlinked.*

- *If unlinked or coded, and additional information (e.g., age, ethnicity, sex, diagnosis) is available, discuss whether this might make specific individuals or families identifiable.*

- *If research data/samples will be coded, describe how access to the "key" for the code will be limited. Include a description of security measures (password-protected database, locked drawer, other). List names or positions of persons with access to the key.*

- *Include a discussion of the circumstances in which data or samples will be shared with other researchers.*

- *Include a discussion of plans to publish participants' family pedigrees, with a description of measures to minimize the chance of identifying specific families.*

- *Describe any situations in which personally identifiable information will be released to third parties.*

- *State who has access to records, data, and samples. Consider whether monitors or auditors other than the study investigators will need access.*

- *Discuss any additional features to protect confidentiality (e.g., use of a certificate of confidentiality).*

- *Describe approaches to ensure the privacy of study participants.*
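
*Illustrative sketch (instructional, delete before finalizing): two of the items above, coding with a separately held key and checking whether remaining variables could identify someone, can be pictured as follows. The code format, field names, records, and minimum group size `k` are hypothetical, and the check is a simple small-cell count rather than a full re-identification risk assessment.*

```python
import secrets
from collections import Counter


def assign_codes(identifiers):
    """Build the key: identifier -> random study code unrelated to the identifier."""
    key, used = {}, set()
    for identifier in identifiers:
        if identifier in key:
            continue  # one code per participant
        code = "S-" + secrets.token_hex(4)  # hypothetical code format
        while code in used:  # redraw on the rare collision
            code = "S-" + secrets.token_hex(4)
        used.add(code)
        key[identifier] = code
    return key


def small_cells(records, fields, k=2):
    """Combinations of the given fields shared by fewer than k records."""
    counts = Counter(tuple(r[f] for f in fields) for r in records)
    return [combo for combo, n in counts.items() if n < k]


# Hypothetical records, not study data.
raw = [
    {"mrn": "A1", "age_band": "40-49", "sex": "F"},
    {"mrn": "A2", "age_band": "40-49", "sex": "F"},
    {"mrn": "A3", "age_band": "80-89", "sex": "M"},
]
key = assign_codes(r["mrn"] for r in raw)  # store apart, with restricted access
coded = [
    {"id": key[r["mrn"]], "age_band": r["age_band"], "sex": r["sex"]} for r in raw
]
print(small_cells(coded, ["age_band", "sex"]))  # [('80-89', 'M')]
```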

*For some studies, a Certificate of Confidentiality (CoC) may be necessary. A CoC protects researchers and research institutions from being forced to provide identifying information on study participants to any federal, state, or local authority. Authorization comes from NIH through section 301(d) of the Public Health Service Act (42 U.S.C. 241(d)), which gives the Secretary of Health and Human Services the authority to protect the privacy of study participants. Refer to the NIH Certificate of Confidentiality Kiosk for more details.*

*Example text provided as a guide, customization will be required to address all aspects that should be included in this section:*

[Participant confidentiality and privacy is strictly held in trust by the participating investigators, their staff, and the sponsor(s) and their interventions. This confidentiality is extended to cover testing of biological samples and genetic tests in addition to the clinical information relating to participants. Therefore, the study protocol, documentation, data, and all other information generated will be held in strict confidence. No information concerning the study or the data will be released to any unauthorized third party without prior written approval of the sponsor.

All research activities will be conducted in as private a setting as possible.

The study monitor, other authorized representatives of the sponsor, representatives of the Institutional Review Board (IRB), regulatory agencies or pharmaceutical company supplying study product may inspect all documents and records required to be maintained by the investigator, including but not limited to, medical records (office, clinic, or hospital) and pharmacy records for the participants in this study. The clinical study site will permit access to such records.

The study participant's contact information will be securely stored at each clinical site for internal use during the study. At the end of the study, all records will continue to be kept in a secure location for as long a period as dictated by the reviewing IRB, Institutional policies, or sponsor requirements.

Study participant research data, which is for purposes of statistical analysis and scientific reporting, will be transmitted to and stored at the <specify name of Data Coordinating Center>. This will not include the participant's contact or identifying information. Rather, individual participants and their research data will be identified by a unique study identification number. The study data entry and study management systems used by clinical sites and by <specify name of Data Coordinating Center> research staff will be secured and password protected. At the end of the study, all study databases will be de-identified and archived at the <specify name of Data Coordinating Center>.

Certificate of Confidentiality (if applicable)

To further protect the privacy of study participants, a Certificate of Confidentiality will be issued by the National Institutes of Health (NIH). This certificate protects identifiable research information from forced disclosure. It allows the investigator and others who have access to research records to refuse to disclose identifying information on research participation in any civil, criminal, administrative, legislative, or other proceeding, whether at the federal, state, or local level. By protecting researchers and institutions from being compelled to disclose information that would identify research participants, Certificates of Confidentiality help achieve the research objectives and promote participation in studies by helping assure confidentiality and privacy to participants.]

<Insert text>

### 10.1.4 Future Use of Stored Specimens and Data

*If intended specimens or residual specimens are retained after the study is complete, include the provisions for consent and the options that are available for the participant to agree to the future use of his/her specimens, images, audio or video recordings. Specify the location(s), if other than the clinical site, where specimens or other data will be maintained, how long specimens or other data will be stored, if the site's IRB will review future studies, and protections of confidentiality for any future studies with the stored specimens or data (e.g., specimens will be coded, bar-coded, de-identified, identifying information will be redacted from audio recording transcripts). Include a statement that genetic testing will or will not be performed.*

*See also **Section 10.1.3, Confidentiality and Privacy** and **Section 10.1.9, Data Handling and Record Keeping**, for further information on future use of study records.*

*Example text provided as a guide, customize as needed:*

[Data collected for this study will be analyzed and stored at the <specify name of Data Coordinating Center >. After the study is completed, the de-identified, archived data will be transmitted to and stored at the <specify name of Data Repository>, for use by other researchers including those outside of the study. Permission to transmit data to the <specify name of Data Repository> will be included in the informed consent.

With the participant's approval and as approved by local Institutional Review Boards (IRBs), de-identified biological samples will be stored at the <specify name of Biosample Repository> with the same goal as the sharing of data with the <specify name of Data Repository>. These samples could be used to research the causes of <specify condition(s)>, its complications and other conditions for which individuals with < specify condition(s)> are at increased risk, and to improve treatment. The <specify name of Repository> will also be provided with a code-link that will allow linking the biological specimens with the phenotypic data from each participant, maintaining the blinding of the identity of the participant.

During the conduct of the study, an individual participant can choose to withdraw consent to have biological specimens stored for future research. However, withdrawal of consent with regard to biosample storage may not be possible after the study is completed.

When the study is completed, access to study data and/or samples will be provided through the <specify name of Repository>.]

<Insert text>

### 10.1.5 Key Roles and Study Governance

*Provide the name and contact information of the Principal Investigator and the Medical Monitor.*


| **Principal Investigator** | **Medical Monitor**   |
|----------------------------|-----------------------|
| *Name, degree, title*      | *Name, degree, title* |
| *Institution Name*         | *Institution Name*    |
| *Address*                  | *Address*             |
| *Phone Number*             | *Phone Number*        |
| *Email*                    | *Email*               |

*In addition, briefly describe any study leadership committees (e.g., Steering Committee, Executive Committee, Subcommittee) and their roles. It is not necessary to list specific members. Also describe country-specific administrative requirements or functions that materially affect the conduct of the study. The MOP should list the roles and responsibilities of study team members involved in the conduct, management, or oversight of the trial.*

<Insert text>

### 10.1.6 Safety Oversight

*Appropriate safety oversight should be used for each trial. This could include a Safety Monitoring Committee (SMC)*[^3]*, Data Safety Monitoring Board (DSMB)*[^4]*, Safety Assessment Committee*[^5]*, and/or an Independent Safety Monitor (ISM)*[^6]*. Independent oversight is an important component to ensure human subjects' protection and data integrity and should be considered for each study. In this section, the type of safety oversight should be clearly identified along with any known responsibilities for the oversight of safety and data integrity in the study. Describe the composition of the SMC or DSMB, frequency of interim data review, final data analysis and method of reviews. A separate DSMB Charter will provide further detail of DSMB membership, responsibilities and administration of the DSMB.*

*Example text provided as a guide, customize as needed:*

[Safety oversight will be under the direction of a Data and Safety Monitoring Board (DSMB) composed of individuals with the appropriate expertise, including <list expertise>. Members of the DSMB should be independent from the study conduct and free of conflict of interest, or measures should be in place to minimize perceived conflict of interest. The DSMB will meet at least semiannually to assess safety and efficacy data on each arm of the study. The DMSB will operate under the rules of an approved charter that will be written and reviewed at the organizational meeting of the DSMB. At this time, each data element that the DSMB needs to assess will be clearly defined. The DSMB will provide its input to <specify the study sponsor/National Institutes of Health staff/other>.]

<Insert text>

### 10.1.7 Clinical Monitoring

*Site monitoring is conducted to ensure that the rights and well-being of trial participants are protected, that the reported trial data are accurate, complete, and verifiable, and that the conduct of the trial is in compliance with the currently approved protocol/amendment(s), with ICH GCP, and with applicable regulatory requirement(s).*

*This section should give a general description of how the conduct and progress of the clinical investigation will be monitored (i.e., who will conduct the monitoring; the type, frequency, and extent of monitoring; who will receive monitoring reports; and whether independent audits of the monitoring will be conducted). This section may refer to a separate detailed clinical monitoring plan.*

*A separate clinical monitoring plan (CMP) should describe in detail who will conduct the monitoring, at what frequency monitoring will be done, at what level of detail monitoring will be performed, and the distribution of monitoring reports. A CMP ordinarily should focus on preventing or mitigating important and likely risks, identified by a risk assessment, to critical data and processes.*

*The types (e.g., on-site, centralized), frequency (e.g., early, for initial assessment and training versus throughout the study), and extent (e.g., comprehensive (100% data verification) versus targeted or random review of certain data (less than 100% data verification)) of monitoring activities will depend on a range of factors, considered during the risk assessment, including the complexity of the study design, types of study endpoints, clinical complexity of the study population, geography, relative experience of the PI and of the sponsor with the PI, electronic data capture, relative safety of the study intervention, stage of the study, and quantity of data.*
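
*Illustrative sketch (instructional, delete before finalizing): when less than 100% of data will be verified, one way to reason about the extent of random review is the chance that the sample contains at least one erroneous record. This example assumes simple random sampling without replacement and that any sampled error is detected; the counts and function name are hypothetical.*

```python
from math import comb


def prob_detect(total, erroneous, sampled):
    """Hypergeometric probability that a random sample includes at least one error."""
    # Samples drawn entirely from error-free records, over all possible samples.
    prob_miss_all = comb(total - erroneous, sampled) / comb(total, sampled)
    return 1 - prob_miss_all


# Hypothetical site: 500 records, 10 of which contain an error.
for fraction in (0.05, 0.10, 0.25, 1.00):
    n = round(500 * fraction)
    print(f"{fraction:.0%} verified: P(detect) = {prob_detect(500, 10, n):.2f}")
```

*A random sample can reveal that a recurring problem exists, but it will not find every error, which is one reason critical variables may warrant targeted verification.*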

*If a separate CMP is not used, include all the details noted above in this section of the protocol.*

*Example text when a **separate CMP is being used** is provided as a guide, customize as needed:*

[Clinical site monitoring is conducted to ensure that the rights and well-being of trial participants are protected, that the reported trial data are accurate, complete, and verifiable, and that the conduct of the trial is in compliance with the currently approved protocol/amendment(s), with International Conference on Harmonisation Good Clinical Practice (ICH GCP), and with applicable regulatory requirement(s).

- Monitoring for this study will be performed by <insert text>.

- <Insert brief description of type of monitoring (e.g., on-site, centralized), frequency (e.g., early, for initial assessment and training versus throughout the study), and extent (e.g., comprehensive (100% data verification) versus targeted or random review of certain data (less than 100% data verification or targeted data verification of endpoint, safety, and other key data variables))>.

- <Insert text> will be provided copies of monitoring reports within <x> days of the visit.

- Details of clinical site monitoring are documented in a Clinical Monitoring Plan (CMP). The CMP describes in detail who will conduct the monitoring, at what frequency monitoring will be done, at what level of detail monitoring will be performed, and the distribution of monitoring reports.

- Independent audits <will/will not> be conducted by <insert text> to ensure monitoring practices are performed consistently across all participating sites and that monitors are following the CMP.]

OR

*Example text when a **separate CMP is not being used** is provided as a guide, customize as needed:*

[Clinical site monitoring is conducted to ensure that the rights and well-being of trial participants are protected, that the reported trial data are accurate, complete, and verifiable, and that the conduct of the trial is in compliance with the currently approved protocol/amendment(s), with International Conference on Harmonisation Good Clinical Practice (ICH GCP), and with applicable regulatory requirement(s).

- <Insert detailed description of who will conduct the monitoring, the type of monitoring (e.g., on-site, centralized), frequency (e.g., early, for initial assessment and training versus throughout the study), and extent (e.g., comprehensive (100% data verification) versus targeted or random review of certain data (less than 100% data verification or targeted data verification of endpoint, safety, and other key data variables)), and the distribution of monitoring reports>.

- Independent audits <will/will not> be conducted by <insert text> to ensure monitoring practices are performed consistently across all participating sites.]

<Insert text>

### 10.1.8 Quality Assurance and Quality Control

*This section will briefly describe the plans for quality management, the system for assessing the quality of processes within a system. Quality management encompasses quality assurance (QA)*[^7] *and quality control (QC)*[^8]*.*

*Each site, both clinical and laboratory, should have SOPs for quality management that describe:*

- *How data and biological specimens (when applicable) will be evaluated for compliance with the protocol, ethical standards, and regulatory requirements, and for accuracy in relation to source documents.*

- *The documents to be reviewed (e.g., CRFs, clinic notes, product accountability records, specimen tracking logs, questionnaires, audio or video recordings), who is responsible, and the frequency of reviews.*

- *Who will be responsible for addressing QA issues (e.g., correcting procedures that are not in compliance with the protocol) and QC issues (e.g., correcting errors in data entry).*

- *Staff training methods and how such training will be tracked.*

- *If applicable, calibration exercises conducted prior to and during the study to train examiners and maintain acceptable intra- and inter-examiner agreement.*
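
*Illustrative sketch (instructional, delete before finalizing): for the calibration exercises listed above, agreement on a categorical rating is often summarized with Cohen's kappa, which corrects observed agreement for agreement expected by chance. The choice of kappa, the function name, and the ratings are assumptions; the acceptable level of agreement would be set in the SOP.*

```python
from collections import Counter


def cohens_kappa(ratings_a, ratings_b):
    """Unweighted Cohen's kappa for two sets of ratings on the same items."""
    if len(ratings_a) != len(ratings_b) or not ratings_a:
        raise ValueError("ratings must be non-empty and of equal length")
    n = len(ratings_a)
    observed = sum(a == b for a, b in zip(ratings_a, ratings_b)) / n
    count_a, count_b = Counter(ratings_a), Counter(ratings_b)
    # Chance agreement from each set's marginal category frequencies.
    expected = sum(count_a[c] * count_b[c] for c in count_a) / n ** 2
    if expected == 1:
        raise ValueError("kappa is undefined when only one category is used")
    return (observed - expected) / (1 - expected)


# Hypothetical ratings of the same four cases by two examiners.
examiner_1 = ["present", "present", "absent", "absent"]
examiner_2 = ["present", "absent", "absent", "absent"]
print(cohens_kappa(examiner_1, examiner_2))  # 0.5
```

*Passing two rounds of ratings from the same examiner gives intra-examiner agreement.*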

*Regular monitoring and an independent audit, if conducted, must be performed according to ICH GCP. See also **Section 10.1.7, Clinical Monitoring**.*

*Example text provided as a guide, customize as needed:*

[Each clinical site will perform internal quality management of study conduct, data and biological specimen collection, documentation and completion. An individualized quality management plan will be developed to describe a site's quality management.]

Quality control (QC) procedures will be implemented beginning with the data entry system and data QC checks that will be run on the database will be generated. Any missing data or data anomalies will be communicated to the site(s) for clarification/resolution.

Following written Standard Operating Procedures (SOPs), the monitors will verify that the clinical trial is conducted and data are generated and biological specimens are collected, documented (recorded), and reported in compliance with the protocol, International Conference on Harmonisation Good Clinical Practice (ICH GCP), and applicable regulatory requirements (e.g., Good Laboratory Practices (GLP), Good Manufacturing Practices (GMP)).

The investigational site will provide direct access to all trial related sites, source data/documents, and reports for the purpose of monitoring and auditing by the sponsor, and inspection by local and regulatory authorities.]

<Insert text>

### 10.1.9 Data Handling and Record Keeping

*No text is to be entered in this section; rather it should be included under the relevant subheadings below.*

*Each participating site will maintain appropriate medical and research records for this trial, in compliance with ICH GCP and regulatory and institutional requirements for the protection of confidentiality of participants. As part of participating in a NIH-sponsored or NIH-affiliated study, each site will permit authorized representatives of the NIH, sponsor, and regulatory agencies to examine (and when permitted by applicable law, to copy) clinical records for the purposes of quality assurance reviews, audits, and evaluation of the study safety, progress, and data validity. Describe in this section who will have access to records.*

*The following subsections should include a description of the data handling and record keeping for the conduct of the trial.*

#### 10.1.9.1 Data Collection and Management Responsibilities

*Provide details regarding the type(s) of data capture that will be used for the study and any relevant data standards or common data elements that are being utilized as a part of the trial. Specify whether it will be paper or electronic, distributed or central, batched or ongoing processing, and any related requirements. Indicate expectations for time for submission of CRFs. Further details should be provided in the MOP or the data management plan, including detailed descriptions of source documentation, CRFs, instructions for completing forms, data handling procedures, and procedures for data monitoring.*

*Source data are all information, original records of clinical findings, observations, or other activities in a clinical trial necessary for the reconstruction and evaluation of the trial. Electronic source data are data initially recorded in electronic form. Examples of source data include, but are not limited to, hospital records, clinical and office charts, laboratory notes, memoranda, participants' memory aids or evaluation checklists, pharmacy dispensing records, audio recordings of counseling sessions, recorded data from automated instruments, copies or transcriptions certified after verification as being accurate and complete, microfiches, photographic negatives, microfilm or magnetic media, x-rays, and participant files and records kept at the pharmacy, at the laboratories, and medico-technical departments involved in the clinical trial. It is acceptable to use CRFs as source documents. If this is the case, it should be stated in this section what data will be collected on CRFs and what data will be collected from other sources.*

*It is not acceptable for the CRF to be the only record of a participant's inclusion in the study. Study participation should be captured in a participant's medical record. This is to ensure that anyone who would access the patient medical record has adequate knowledge that the patient is participating in a clinical trial.*

*Describe responsibilities for data handling and record keeping as they specifically relate to the IND/IDE sponsor (if applicable), the award site, clinical site(s), laboratory(ies), and DCC. Information should include the role in data collection, review of data, trial materials, and reports, as well as retention of source documents, files, and records. Describe coding dictionaries to be used and reconciliation processes (if applicable).*

*If data are to be generated in one location and transferred to another group, describe the responsibilities of each party.*

*Provide a list of the planned data standards, formats, and terminologies (with their versions) used for the collection, tabulation, and analysis of study data. Refer to the FDA Guidance for Industry, Providing Regulatory Submissions in Electronic Format - Standardized Study Data; the Study Data Technical Conformance Guide; and the FDA Guidance for Industry, Providing Regulatory Submissions in Electronic Format - Human Pharmaceutical Product Applications and Related Submissions Using the eCTD Specifications.*

*Example text provided as a guide, customize as needed:*

[Data collection is the responsibility of the clinical trial staff at the site under the supervision of the site investigator. The investigator is responsible for ensuring the accuracy, completeness, legibility, and timeliness of the data reported.

All source documents should be completed in a neat, legible manner to ensure accurate interpretation of data.

Hardcopies of the study visit worksheets will be provided for use as source document worksheets for recording data for each participant enrolled in the study. Data recorded in the electronic case report form (eCRF) derived from source documents should be consistent with the data recorded on the source documents.

Clinical data (including adverse events (AEs), concomitant medications, and expected adverse reactions data) and clinical laboratory data will be entered into <specify name of data capture system>, a 21 CFR Part 11-compliant data capture system provided by the <specify Data Coordinating Center>. The data system includes password protection and internal quality checks, such as automatic range checks, to identify data that appear inconsistent, incomplete, or inaccurate. Clinical data will be entered directly from the source documents.]
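
*Illustrative sketch (instructional, delete before finalizing): automatic checks for incomplete, out-of-range, and inconsistent entries might look like the following. The field names, limits, and cross-field rule are hypothetical, and the sketch shows only the check logic, not the features (such as audit trails and access controls) of a 21 CFR Part 11-compliant system.*

```python
# Hypothetical plausibility limits (mmHg), inclusive.
RANGES = {"systolic_bp": (70, 250), "diastolic_bp": (40, 150)}


def edit_checks(record):
    """Return the data queries raised by one eCRF record; values are not altered."""
    queries = []
    for field, (low, high) in RANGES.items():
        value = record.get(field)
        if value is None:
            queries.append(f"{field}: missing")
        elif not low <= value <= high:
            queries.append(f"{field}: outside {low}-{high}")
    # Cross-field consistency check, run only when both values are present.
    systolic, diastolic = record.get("systolic_bp"), record.get("diastolic_bp")
    if systolic is not None and diastolic is not None and diastolic >= systolic:
        queries.append("diastolic_bp: not below systolic_bp")
    return queries


print(edit_checks({"systolic_bp": 120, "diastolic_bp": 80}))  # []
print(edit_checks({"systolic_bp": 300}))
```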

<Insert text>

#### 10.1.9.2 Study Records Retention

*Specify how long the investigator must maintain all records pertaining to this study. The investigator should use the most conservative rule for document retention (i.e., the rule with the longest retention period). NIH grantees must retain records for three years from the date of Federal Financial Report (FFR) submission.*

*Indicate whether permission is required (and from whom) prior to destruction of records. If the study is conducted under an IND/IDE, records should not be destroyed without the IND/IDE sponsor's agreement. Pharmaceutical companies that supply unapproved products should be consulted.*

*Study intervention records may be described here if not addressed elsewhere in the protocol.*

*Example text provided as a guide, customize as needed:*

[Study documents should be retained for a minimum of 2 years after the last approval of a marketing application in an International Conference on Harmonisation (ICH) region and until there are no pending or contemplated marketing applications in an ICH region, or until at least 2 years have elapsed since the formal discontinuation of clinical development of the study intervention. These documents should be retained for a longer period, however, if required by local regulations. No records will be destroyed without the written consent of the sponsor, if applicable. It is the responsibility of the sponsor to inform the investigator when these documents no longer need to be retained.]
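
*Because each retention rule starts from a different event, one way to apply the most conservative rule is to compute an end date per rule and keep the latest. The sketch below assumes the three-year NIH period and the 2-year ICH period described in this section, and simplifies the ICH condition to a single trigger date. The dates, rule labels, and function names are hypothetical. Delete this sketch along with the other instructional text.*

```python
from datetime import date


def add_years(start, years):
    """Hypothetical helper: return the same calendar day `years` later."""
    try:
        return start.replace(year=start.year + years)
    except ValueError:
        # February 29 in a non-leap year: roll forward so the period is not shortened.
        return date(start.year + years, 3, 1)


def retain_until(rules):
    """Hypothetical helper: return the latest end date across all rules.

    `rules` maps a label to (trigger_date, years). A trigger date of None means
    the event has not happened yet, so no end date can be set.
    """
    if any(trigger is None for trigger, _ in rules.values()):
        return None
    return max(add_years(trigger, years) for trigger, years in rules.values())


# Assumption: the trigger dates are invented for illustration.
example_rules = {
    "NIH (FFR submission)": (date(2024, 3, 31), 3),
    "ICH (last approval or discontinuation)": (date(2025, 6, 30), 2),
}
print(retain_until(example_rules))  # 2027-06-30
```

*A longer period required by local regulations would be added as another entry. The computed date is only a lower bound, since the sponsor's written consent may still be needed before records are destroyed.*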

<Insert text>

### 10.1.10 Protocol Deviations

*Plans for detecting, reviewing, and reporting deviations from the protocol should be described. A statement should be included to indicate that deviations are not allowed, unless a statement is included in the investigator agreement. Provisions for approval of deviations can be described.*

*Example text provided as a guide, customize as needed:*

[A protocol deviation is any noncompliance with the clinical trial protocol, International Conference on Harmonisation Good Clinical Practice (ICH GCP), or Manual of Procedures (MOP) requirements. The noncompliance may be either on the part of the participant, the investigator, or the study site staff. As a result of deviations, corrective actions are to be developed by the site and implemented promptly.

These practices are consistent with ICH GCP:

- 4.5 Compliance with Protocol, sections 4.5.1, 4.5.2, and 4.5.3

- 5.1 Quality Assurance and Quality Control, section 5.1.1

- 5.20 Noncompliance, sections 5.20.1 and 5.20.2

It is the responsibility of the site investigator to use continuous vigilance to identify and report deviations within <specify number> working days of identification of the protocol deviation, or within <specify number> working days of the scheduled protocol-required activity. All deviations must be addressed in study source documents and reported to the <specify NIH Institute or Center (IC)> Program Official and <specify Data Coordinating Center or sponsor>. Protocol deviations must be sent to the reviewing Institutional Review Board (IRB) per its policies. The site investigator is responsible for knowing and adhering to the reviewing IRB's requirements. Further details about the handling of protocol deviations will be included in the MOP.]
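
*The two reporting windows in the example text are counted in working days. A minimal sketch of that count is shown below, assuming a Monday to Friday work week, a site holiday list, and a count that begins the day after the start date. The window lengths (5 and 7 days), the dates, and the `add_working_days` helper are hypothetical; the protocol or MOP should state the actual convention. Delete this sketch along with the other instructional text.*

```python
from datetime import date, timedelta


def add_working_days(start, days, holidays=frozenset()):
    """Hypothetical helper: return the date `days` working days after `start`."""
    current = start
    remaining = days
    while remaining > 0:
        current += timedelta(days=1)
        # weekday() is 0 for Monday through 6 for Sunday; skip weekends and holidays.
        if current.weekday() < 5 and current not in holidays:
            remaining -= 1
    return current


# Assumption: the holiday list, dates, and window lengths are illustrative only.
site_holidays = {date(2024, 7, 4)}
due_from_identification = add_working_days(date(2024, 7, 3), 5, site_holidays)
due_from_scheduled_activity = add_working_days(date(2024, 6, 28), 7, site_holidays)

print(due_from_identification)      # 2024-07-11
print(due_from_scheduled_activity)  # 2024-07-10
```

*The two windows can give different dates, so it may help to state which one governs when both apply.*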

<Insert text>

### 10.1.11 Publication and Data Sharing Policy

*The publication and authorship policies should be described in this section. For example, for a study with multiple investigators, this section might state that an Executive Committee will be responsible for developing publication procedures and resolving authorship issues. Please refer to your specific contract, grant, and/or Clinical Trials Agreements. If details of the publication policy will be described in the study's MOP, refer to it here. The study must comply with:*

- *The NIH Public Access Policy, the NIH Policy on the Dissemination of NIH-Funded Clinical Trial Information, the Food and Drug Administration Amendments Act of 2007 (FDAAA), and the Clinical Trials Registration and Results Information Submission rule,*

- *The NIH Data Sharing Policy (if applicable),*

- *The NIH Genomic Data Sharing Policy (if applicable),*

- *The NIH Data Sharing Policy and Implementation Guidance, and*

- *Any other relevant policies (e.g., NIH IC-specific data sharing or publication policy).*

*Example text provided as a guide, customize as needed:*

[This study will be conducted in accordance with the following publication and data sharing policies and regulations:

National Institutes of Health (NIH) Public Access Policy, which ensures that the public has access to the published results of NIH funded research. It requires scientists to submit final peer-reviewed journal manuscripts that arise from NIH funds to the digital archive [PubMed Central]{.underline} upon acceptance for publication.

This study will comply with the NIH Data Sharing Policy and Policy on the Dissemination of NIH-Funded Clinical Trial Information and the Clinical Trials Registration and Results Information Submission rule. As such, this trial will be registered at ClinicalTrials.gov, and results information from this trial will be submitted to ClinicalTrials.gov. In addition, every attempt will be made to publish results in peer-reviewed journals. Data from this study may be requested from other researchers x years after the completion of the primary endpoint by contacting <specify person or awardee institution, or name of data repository>.

In addition, this study will comply with the NIH Genomic Data Sharing Policy, which applies to all NIH-funded research that generates large-scale human or non-human genomic data, as well as the use of these data for subsequent research. Large-scale data include genome-wide association studies (GWAS), single nucleotide polymorphism (SNP) arrays, and genome sequence, transcriptomic, epigenomic, and gene expression data.]

<Insert text>

### 10.1.12 Conflict of Interest Policy

*This section should include a description of how the study will manage actual or perceived conflicts of interest.*

*Example text provided as a guide, customize as needed:*

[The independence of this study from any actual or perceived influence, such as by the pharmaceutical industry, is critical. Therefore, any actual conflict of interest of persons who have a role in the design, conduct, analysis, publication, or any aspect of this trial will be disclosed and managed. Furthermore, persons who have a perceived conflict of interest will be required to have such conflicts managed in a way that is appropriate to their participation in the design and conduct of this trial. The study leadership in conjunction with the <specify NIH Institute or Center (IC)> has established policies and procedures for all study group members to disclose all conflicts of interest and will establish a mechanism for the management of all reported dualities of interest.]

<Insert text>

## 10.2 Additional Considerations

*This section should include a description of any additional considerations not currently covered in this protocol template, such as particular institutional or IRB-related requirements.*

<Insert text>

## 10.3 Abbreviations

*The list below includes abbreviations utilized in this template. However, this list should be customized for each protocol (i.e., abbreviations not used should be removed and new abbreviations used should be added to this list).*


| Abbreviation | Definition |
| --- | --- |
| AE | Adverse Event |
| ANCOVA | Analysis of Covariance |
| CFR | Code of Federal Regulations |
| CLIA | Clinical Laboratory Improvement Amendments |
| CMP | Clinical Monitoring Plan |
| COC | Certificate of Confidentiality |
| CONSORT | Consolidated Standards of Reporting Trials |
| CRF | Case Report Form |
| DCC | Data Coordinating Center |
| DHHS | Department of Health and Human Services |
| DRE | Disease-Related Event |
| DSMB | Data and Safety Monitoring Board |
| EC | Ethics Committee |
| eCRF | Electronic Case Report Form |
| FDA | Food and Drug Administration |
| FDAAA | Food and Drug Administration Amendments Act of 2007 |
| FFR | Federal Financial Report |
| GCP | Good Clinical Practice |
| GLP | Good Laboratory Practices |
| GMP | Good Manufacturing Practices |
| GWAS | Genome-Wide Association Studies |
| HIPAA | Health Insurance Portability and Accountability Act |
| IB | Investigator's Brochure |
| ICH | International Conference on Harmonisation |
| ICMJE | International Committee of Medical Journal Editors |
| IDE | Investigational Device Exemption |
| IND | Investigational New Drug Application |
| IRB | Institutional Review Board |
| ISM | Independent Safety Monitor |
| ISO | International Organization for Standardization |
| ITT | Intention-To-Treat |
| LSMEANS | Least-squares Means |
| MedDRA | Medical Dictionary for Regulatory Activities |
| MOP | Manual of Procedures |
| MSDS | Material Safety Data Sheet |
| NCT | National Clinical Trial |
| NIH | National Institutes of Health |
| NIH IC | NIH Institute or Center |
| OHRP | Office for Human Research Protections |
| PI | Principal Investigator |
| QA | Quality Assurance |
| QC | Quality Control |
| SAE | Serious Adverse Event |
| SAP | Statistical Analysis Plan |
| SMC | Safety Monitoring Committee |
| SOA | Schedule of Activities |
| SOC | System Organ Class |
| SOP | Standard Operating Procedure |
| UP | Unanticipated Problem |
| US | United States |


## 10.4 Protocol Amendment History

*The table below is intended to capture changes to IRB-approved versions of the protocol, including a description of each change and its rationale. A Summary of Changes table for the current amendment is located on the Protocol Title Page.*


| **Version** | **Date** | **Description of Change** | **Brief Rationale** |
| --- | --- | --- | --- |
|  |  |  |  |


# 11 REFERENCES

*Include a list of relevant literature and citations for all publications referenced in the text of the protocol. Use a consistent, standard, modern format, which may depend on the format required by the anticipated journal for publication (e.g., N Engl J Med, JAMA). The preferred format is that of the International Committee of Medical Journal Editors (ICMJE). Include citations to product information such as the manufacturer's IB, package insert, and device labeling.*

*Examples:*

- ***Journal citation**
  Veronesi U, Maisonneuve P, Decensi A. Tamoxifen: an enduring star. J Natl Cancer Inst. 2007 Feb 21;99(4):258-60.*

- ***Whole book citation**
  Belitz HD, Grosch W, Schieberle P. Food chemistry. 3rd rev. ed. Burghagen MM, translator. Berlin: Springer; 2004. 1070 p.*

- ***Chapter in a book citation**
  Riffenburgh RH. Statistics in medicine. 2nd ed. Amsterdam (Netherlands): Elsevier Academic Press; c2006. Chapter 24, Regression and correlation methods; p. 447-86.*

- ***Web Site citation**
  Complementary/Integrative Medicine [Internet]. Houston: University of Texas, M.D. Anderson Cancer Center; c2007 [cited 2007 Feb 21]. Available from: http://www.manderson.org/departments/CIMER/.*

- ***Electronic Mail citation**
  Backus, Joyce. Physician Internet search behavior: detailed study [Internet]. Message to: Karen Patrias. 2007 Mar 27 [cited 2007 Mar 28]. [2 paragraphs]*

- ***References to package insert, device labeling, or Investigator's Brochure**
  Cite date accessed, version number, and source of product information.*

[^1]: From ClinicalTrials.gov Protocol Data Element Definitions available at: <https://prsinfo.clinicaltrials.gov/definitions.html>. Accessed March 2017.

[^2]: From 21 CFR 312.21 "Phase 2 includes the controlled clinical studies conducted to evaluate the effectiveness of the drug for a particular indication or indications in patients with the disease or condition under study and to determine the common short-term side effects and risks associated with the drug. Phase 2 studies are typically well controlled, closely monitored, and conducted in a relatively small number of patients, usually involving no more than several hundred subjects... Phase 3 studies are expanded controlled and uncontrolled trials. They are performed after preliminary evidence suggesting effectiveness of the drug has been obtained, and are intended to gather the additional information about effectiveness and safety that is needed to evaluate the overall benefit-risk relationship of the drug and to provide an adequate basis for physician labeling. Phase 3 studies usually include from several hundred to several thousand subjects."

[^3]: A Safety Monitoring Committee (SMC) is a small group of experts, at least two of whom are independent of the protocol, that reviews data from a particular study. Generally, independent investigators and biostatisticians should be included. The primary responsibility of the SMC is to monitor participant safety. The SMC considers study-specific data as well as relevant background information about the disease, intervention, and target population under study.

[^4]: A Data and Safety Monitoring Board (DSMB) is an independent group of experts that advises funding IC(s) and the study investigators. The members of the DSMB provide their expertise and recommendations. The primary responsibilities of the DSMB are to 1) periodically review and evaluate the accumulated study data for participant safety, study conduct and progress, and, when appropriate, efficacy, and 2) make recommendations concerning the continuation, modification, or termination of the trial. The DSMB considers study-specific data as well as relevant background knowledge about the disease, intervention, or target population under study.

[^5]: As noted on page 4 of the FDA Draft Guidance for Industry: Safety Assessment for IND Safety Reporting, "A group of individuals chosen by the sponsor to review safety information in a development program (i.e., across trials, INDs, and other sources) for IND safety reporting purposes... The safety assessment committee should oversee the evolving safety profile of the investigational drug by evaluating, at appropriate intervals, the cumulative serious adverse events from all of the trials in the development program, as well as other available important safety information (e.g., findings from epidemiological studies and from animal or in vitro testing) and performing unblinded comparisons of event rates in investigational and control groups, as needed, so the sponsor may meet its obligations under § 312.32(b) and (c). The safety assessment committee's primary role should be to review important safety information on a regular basis, with additional reviews as needed, and make a recommendation to the sponsor to help the sponsor determine whether an event or group of events meets the criteria for IND safety reporting. The safety assessment committee, possibly together with other parties (e.g., steering committees, data monitoring committees [DMCs]), can also participate in decisions about whether the conduct of the study should be revised (e.g., change in eligibility criteria, revision of informed consent)."

[^6]: An Independent Safety Monitor (ISM) is a physician, nurse, or other individual with relevant expertise whose primary responsibility is to provide independent safety monitoring in a timely fashion. This is accomplished by review of adverse events, immediately after they occur or are reported, with follow-up through resolution. The ISM evaluates individual and cumulative participant data when making recommendations regarding the safe continuation of the study.

[^7]: All those planned and systematic actions that are established to ensure that the trial is performed and the data are generated, documented (recorded), and reported in compliance with ICH GCP and the applicable regulatory requirement(s) (ICH E6 Section 1.46).

[^8]: The operational techniques and activities undertaken within the quality assurance system to verify that the requirements for quality of the trial-related activities have been fulfilled (ICH E6 Section 1.47).
