# Clinical Trial Initialization Skill

## Purpose
This skill initializes a new clinical trial protocol by collecting information about the intervention (device or drug) and creating the metadata file that all subsequent steps will use.

## What This Skill Does
1. Collects essential intervention information from the user (device OR drug)
2. Creates a unique intervention identifier for file management
3. Writes the intervention metadata to a JSON waypoint file
4. Confirms readiness to begin protocol development

## Execution Flow

### Step 1: Determine Intervention Type

First, ask the user:
```
Is this a clinical trial protocol for:
1. Medical Device
2. Drug/Pharmaceutical

Please select (1 or 2):
```
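
The reply has to become one of the two `intervention_type` values stored in the metadata file. A minimal sketch of that mapping, assuming the user answers with a bare digit; the name `parse_intervention_type` and the `None` return for unrecognized input are hypothetical choices, not part of this skill.

```python
# Menu options mapped to the values stored in "intervention_type".
INTERVENTION_TYPES = {"1": "device", "2": "drug"}


def parse_intervention_type(reply):
    """Hypothetical helper: return "device", "drug", or None if unrecognized."""
    # Assumption: None signals that the question should be asked again.
    return INTERVENTION_TYPES.get(reply.strip())
```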

### Step 2: Collect Intervention Information

Based on the intervention type, ask for the following information:

**For DEVICE interventions:**
1. **Device Name**: The official or working name of the medical device
2. **Device Description**: A brief technical description (2-3 sentences) of what the device is and how it works
3. **Intended Use**: The medical indication, condition, or procedure the device is intended for
4. **Target Population**: Who will use or benefit from this device (patients, specific age groups, disease stage)
5. **Special Considerations**: Any unique features, novel technology, or clinical concerns

**For DRUG interventions:**
1. **Drug Name**: The official or working name of the pharmaceutical/biologic
2. **Drug Description**: Mechanism of action, formulation, route of administration (2-3 sentences)
3. **Indication**: The medical condition or disease the drug is intended to treat
4. **Target Population**: Patient population (age, disease stage, prior treatments, etc.)
5. **Special Considerations**: Known safety concerns, prior clinical data, mechanism insights
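
The two question lists use different labels but fill the same metadata fields (for example, a device's "Intended Use" and a drug's "Indication" both become `indication`). One possible sketch of that mapping, assuming answers are held in a dictionary keyed by question label; `map_answers` and the constant names are hypothetical.

```python
# Question labels for each intervention type, in the order they are asked.
QUESTION_LABELS = {
    "device": ["Device Name", "Device Description", "Intended Use",
               "Target Population", "Special Considerations"],
    "drug": ["Drug Name", "Drug Description", "Indication",
             "Target Population", "Special Considerations"],
}

# Metadata keys, in the same order as the labels.
METADATA_KEYS = ["intervention_name", "intervention_description", "indication",
                 "target_population", "special_considerations"]


def map_answers(intervention_type, answers):
    """Hypothetical helper: convert label-keyed answers to metadata fields."""
    labels = QUESTION_LABELS[intervention_type]
    return {key: answers[label].strip()
            for label, key in zip(labels, METADATA_KEYS)}
```

Using one set of keys for both types means later steps can read the same fields whether the intervention is a device or a drug.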

**Handling Rich Initial Context:**
If the user's initial prompt includes substantial documentation, technical specifications, research data, or other detailed information, capture it as `initial_context` for use by later steps. This might include:
- Detailed technical specifications or investigator's brochure
- Research findings or preliminary data (preclinical, Phase 1/2 results)
- Competitive analysis or market research
- Technical architecture descriptions or chemistry data
- Engineering design documents or manufacturing process
- Clinical rationale or preliminary efficacy/safety evidence

This information is preserved in the waypoint file so that later protocol development steps can draw on it.

### Step 2.5: Optional Custom Protocol Template

Ask the user if they want to provide a custom protocol template:

```
📋 Custom Protocol Template (Optional)

Do you have a custom protocol template you'd like to use for this project?

If you have a template file (.md format), you can:
- Drag and drop it into this chat now, OR
- Type 'skip' to use the default templates in the assets/ folder

Your choice (drag file or type 'skip'):
```

**If the user provides a file:**
1. Note the file path and name in the conversation
2. Store the reference in the `user_provided_template` field of the metadata (Step 4)
3. Confirm: "✓ Custom template received: [filename]. This will be used in protocol generation."

**If the user types 'skip' or doesn't provide a file:**
1. Continue without a custom template
2. Step 2 of the overall workflow (not Step 2 of this skill) will use templates from the `assets/` directory
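
Both branches can be reduced to a single `user_provided_template` value. A minimal sketch, assuming a dropped file arrives as a path string; the name `template_reference` and the rejection of non-`.md` files are assumptions for illustration.

```python
from pathlib import Path


def template_reference(reply, notes=""):
    """Hypothetical helper: build the user_provided_template object."""
    value = (reply or "").strip()

    # No file given: omit file_path and file_name.
    if not value or value.lower() == "skip":
        return {"provided": False, "notes": notes}

    path = Path(value)
    # Assumption: only Markdown templates are accepted.
    if path.suffix.lower() != ".md":
        raise ValueError(f"Expected a .md template, got: {path.name}")

    return {
        "provided": True,
        "file_path": str(path.resolve()),  # absolute path
        "file_name": path.name,
        "notes": notes,
    }
```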

### Step 2.6: Optional Discovery Questions (ONLY if needed for clarity)

**IMPORTANT**: Only ask additional questions if the initial information is unclear, ambiguous, or missing critical details needed for protocol development. Do NOT ask these questions if the user has already provided clear, complete information.

**When to ask clarifying questions:**
- The intervention description is vague or missing technical details
- The intended use could apply to several different clinical scenarios
- The primary clinical objective is unclear
- The patient population or disease stage is ambiguous
- Key information about how the intervention works is missing

**Examples of good clarifying questions (maximum 3-5 questions):**

For a vague device description like "AI heart monitor":
1. "Is this intended for continuous monitoring in a hospital setting, or for home/ambulatory use?"
2. "What specific cardiac conditions is it designed to detect (e.g., arrhythmias, heart failure, ischemia)?"
3. "Is this for initial diagnosis or for ongoing monitoring of known conditions?"

For a drug with an unclear trial phase, like "cancer immunotherapy":
1. "What phase trial are you planning? (Phase 1/2/3)"
2. "Is this first-in-human, or do you have prior safety data?"
3. "What is the target cancer type and line of therapy?"

For an unclear comparator:
1. "What will this be compared against? (placebo, standard of care, active control)"
2. "Are there existing treatments that should be considered as comparators?"

**Guidelines for asking questions:**
- Ask ONLY if genuinely needed for protocol clarity
- Ask no more than 3-5 focused questions
- Don't ask if the answer can be reasonably inferred
- Don't ask for information that will be gathered in later steps (such as specific endpoints or sample sizes)
- Focus on clarifying the WHAT and HOW of the intervention, not detailed study design

### Step 3: Create Intervention Identifier

Generate a file-safe identifier from the intervention name:
- Convert to lowercase
- Replace spaces with hyphens
- Remove special characters
- Example: "Pembrolizumab" → "pembrolizumab"
- Example: "CardioSync Pacemaker" → "cardiosync-pacemaker"
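
These rules can be sketched as a short function. The name `make_intervention_id` is hypothetical, and three behaviors are assumptions beyond the rules listed: only ASCII letters, digits, and hyphens are kept; repeated or edge hyphens are cleaned up; and an empty result is rejected.

```python
import re


def make_intervention_id(name):
    """Hypothetical helper: derive a file-safe identifier from a name."""
    slug = name.strip().lower()               # convert to lowercase
    slug = re.sub(r"\s+", "-", slug)          # whitespace runs become hyphens
    slug = re.sub(r"[^a-z0-9-]", "", slug)    # assumption: keep only a-z, 0-9, "-"
    # Assumption: collapse repeated hyphens and trim them from both ends.
    slug = re.sub(r"-{2,}", "-", slug).strip("-")
    if not slug:
        raise ValueError(f"Cannot build an identifier from: {name!r}")
    return slug


print(make_intervention_id("CardioSync Pacemaker"))  # cardiosync-pacemaker
```

Names that differ only in case or punctuation can produce the same identifier, so this scheme is file-safe but does not guarantee uniqueness.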

### Step 4: Write Metadata File

Create `waypoints/intervention_metadata.json` with this structure:

```json
{
  "intervention_id": "generated-identifier",
  "intervention_type": "device" or "drug",
  "intervention_name": "User-provided name",
  "intervention_description": "User-provided description",
  "indication": "User-provided indication/intended use",
  "target_population": "User-provided target population",
  "special_considerations": "User-provided considerations (if any)",
  "initial_context": "Substantial documentation or detailed information provided in the initial prompt (if any). This preserves rich context for later phases.",
  "user_provided_template": {
    "provided": true or false,
    "file_path": "Full path to the user-provided template file (if provided)",
    "file_name": "Original filename (if provided)",
    "notes": "Any notes about the template source"
  },
  "discovery_clarifications": {
    "phase": "e.g., Phase 1, Phase 2, Phase 3 (for drugs)",
    "setting": "e.g., hospital, home, ambulatory",
    "mechanism": "e.g., checkpoint inhibitor, electrical stimulation, etc.",
    "comparator": "e.g., placebo, standard of care, active control",
    "additional_details": "Any other clarifications from Step 2.6"
  },
  "created_date": "YYYY-MM-DD",
  "protocol_status": "initialized",
  "completed_steps": []
}
```

**Note:**
- Only include `initial_context` if the user provided substantial documentation or detailed information beyond basic answers. If the user only provided brief answers to the core questions, omit this field or set it to an empty string.
- Set `user_provided_template.provided` to `true` if the user supplied a template. If the user skipped the template upload, set it to `false` and omit the `file_path` and `file_name` fields.
- Only include `discovery_clarifications` fields that were actually clarified through Step 2.6 questions. If no additional questions were asked, you can omit this section or leave it as an empty object `{}`.
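
A minimal sketch of assembling the file with these conditional rules applied. The functions `build_metadata` and `write_metadata` are hypothetical, and `answers` is assumed to be a dictionary already keyed by metadata field (`intervention_name`, `indication`, and so on).

```python
import json
from datetime import date
from pathlib import Path


def build_metadata(intervention_id, intervention_type, answers,
                   template=None, initial_context="", clarifications=None):
    """Hypothetical helper: assemble the metadata object."""
    metadata = {
        "intervention_id": intervention_id,
        "intervention_type": intervention_type,
        **answers,  # assumption: already keyed by metadata field name
    }
    # Include initial_context only when there is something to preserve.
    if initial_context.strip():
        metadata["initial_context"] = initial_context.strip()

    metadata["user_provided_template"] = template or {"provided": False}
    # Keep only clarifications that have a value; may be an empty object.
    metadata["discovery_clarifications"] = {
        key: value for key, value in (clarifications or {}).items() if value
    }
    metadata["created_date"] = date.today().isoformat()  # YYYY-MM-DD
    metadata["protocol_status"] = "initialized"
    metadata["completed_steps"] = []
    return metadata


def write_metadata(metadata, path="waypoints/intervention_metadata.json"):
    """Hypothetical helper: write indented JSON, creating the folder if needed."""
    target = Path(path)
    target.parent.mkdir(parents=True, exist_ok=True)
    text = json.dumps(metadata, indent=2, ensure_ascii=False)
    target.write_text(text + "\n", encoding="utf-8")
    return target
```

Serializing with `json.dumps` rather than filling in a text template keeps quotes and line breaks in user-provided text properly escaped.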

### Step 5: Confirm Initialization

Display a confirmation message:

```
✓ Intervention metadata initialized: [Intervention Name]
✓ Intervention Type: [Device/Drug]
✓ Metadata saved to: waypoints/intervention_metadata.json

Ready to begin clinical protocol development.

Next Steps:
  1. Run Step 1: Research Similar Protocols
  2. Or run the full orchestrated workflow (main clinical-trial-protocol)

To proceed with protocol development, invoke the full orchestrator.
```
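
The bracketed placeholders can be filled directly from the metadata object. A small sketch covering only the three status lines; `status_lines` is a hypothetical name.

```python
def status_lines(metadata, path="waypoints/intervention_metadata.json"):
    """Hypothetical helper: fill in the three confirmation status lines."""
    return "\n".join([
        f"✓ Intervention metadata initialized: {metadata['intervention_name']}",
        # "device" becomes "Device", "drug" becomes "Drug".
        f"✓ Intervention Type: {metadata['intervention_type'].capitalize()}",
        f"✓ Metadata saved to: {path}",
    ])
```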

## Output Files

**Created:**
- `waypoints/intervention_metadata.json` (~1KB)

**Format:**
JSON file containing the intervention metadata used by all subsequent steps.

## Error Handling

If `waypoints/intervention_metadata.json` already exists:
1. Display the existing intervention information
2. Ask user: "Intervention metadata already exists. Do you want to: (a) Continue with existing intervention, (b) Create new intervention, (c) Update existing metadata?"
3. Handle accordingly
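
One way to sketch the three branches, assuming the existing file has already been loaded into a dictionary. The name `resolve_existing`, the `None` return for option (b), and the shallow merge for option (c) are assumptions for illustration.

```python
def resolve_existing(existing, choice, updates=None):
    """Hypothetical helper: return the metadata to continue with."""
    choice = choice.strip().lower()
    if choice == "a":
        return existing  # continue with the metadata unchanged
    if choice == "b":
        return None  # None means create a new intervention
    if choice == "c":
        # Assumption: shallow merge, so fields not in updates are preserved.
        return {**existing, **(updates or {})}
    raise ValueError(f"Expected a, b, or c, got: {choice!r}")
```

The merge in option (c) leaves `completed_steps` intact unless it is explicitly updated, so recorded progress is not lost.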


## Notes for Claude

- Be friendly and conversational when collecting information
- If the user provides incomplete information, ask clarifying questions (see Step 2.6)
- Ensure the `intervention_id` is filesystem-safe (no spaces or special characters)
- Validate that required fields are not empty
- Write clean, formatted JSON with proper indentation
- Use the terminology appropriate to the intervention type (device or drug)
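
The identifier and required-field checks can be sketched as a single validation pass before the file is written. This skill does not list the required fields, so the set below holds the identifier, the type and the user-provided fields that Step 4 does not mark "(if any)" (`special_considerations` carries that mark and is left out); `validate_metadata` is a hypothetical name.

```python
import re

# Fields this helper checks; special_considerations is marked "(if any)" in Step 4.
REQUIRED_FIELDS = ("intervention_id", "intervention_type", "intervention_name",
                   "intervention_description", "indication", "target_population")

# Lowercase letters and digits, in groups separated by single hyphens.
ID_PATTERN = re.compile(r"[a-z0-9]+(?:-[a-z0-9]+)*")


def validate_metadata(metadata):
    """Hypothetical helper: return a list of problems (empty if valid)."""
    problems = [f"Missing or empty field: {field}"
                for field in REQUIRED_FIELDS
                if not str(metadata.get(field) or "").strip()]

    intervention_id = metadata.get("intervention_id")
    if intervention_id and not ID_PATTERN.fullmatch(intervention_id):
        problems.append("intervention_id is not filesystem-safe")

    intervention_type = metadata.get("intervention_type")
    if intervention_type and intervention_type not in ("device", "drug"):
        problems.append("intervention_type must be device or drug")
    return problems
```

Returning every problem at once makes it possible to ask the user for all missing details in one message.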