# Step 1: Research Similar Clinical Protocols and Evidence

## Purpose
Research similar clinical trials, FDA guidance documents, and published protocols to inform clinical protocol development.

## Prerequisites
**Required Files:** `waypoints/intervention_metadata.json`
**Required Tools:** ClinicalTrials.gov MCP Server

## Status Reporting Protocol

**Always inform the user when performing regulatory research actions:**

| Action | Format |
|--------|--------|
| Database Query | `🔍 Searching [DATABASE] for [terms]...` |
| Document Review | `📄 Reviewing [TYPE]: [name/number]...` |
| Regulation Lookup | `📋 Checking [CFR REF] for [purpose]...` |
| Results Found | `✓ Found [N] results: [summary]` |
| No Results | `⚠️ No direct matches. Expanding search to [alternative]...` |

**Example grouped output:**
```
**Regulatory Database Research**
🔍 Searching Product Classification Database...
✓ Found: Product Code "GEX", Class II, 21 CFR 876.1500
🔍 Searching 510(k) Database for predicates...
✓ Found 12 cleared devices (filtering to top 5)
📄 Reviewing K201234 summary...
```
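
The status formats above are fixed templates, so they can be kept in one place. This is a minimal sketch of that idea; the action keys, placeholder names, and both helper functions are hypothetical, and only the message wording comes from the table.

```python
# Hypothetical helpers: action keys and placeholder names are assumptions.
STATUS_TEMPLATES = {
    "query": "🔍 Searching {database} for {terms}...",
    "review": "📄 Reviewing {doc_type}: {name}...",
    "regulation": "📋 Checking {cfr_ref} for {purpose}...",
    "found": "✓ Found {n} results: {summary}",
    "none": "⚠️ No direct matches. Expanding search to {alternative}...",
}


def status_line(action: str, **fields) -> str:
    """Fill one template; raises KeyError on an unknown action or missing field."""
    return STATUS_TEMPLATES[action].format(**fields)


def status_block(title: str, lines: list) -> str:
    """Group several status lines under a bold title."""
    return "\n".join([f"**{title}**", *lines])
```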

---

## Execution Flow

### Step 1: Load Intervention Metadata

Read `waypoints/intervention_metadata.json` for: intervention name, type (device/drug/biologics), description, indication, target population, initial context, discovery clarifications.
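
A minimal sketch of loading the file and choosing the regulatory branch (2A for devices, 2B for drugs and biologics). The file path and `intervention_type` come from this document, the other key names come from the metadata structure in `00-initialize-intervention.md`, and both functions are helpers for illustration.

```python
import json
from pathlib import Path

# These key names match the metadata structure in 00-initialize-intervention.md.
REQUIRED_KEYS = ("intervention_name", "intervention_type", "indication")


def load_metadata(path: str = "waypoints/intervention_metadata.json") -> dict:
    """Read the waypoint and fail early if a required field is absent or empty."""
    metadata = json.loads(Path(path).read_text(encoding="utf-8"))
    missing = [key for key in REQUIRED_KEYS if not metadata.get(key)]
    if missing:
        raise ValueError(f"Missing metadata fields: {missing}")
    return metadata


def research_branch(metadata: dict) -> str:
    """Return the workflow prefix to run for this intervention type."""
    kind = metadata["intervention_type"].strip().lower()
    if kind == "device":
        return "2A"
    if kind in ("drug", "biologics"):
        return "2B"
    raise ValueError(f"Unknown intervention_type: {kind!r}")
```

Raising on an unknown type avoids silently running the wrong regulatory workflow.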

---

### Step 2A: Device-Specific Regulatory Research
**ONLY if intervention_type is "device".**

**Reporting:** Inform the user when querying databases or reviewing documents.

<details open>
<summary><b>FDA Device Regulations & Databases</b></summary>

| Category | Resource | Use When | Link |
|----------|----------|----------|------|
| **Classification** | Product Classification Database | Determining device class/code | https://www.accessdata.fda.gov/scripts/cdrh/cfdocs/cfPCD/classification.cfm |
| | 21 CFR 860 | Understanding classification criteria | https://www.accessdata.fda.gov/scripts/cdrh/cfdocs/cfcfr/CFRSearch.cfm?CFRPart=860 |
| **510(k) Pathway** | 510(k) Database | Searching for predicate devices | https://www.accessdata.fda.gov/scripts/cdrh/cfdocs/cfpmn/pmn.cfm |
| | 21 CFR 807 Subpart E | Understanding 510(k) requirements | https://www.fda.gov/medical-devices/premarket-submissions-selecting-and-preparing-correct-submission/premarket-notification-510k |
| **De Novo Pathway** | De Novo Database | Finding novel device precedents | https://www.accessdata.fda.gov/scripts/cdrh/cfdocs/cfpmn/denovo.cfm |
| | 21 CFR 860.260 | Understanding De Novo process | https://www.fda.gov/medical-devices/premarket-submissions-selecting-and-preparing-correct-submission/de-novo-classification-request |
| **PMA Pathway** | PMA Database | Researching Class III approvals | https://www.accessdata.fda.gov/scripts/cdrh/cfdocs/cfpma/pma.cfm |
| | 21 CFR 814 | Understanding PMA requirements | https://www.fda.gov/medical-devices/premarket-submissions-selecting-and-preparing-correct-submission/premarket-approval-pma |
| **IDE/Clinical** | 21 CFR 812 | Determining SR/NSR status | https://www.accessdata.fda.gov/scripts/cdrh/cfdocs/cfcfr/CFRSearch.cfm?CFRPart=812 |
| | Clinical Trials Overview | Trial design guidance | https://www.fda.gov/medical-devices/device-advice-comprehensive-regulatory-assistance/clinical-trials-and-human-subject-protection |
| **Other** | GUDID | Device identifiers | https://accessgudid.nlm.nih.gov/ |
| | 21 CFR 820 (QSR) | Quality system requirements | https://www.accessdata.fda.gov/scripts/cdrh/cfdocs/cfcfr/CFRSearch.cfm?CFRPart=820 |
| | 21 CFR 800-1299 | General device regulations | https://www.accessdata.fda.gov/scripts/cdrh/cfdocs/cfcfr/CFRSearch.cfm |

</details>

#### Device Research Workflow

##### Step 2A.1: Device Classification

Query **Product Classification Database** for [device type from metadata].

**Extract:**
- **Device Class:** I, II, or III
- **Product Code:** (e.g., "GEX")
- **CFR Regulation:** 21 CFR XXX.XXXX
- **Special Controls:** (if Class II)
- **Device Name:** Official classification name

##### Step 2A.2: Pathway Decision

**IF Class III (high-risk):**
→ Execute **PMA Research Track** (Step 2A.3a)

**IF Class II (moderate-risk):**
→ Execute **510(k) Research Track** (Step 2A.3b)
→ IF no predicates found → Consider **De Novo Track** (Step 2A.3c)

**IF Class I:**
→ Check exemption status
→ IF exempt → Proceed to Step 3 (FDA Guidance Search)
→ IF not exempt → Execute **510(k) Research Track** (Step 2A.3b)
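
The branching rules above can be sketched as a single function. The function name, arguments, and return labels are hypothetical; the logic follows only the rules listed here and is not a substitute for checking the classification regulation.

```python
# Hypothetical helper mirroring the pathway rules in Step 2A.2.
def device_track(device_class: int, *, has_predicate: bool = True,
                 exempt: bool = False) -> str:
    """Return the research track to execute for a device class (1, 2, or 3)."""
    if device_class == 3:
        return "2A.3a PMA"
    if device_class == 2:
        # With no predicate, De Novo is a candidate to consider, not a final decision.
        return "2A.3b 510(k)" if has_predicate else "2A.3c De Novo"
    if device_class == 1:
        return "exempt" if exempt else "2A.3b 510(k)"
    raise ValueError("device_class must be 1, 2, or 3")
```

Some Class II devices are also exempt from 510(k); this sketch ignores `exempt` for Class II because the rules above do not branch on it.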

##### Step 2A.3a: PMA Research Track (Class III Only)

Query **PMA Database** for [device type].

**Extract from 3-5 approved PMAs:**
- **PMA Number, Device Name, Manufacturer**
- **Approval Date** (prioritize recent approvals)
- **Clinical Trial Design:** RCT, single-arm, sample size
- **Primary Endpoint** & success criteria
- **Pivotal Study Requirements:** Number of trials, duration
- **Post-approval Conditions:** (if any)

##### Step 2A.3b: 510(k) Research Track (Class I/II with Predicates)

Query **510(k) Database** for [device type].

**Extract from 3-5 recent predicates** (prioritize last 5-10 years, similar indication):
- **K-Number, Device Name, Manufacturer**
- **Clearance Date**
- **Indications for Use**
- **Technological Characteristics:** Design, materials, mechanism
- **Clinical Data:** Required? Type? Sample size?
- **Testing Performed:** Bench, animal, human studies?
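
One way to apply "3-5 recent predicates, similar indication" is sketched here. The `Predicate` record, the ranking order (indication match first, then newest), and the fallback to older clearances are assumptions for illustration.

```python
from dataclasses import dataclass
from datetime import date


@dataclass(frozen=True)
class Predicate:
    """Hypothetical record; field names are assumptions."""
    k_number: str
    cleared: date
    similar_indication: bool


def shortlist(candidates: list, today: date, max_age_years: int = 10,
              minimum: int = 3, limit: int = 5) -> list:
    """Rank by indication match, then newest clearance, and keep the top few."""
    ranked = sorted(candidates,
                    key=lambda p: (p.similar_indication, p.cleared),
                    reverse=True)
    # Age is approximated by the calendar-year difference.
    recent = [p for p in ranked if today.year - p.cleared.year <= max_age_years]
    # Assumption: include older clearances only when too few recent ones exist.
    pool = recent if len(recent) >= minimum else ranked
    return pool[:limit]
```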

##### Step 2A.3c: De Novo Research Track (Novel Device)

Query **De Novo Database** for [device type or similar mechanism].

**Extract from relevant De Novo grants:**
- **DEN Number, Device Name**
- **Classification Decision:** Class I or II determination
- **Special Controls Imposed:** (if Class II)
- **Clinical Evidence Required:** Study designs, sample sizes
- **Rationale:** Why FDA determined the device to be low to moderate risk

##### Step 2A.4: IDE Risk Determination (All Pathways)

Assess **Significant Risk (SR) vs Non-Significant Risk (NSR)** per 21 CFR 812.3(m):

| Factor | Evaluation Question | SR Signal |
|--------|---------------------|-----------|
| **Implanted?** | Permanent, >30 days, or invasive implant? | Yes → SR |
| **Life Support?** | Sustains or supports life? | Yes → SR |
| **Critical Diagnostic?** | Substantial importance to diagnosis/treatment? | Yes → SR |
| **Failure Risk?** | Serious injury or death possible from failure? | Yes → SR |
| **Precedent?** | Similar devices classified as SR/NSR? | Match precedent |

**Determination:**
- **SR (Significant Risk)** → Requires FDA IDE approval + IRB approval
- **NSR (Non-Significant Risk)** → IRB approval without an FDA IDE application; abbreviated requirements under 21 CFR 812.2(b) still apply

**Document:** Rationale with specific 21 CFR 812.3(m) criteria cited and precedent analysis.
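
A minimal screening sketch that maps each table factor to its paragraph of 21 CFR 812.3(m) and flags disagreement with precedent. The dictionary keys and function are hypothetical, and each answer is assumed to already reflect whether the factor carries a potential for serious risk to subjects.

```python
from typing import Optional

# Hypothetical keys, one per yes/no factor in the table.
SR_CRITERIA = {
    "implant": "21 CFR 812.3(m)(1)",
    "life_support": "21 CFR 812.3(m)(2)",
    "substantial_importance": "21 CFR 812.3(m)(3)",
    "failure_risk": "21 CFR 812.3(m)(4)",
}


def screen_ide_risk(answers: dict, precedent: Optional[str] = None) -> dict:
    """Return a provisional SR/NSR call with the criteria to cite."""
    missing = [key for key in SR_CRITERIA if key not in answers]
    if missing:
        # An unanswered factor must not default to NSR.
        raise ValueError(f"Unanswered factors: {missing}")
    cited = [ref for key, ref in SR_CRITERIA.items() if answers[key]]
    determination = "SR" if cited else "NSR"
    return {
        "determination": determination,
        "criteria_cited": cited,
        "conflicts_with_precedent": precedent is not None and precedent != determination,
    }
```

The result is provisional: a conflict with precedent is a prompt to explain the difference in the rationale.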

---

### Step 2.2: Drug/Biologics-Specific Regulatory Research
**ONLY if intervention_type is "drug" or "biologics".**

**Reporting:** Inform the user when querying databases or reviewing documents.

<details open>
<summary><b>FDA Drug/Biologics Regulations & Databases</b></summary>

| Category | Resource | Use When | Link |
|----------|----------|----------|------|
| **IND Process** | 21 CFR 312 | IND requirements & regulations | https://www.accessdata.fda.gov/scripts/cdrh/cfdocs/cfcfr/CFRsearch.cfm?CFRPart=312 |
| | IND Overview | Understanding IND process | https://www.fda.gov/drugs/types-applications/investigational-new-drug-ind-application |
| | IND Content/Format | Preparing IND submission | https://www.fda.gov/media/71203/download |
| | IND Safety Reporting | Safety reporting requirements | https://www.fda.gov/regulatory-information/search-fda-guidance-documents/safety-reporting-requirements-inds-investigational-new-drug-applications-and-babe |
| | Sponsor-Investigator IND | Academic/investigator INDs | https://www.fda.gov/files/drugs/published/Investigational-New-Drug-Applications-Prepared-and-Submitted-by-Sponsor-Investigators.pdf |
| | When IND Required | Determining IND necessity | https://www.fda.gov/regulatory-information/search-fda-guidance-documents/investigational-new-drug-applications-inds-determining-whether-human-research-studies-can-be |
| **NDA Pathway** | 21 CFR 314 | NDA regulations | https://www.accessdata.fda.gov/scripts/cdrh/cfdocs/cfcfr/CFRSearch.cfm?CFRPart=314 |
| | NDA Overview | Understanding NDA process | https://www.fda.gov/drugs/types-applications/new-drug-application-nda |
| **ANDA Pathway** | ANDA Format Guidance | Preparing generic applications | https://www.fda.gov/files/drugs/published/ANDA-Submissions-%E2%80%94-Content-and-Format-of-Abbreviated-New-Drug-Applications.pdf |
| | Orange Book | Finding RLD for generics | https://www.accessdata.fda.gov/scripts/cder/ob/ |
| **505(b)(2) Pathway** | 505(b)(2) Guidance | Understanding 505(b)(2) pathway | https://www.fda.gov/regulatory-information/search-fda-guidance-documents/applications-covered-section-505b2 |
| | 505(b)(2) vs ANDA | Pathway selection guidance | https://www.fda.gov/regulatory-information/search-fda-guidance-documents/determining-whether-submit-anda-or-505b2-application |
| | 505(b)(2) Overview | Detailed pathway overview | https://www.fda.gov/media/156350/download |
| **BLA Pathway** | 21 CFR 601 | BLA regulations | https://www.accessdata.fda.gov/scripts/cdrh/cfdocs/cfcfr/CFRSearch.cfm?CFRPart=601 |
| | BLA Overview | Understanding BLA process | https://www.fda.gov/vaccines-blood-biologics/development-approval-process-cber/biologics-license-applications-bla-process-cber |
| | CBER INDs | Biologics IND guidance | https://www.fda.gov/vaccines-blood-biologics/development-approval-process-cber/investigational-new-drug-applications-inds-cber-regulated-products |
| | Purple Book | Biologics & biosimilars | https://purplebooksearch.fda.gov/ |
| **Databases** | Drugs@FDA | Approved drugs, labels, reviews | https://www.accessdata.fda.gov/scripts/cder/daf/ |
| | NDC Directory | Drug codes | https://www.accessdata.fda.gov/scripts/cder/ndc/ |
| **Submission** | eCTD Format | Electronic submission standards | https://www.fda.gov/drugs/electronic-regulatory-submission-and-review/electronic-common-technical-document-ectd |
| | CTD Organization | CTD structure guidance | https://www.fda.gov/media/71666/download |
| **Manufacturing** | 21 CFR 210-211 (cGMP) | Manufacturing requirements | https://www.accessdata.fda.gov/scripts/cdrh/cfdocs/cfcfr/CFRSearch.cfm?CFRPart=211 |

</details>

#### Drug/Biologics Research Workflow

##### Step 2B.1: Drug Classification Assessment

Query **Drugs@FDA** and **Orange Book** for [drug name from metadata].

**Determine:**
- **Novelty:** NCE (new chemical entity) vs previously approved moiety
- **Regulatory Status:**
  - OTC vs Rx (21 CFR 330-358)
  - Controlled substance? (21 CFR 1308, Schedule I-V)
- **Product Type:** Small molecule, biologic, biosimilar

##### Step 2B.2: Pathway Decision

**IF Generic of approved drug:**
→ Execute **ANDA Research Track** (Step 2B.3a)

**IF Modified approved product** (new dose/route/indication/formulation):
→ Execute **505(b)(2) Research Track** (Step 2B.3b)

**IF New Chemical Entity:**
→ Execute **NDA Research Track** (Step 2B.3c)

**IF Biologic:**
→ Execute **BLA Research Track** (Step 2B.3d)
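
The four rules above can be sketched as follows. The function and its arguments are hypothetical. As an assumption about ordering, the biologic check runs first so that a biologic is never routed to an NDA-family track.

```python
# Hypothetical helper mirroring the pathway rules in Step 2B.2.
def drug_track(*, is_biologic: bool, previously_approved_moiety: bool,
               modifications: tuple = ()) -> str:
    """Return the research track; modifications lists changes such as 'route'."""
    if is_biologic:
        return "2B.3d BLA"
    if not previously_approved_moiety:
        return "2B.3c NDA"
    if modifications:
        # New dose, route, indication, or formulation of an approved product.
        return "2B.3b 505(b)(2)"
    # Approved moiety with no modification is treated as a generic.
    return "2B.3a ANDA"
```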

##### Step 2B.3a: ANDA Research Track (Generic Drug)

Query **Orange Book** for Reference Listed Drug (RLD).

**Extract:**
- **NDA Number, Drug Name**
- **Active Ingredient(s):** Name, strength
- **Dosage Form & Route:** (e.g., tablet, oral)
- **Patent Information:** Numbers, expiration dates
- **Exclusivity Expiration:** Date when generic can be approved
- **TE Code:** Therapeutic equivalence rating

**Clinical Data Required:** Bioequivalence (BE) studies only
- Single-dose pharmacokinetic study
- Steady-state PK study (if applicable)
- No efficacy or safety trials needed (relies on RLD data)

##### Step 2B.3b: 505(b)(2) Research Track (Modified Product)

Query **Drugs@FDA** for similar approved products.

**Extract from similar approvals:**
- Approval history for condition/indication
- Changes from reference product that required new data
- Bridging study designs used in precedent 505(b)(2) applications
- Prior 505(b)(2) approvals for this type of modification

**Clinical Data Required:** Varies based on change
- May leverage RLD safety/efficacy data for some aspects
- Typically requires 1 pivotal trial + bridging studies
- Examples: BA/BE studies, dose-ranging, PK in new population

##### Step 2B.3c: NDA Research Track (New Chemical Entity)

Query **Drugs@FDA** and **ClinicalTrials.gov** for condition/MOA precedents.

**Extract from trials supporting prior approvals:**
- Phase 1/2/3 study designs for similar indications
- Safety database size requirements (typically 1500+ patients for chronic use)
- Number of pivotal trials required (typically 2 adequate & well-controlled Phase 3 trials)
- Common primary/secondary endpoints for indication
- Special population studies (pediatric, geriatric, renal/hepatic impairment)
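
To see what a safety database of a given size can detect, here is a small binomial sketch. It assumes independent patients with equal risk; the function names and the example rate are illustrative, not regulatory thresholds.

```python
# Hypothetical helpers; assumes independent patients with a common event rate.
def prob_at_least_one(n: int, rate: float) -> float:
    """Probability of observing at least one event among n patients."""
    return 1 - (1 - rate) ** n


def upper_bound_zero_events(n: int, confidence: float = 0.95) -> float:
    """One-sided upper bound on the rate when 0 events occur in n patients.

    Solves (1 - p) ** n = 1 - confidence for p; close to 3 / n at 95%.
    """
    return 1 - (1 - confidence) ** (1 / n)
```

With 1,500 patients and no events, the 95% upper bound is about 0.2%, while an event with a true rate of 1 in 1,000 is seen at least once with a probability of about 78%.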

##### Step 2B.3d: BLA Research Track (Biologics)

Query **Purple Book** and **CBER guidance** for biologic class.

**Extract from approved biologics:**
- Similar biologics in therapeutic class
- Immunogenicity assessment approaches used
- Manufacturing/CMC complexity considerations
- Biosimilar development pathways (if reference product exists)

**Clinical Data Required:** Similar to NDA
- Potency assays critical for biologics
- Immunogenicity monitoring throughout development
- Manufacturing consistency demonstration
- May require post-market safety studies (REMS)

##### Step 2B.4: IND Requirements (All Pathways)

**Key Difference from Devices:** IND required for ALL investigational drugs/biologics
- No "NSR exemption" equivalent (unlike device IDE NSR)
- Must submit IND before initiating Phase 1 clinical trials
- 30-day FDA review period before study start
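
A minimal sketch of the 30-day clock: under 21 CFR 312.40(b), an IND goes into effect 30 days after FDA receives it unless a clinical hold is imposed, or earlier if FDA notifies the sponsor that the study may begin. The function and argument names are hypothetical, and other prerequisites such as IRB approval are not modeled.

```python
from datetime import date, timedelta
from typing import Optional


# Hypothetical helper; counts calendar days from FDA receipt.
def ind_effective_date(received: date, *, on_hold: bool = False,
                       fda_notified: Optional[date] = None) -> Optional[date]:
    """Return the earliest date the IND is in effect, or None while on hold."""
    if on_hold:
        return None
    default = received + timedelta(days=30)
    # An earlier FDA notification shortens the wait; a later one does not extend it.
    return min(default, fda_notified) if fda_notified else default
```

For example, an IND received on March 3, 2025 with no hold goes into effect on April 2, 2025.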

**Assess Clinical Hold Risk Factors** per 21 CFR 312.42:

| Risk Factor | Evaluation Question | Hold Risk |
|-------------|---------------------|-----------|
| **Novel MOA?** | Limited precedent for mechanism? | High if yes |
| **Safety Signals?** | Preclinical toxicology concerns? | High if unresolved |
| **Tox Data?** | Adequate animal studies for proposed dose/duration? | High if inadequate |
| **CMC Concerns?** | Manufacturing, stability, or quality issues? | High if present |
| **High-Risk Population?** | Vulnerable, pediatric, or critically ill patients? | Moderate-High |
| **Study Design?** | Unsafe dose escalation or inadequate monitoring? | High if unsafe |
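
The table can be rolled up into an overall rating plus the list of factors that need mitigation. In this sketch the keys, the "Low" label, and the worst-factor-wins rule are all assumptions; the per-factor levels come from the table.

```python
# Hypothetical keys; levels are taken from the table.
HOLD_RISK = {
    "novel_moa": "High",
    "safety_signals": "High",
    "inadequate_tox": "High",
    "cmc_concerns": "High",
    "high_risk_population": "Moderate-High",
    "unsafe_design": "High",
}
# Assumption: "Low" is used when no factor is flagged.
RANK = {"Low": 0, "Moderate-High": 1, "High": 2}


def assess_hold_risk(flagged: set) -> dict:
    """Overall level is the worst level among the flagged factors."""
    unknown = flagged - HOLD_RISK.keys()
    if unknown:
        raise ValueError(f"Unknown factors: {sorted(unknown)}")
    overall = max((HOLD_RISK[f] for f in flagged), key=RANK.get, default="Low")
    return {"overall": overall, "needs_mitigation": sorted(flagged)}
```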

**Document:**
- IND submission strategy (Type A/B/C meeting needs)
- Clinical hold risk mitigation plan
- Relevant CFR citations (21 CFR 312 for IND)
- ICH guideline compliance (E6-GCP, E9-Statistics, E10-Control Group)

---

### Step 3: Search ClinicalTrials.gov for Similar Trials

**Reporting:** Inform the user when searching ClinicalTrials.gov and reviewing trial details.

Use the ClinicalTrials.gov MCP Server tools:

| Tool | Parameters |
|------|------------|
| `search_clinical_trials` | condition, intervention, sponsor, location, status ("recruiting"/"active"/"completed"/"all"), phase ("1"/"2"/"3"/"4"), max_results (default 25, max 100) |
| `get_trial_details` | nct_id (e.g., "NCT04267848") → eligibility, outcomes, design, contacts |

**Extract:** Study design (RCT, single-arm, crossover), phase, sample size, primary/secondary endpoints, duration, inclusion/exclusion criteria, comparator, status/results.
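
A sketch of building valid arguments for the two tools before calling them. The parameter names, allowed values, and limits come from the table above, and the default `status` of "recruiting" comes from `SKILL.md`; the helper functions are for illustration, and the MCP call itself is not shown.

```python
import re

STATUSES = {"recruiting", "active", "completed", "all"}
PHASES = {"1", "2", "3", "4"}


# Hypothetical helper; status defaults to "recruiting", as in the tool.
def search_args(condition=None, intervention=None, *, sponsor=None,
                location=None, status="recruiting", phase=None, max_results=25) -> dict:
    """Build arguments for search_clinical_trials, omitting unset filters."""
    if status not in STATUSES:
        raise ValueError(f"Invalid status: {status!r}")
    if phase is not None and phase not in PHASES:
        raise ValueError(f"Invalid phase: {phase!r}")
    args = {
        "condition": condition,
        "intervention": intervention,
        "sponsor": sponsor,
        "location": location,
        "status": status,
        "phase": phase,
        "max_results": max(1, min(max_results, 100)),  # clamp to 1..100
    }
    return {key: value for key, value in args.items() if value is not None}


def detail_args(nct_id: str) -> dict:
    """Build arguments for get_trial_details; an NCT ID is NCT plus 8 digits."""
    if not re.fullmatch(r"NCT\d{8}", nct_id):
        raise ValueError(f"Malformed NCT ID: {nct_id!r}")
    return {"nct_id": nct_id}
```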

---

### Step 4: Search for Published Protocols

**Reporting:** Inform the user when searching for published protocols.

**CONSTRAINT: Use ONLY the ClinicalTrials.gov MCP Server.** Do not perform generic web searches.

**Primary Source:** ClinicalTrials.gov MCP Server (see Step 3 for MCP tool usage)
- Use `get_trial_details` to retrieve protocol documents for relevant NCT IDs
- Extract protocol PDFs when they are available through the MCP interface

**Extract:** Protocol structure, endpoint definitions, inclusion/exclusion structure, statistical analysis plans, visit schedules, safety monitoring.

---

### Step 5: Analyze and Summarize Findings

Synthesize into actionable insights:

| Category | What to Summarize |
|----------|-------------------|
| **Study Design** | Most common design, comparators, blinding, phases |
| **Endpoints** | Primary/secondary endpoints, measurement methods, timing |
| **Sample Size** | Range by phase/study type, powering considerations |
| **Duration** | Treatment period, follow-up, total duration |
| **Population** | Common inclusion/exclusion, age ranges, disease severity |
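
The countable rows (most common design, sample size range by phase) can be computed directly from the extracted trials. A minimal sketch, assuming hypothetical per-trial keys `design`, `phase`, and `enrollment`:

```python
from collections import Counter, defaultdict
from statistics import median


# Hypothetical helper; the trial dictionary keys are assumptions.
def summarize_trials(trials: list) -> dict:
    """Report the most common design and enrollment spread per phase."""
    designs = Counter(t["design"] for t in trials if t.get("design"))
    sizes = defaultdict(list)
    for trial in trials:
        if trial.get("enrollment"):
            # Trials without a phase (common for devices) are grouped as "N/A".
            sizes[trial.get("phase") or "N/A"].append(trial["enrollment"])
    return {
        "most_common_design": designs.most_common(1)[0][0] if designs else None,
        "sample_size_by_phase": {
            phase: {"min": min(v), "median": median(v), "max": max(v)}
            for phase, v in sizes.items()
        },
    }
```

The median is reported alongside the range because one very large trial can distort a mean.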

---

### Step 6: Write Research Summary Waypoint

Create `waypoints/01_clinical_research_summary.json` with the summarized findings, and update `waypoints/intervention_metadata.json` with the regulatory information.

**Data Retention:**
- **Keep:** Top 5-10 similar trials (structured summary), key FDA regulatory pathway info from Step 2, design/endpoint recommendations
- **Discard:** Full trial details beyond summary

---

### Step 7: Display Summary

1. Create an artifact displaying Step 7 summary format (see below)

Display concise summary to user:
- Steps taken and key findings
- Regulatory pathway determination (from Step 2)
- Clinical trial search results
- Next steps for protocol development

4. **STOP and ask the user:** "Would you like me to proceed with the research step?"
5. Only continue to Step 2 if the user confirms

---

## Output Files

| File | Size | Content |
|------|------|---------|
| `waypoints/01_clinical_research_summary.json` | ~10-15KB | Research findings |
| `waypoints/intervention_metadata.json` | Updated | With regulatory info |

---

## Quality Checks

### All Interventions
- [ ] At least 3-5 similar trials identified
- [ ] Study designs appropriate for intervention type
- [ ] Primary endpoint recommendations clear
- [ ] Sample size considerations provided
- [ ] FDA guidance relevant to intervention/indication
- [ ] Duration recommendations realistic
- [ ] Population criteria specific enough

### Devices Only
- [ ] Device classification (Class I/II/III)
- [ ] Product code found
- [ ] Regulatory pathway (510(k)/De Novo/PMA/Exempt)
- [ ] Predicates identified (3-5 for 510(k)) OR De Novo/PMA precedents
- [ ] Special Controls (if Class II)
- [ ] IDE risk determination (SR/NSR) with rationale
- [ ] Clinical data requirements understood

### Drugs/Biologics Only
- [ ] Classification (OTC/Rx, controlled schedule, NCE status)
- [ ] Regulatory pathway (NDA/ANDA/505(b)(2)/BLA)
- [ ] CFR references documented
- [ ] Reference drug identified (ANDA/505(b)(2): Orange Book; BLA: Purple Book)
- [ ] Clinical data requirements for pathway
- [ ] IND requirements and clinical hold risks
- [ ] ICH guideline requirements (E6, E9, E10)
- [ ] Special population needs (pediatric, geriatric)
- [ ] Manufacturing/CMC considerations (biologics)
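
A few of these checks are mechanical (presence of a field, number of trials) and could be automated; the judgment-based ones cannot. A partial sketch, assuming hypothetical summary keys and reading the trial minimum as 3:

```python
# Assumption: all key names below are hypothetical.
REQUIRED_BY_TYPE = {
    "device": ("device_class", "product_code", "pathway", "ide_risk"),
    "drug": ("classification", "pathway", "ind_requirements"),
    "biologics": ("classification", "pathway", "ind_requirements", "cmc"),
}


def failed_checks(summary: dict, intervention_type: str,
                  min_trials: int = 3) -> list:
    """Return a message for each mechanical check that fails."""
    failures = []
    if len(summary.get("similar_trials", [])) < min_trials:
        failures.append(f"fewer than {min_trials} similar trials")
    regulatory = summary.get("regulatory_pathway", {})
    for key in REQUIRED_BY_TYPE[intervention_type]:
        if not regulatory.get(key):
            failures.append(f"missing {key}")
    # Special controls are only expected for Class II devices.
    if (intervention_type == "device" and regulatory.get("device_class") == "II"
            and not regulatory.get("special_controls")):
        failures.append("missing special_controls")
    return failures
```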

---

## Notes for Claude

- **Be thorough** — protocol quality depends on good research
- **Always report status** — user should see database queries and document reviews in real-time
- **Devices:** Predicate devices are critical; classification determines pathway and requirements
- **Drugs/Biologics:** Pathway determines everything; IND required for ALL (no NSR exemption); Orange Book and Purple Book are essential
- **NCE status** affects exclusivity and data requirements
- **ICH guidelines** are mandatory for protocol design
