# Step 2: Clinical Protocol Foundation

## Purpose

This subskill generates a **title page** and the foundation sections (1-6) of a clinical study protocol. It creates the protocol framework including a formal title page, compliance statements, study summary, introduction, objectives, design, and population criteria.

## Prerequisites

**Required Files:**
- `waypoints/intervention_metadata.json`
- `waypoints/01_clinical_research_summary.json`
- At least one protocol template (`.md` file) in the `assets/` directory

## What This Subskill Does

1. Reads intervention metadata and clinical research summary
2. Reads NIH template and shared guidance
3. Generates formal protocol title page with regulatory identifiers
4. Synthesizes intervention-specific protocol content for Sections 1-6
5. Writes protocol foundation (title page + Sections 1-6) to waypoint file (creates new file)
6. Creates protocol metadata tracking file

## Execution Flow

### Step 1: Load Previous Waypoints

Read all required files:
- `waypoints/intervention_metadata.json` (including initial_context if provided)
- `waypoints/01_clinical_research_summary.json`
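
A minimal sketch of this loading step is shown here. The file names come from the prerequisites. The helper name `load_waypoints` is hypothetical, and treating `initial_context` as a top-level key of the metadata file is an assumption.

```python
import json
from pathlib import Path

# File names listed under Prerequisites, in the order they are returned.
REQUIRED_WAYPOINTS = (
    "intervention_metadata.json",
    "01_clinical_research_summary.json",
)


def load_waypoints(waypoint_dir="waypoints"):
    """Hypothetical helper: return (metadata, research_summary, initial_context)."""
    base = Path(waypoint_dir)

    # Report every missing file at once instead of failing on the first one.
    missing = [name for name in REQUIRED_WAYPOINTS if not (base / name).is_file()]
    if missing:
        raise FileNotFoundError(f"Missing required waypoints: {', '.join(missing)}")

    metadata, research = (
        json.loads((base / name).read_text(encoding="utf-8"))
        for name in REQUIRED_WAYPOINTS
    )

    # Assumption: initial_context is an optional top-level key (None if absent).
    return metadata, research, metadata.get("initial_context")
```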

### Step 2: Discover and Select Protocol Template

**PRIORITY 1: Check for user-provided template from Step 0**

1. Read `waypoints/intervention_metadata.json` and check the `user_provided_template` field
2. **If `user_provided_template.provided` is `true`:**
   - User has already provided a custom template
   - Verify the file exists and is readable at `user_provided_template.file_path`
   - If file is valid, use it as the template
   - Store in metadata: `"protocol_template": "[user_provided_template.file_path]"`
   - Store template source: `"template_source": "user_provided"`
   - Display: "✓ Using custom template: [file_name]"
   - **Skip to Step 3**

**PRIORITY 2: Check assets/ directory**

3. List all `.md` files in the `assets/` directory
4. **If exactly one template found:** Use it automatically
   - Store: `"protocol_template": "assets/[name].md"`, `"template_source": "directory"`
5. **If multiple templates found:** Present list to user
   - Ask: "Multiple templates found. Please select: [list templates with numbers]"
   - Store selected: `"protocol_template": "assets/[selected].md"`, `"template_source": "directory"`
6. **If no templates found AND no user-provided template:** Display error and exit
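
The two priorities above can be sketched as a single function. The names `select_template` and `choose` are hypothetical; `choose` stands in for the prompt to the user. The steps do not say what happens when a user-provided file is missing or unreadable, so the function raises an error and leaves that case to the caller.

```python
import os
from pathlib import Path


def select_template(metadata, assets_dir="assets", choose=None):
    """Hypothetical helper: return (protocol_template, template_source).

    `choose` receives a list of template names and returns a zero-based index.
    """
    # Priority 1: a user-provided template that exists and is readable.
    user = metadata.get("user_provided_template") or {}
    if user.get("provided") is True:
        path = Path(user.get("file_path") or "")
        if path.is_file() and os.access(path, os.R_OK):
            return str(path), "user_provided"
        raise FileNotFoundError(f"User-provided template is missing or unreadable: {path}")

    # Priority 2: .md files in assets/, sorted so the numbered list is stable.
    templates = sorted(Path(assets_dir).glob("*.md"))
    if not templates:
        raise FileNotFoundError(f"No protocol template found in {assets_dir}")
    if len(templates) == 1:
        selected = templates[0]
    elif choose is None:
        raise ValueError("Multiple templates found; a selection is required")
    else:
        selected = templates[choose([t.name for t in templates])]
    return selected.as_posix(), "directory"
```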

**Store the template selection in `waypoints/intervention_metadata.json`:**
```json
{
  "protocol_template": "assets/[name].md" or "[user-provided-path]",
  "template_source": "directory" or "user_provided"
}
```
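
The metadata file already holds fields from earlier steps, so the two keys should be merged in rather than written over the file. One way to do this is sketched here; `save_template_selection` is a hypothetical name and the two-space indent is an assumed formatting choice.

```python
import json
from pathlib import Path

VALID_SOURCES = {"directory", "user_provided"}


def save_template_selection(metadata_path, template, source):
    """Hypothetical helper: add the template fields, keeping all existing keys."""
    if source not in VALID_SOURCES:
        raise ValueError(f"Unknown template_source: {source}")

    path = Path(metadata_path)
    metadata = json.loads(path.read_text(encoding="utf-8"))
    metadata["protocol_template"] = template
    metadata["template_source"] = source

    # Assumption: two-space indentation; ensure_ascii=False keeps non-ASCII text readable.
    path.write_text(json.dumps(metadata, indent=2, ensure_ascii=False), encoding="utf-8")
    return metadata
```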

### Step 3: Read Protocol Template and Shared Guidance

1. Read the selected protocol template file from Step 2 in its entirety

**Internalize:**
- NIH template structure for Sections 1-6
- Content depth targets from shared guidance
- Quality principles (comprehensive over brief, specific over generic)
- Intervention-specific terminology (device vs drug)
- Table formatting guidelines
- **CRITICAL: Extract the exact Table of Contents structure from the template (lines 188-368) and include it verbatim in the generated protocol after the Title Page**
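
The Table of Contents requirement can be sketched as an extraction plus a verbatim check. Both function names are hypothetical. The sketch assumes the range 188-368 is 1-indexed and inclusive; a user-provided template may keep its Table of Contents on different lines, so the range is a parameter.

```python
def extract_toc(template_text, first_line=188, last_line=368):
    """Hypothetical helper: return the template's TOC lines unchanged."""
    lines = template_text.splitlines()
    if last_line > len(lines):
        raise ValueError("Template is shorter than the expected TOC range")
    # Assumption: line numbers are 1-indexed and both ends are included.
    return "\n".join(lines[first_line - 1:last_line])


def toc_follows_title_page(protocol_text, title_page, toc):
    """Hypothetical check: the TOC appears verbatim somewhere after the title page."""
    title_at = protocol_text.find(title_page)
    if title_at == -1:
        return False
    # Start searching where the title page ends.
    return protocol_text.find(toc, title_at + len(title_page)) != -1
```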

### Step 4: Generate Protocol Title Page

Generate formal title page (see Title Page section below) with:
- Metadata table with protocol title, NCT number placeholder, document date
- Protocol identifier and product name
- Confidentiality statement
- Sponsor information
- Full protocol title
- Regulatory identifiers (IND/IDE number)
- Footer with version and confidentiality marking

### Step 5: Synthesize Protocol Foundation Content

Generate Sections 1-6 following template structure, adapted for this specific intervention and indication.

**Use data from:**
- Intervention metadata (intervention type, name, indication, initial context)
- Step 1 clinical research summary (similar trials, FDA guidance, disease background, recommended design)

**Follow guidance from:**
- Selected protocol template from Step 2 (structure, regulatory requirements)

---

## Section Generation Instructions

### Title Page (Protocol Cover Page) (30 lines)

**Generate a formal protocol title page** similar to industry-standard protocols (e.g., pharmaceutical company protocols). This page appears BEFORE Section 1.

**Content to Generate:**

1. **Metadata Table** (5 lines):
   Create a simple markdown table with key protocol identifiers:
   ```
   |Official Protocol Title:|[Full protocol title from synopsis]|
   |---|---|
   |**NCT Number:**|[TBD - to be assigned upon ClinicalTrials.gov registration]|
   |**Document Date:**|[Current date in DD-MMM-YYYY format]|
   ```

2. **Protocol Identifier** (3 lines):
   - Protocol number/code (if sponsor has format, otherwise use: `PROTO-[InterventionAcronym]-[Indication]-001`)
   - Product name or device name
   - Protocol/Amendment number (e.g., "Protocol No.: 001-00" for initial version)

3. **Confidentiality Statement** (5 lines):
   - State confidentiality of protocol document
   - Example: "THIS PROTOCOL AND ALL OF THE INFORMATION RELATING TO IT ARE CONFIDENTIAL AND PROPRIETARY PROPERTY OF [SPONSOR NAME]."
   - Adapt based on whether academic, NIH, or industry-sponsored

4. **Sponsor Information** (10 lines):
   - **SPONSOR:** [Institution or Company Name]
   - (hereafter referred to as the Sponsor or [Abbreviation])
   - Full address (if known, otherwise use "[Institution Address]")
   - Contact information statement (e.g., "Protocol-specific Sponsor Contact information can be found in the Investigator Trial File Binder (or equivalent).")

5. **Full Title** (5 lines):
   - **TITLE:**
   - [Full protocol title - same as in synopsis table]

6. **Regulatory Identifiers** (5 lines):
   - **For drugs:** "**IND NUMBER:** [TBD or if known]"
   - **For devices:** "**IDE NUMBER:** [TBD or if known]"
   - **If international:** "**EudraCT NUMBER:** [TBD or if applicable]"
   - Other relevant regulatory identifiers

7. **Footer** (2 lines):
   - Protocol identifier with version and date
   - Confidentiality marking (e.g., "Confidential")

**Formatting Notes:**
- Use bold (**text**) for section labels like **SPONSOR:**, **TITLE:**, **IND NUMBER:**
- Leave blank lines between major sections for readability
- Center-align or left-align based on preference (markdown doesn't enforce centering, but structure should be clear)
- Use placeholder text [TBD] for items not yet determined (NCT number, IND/IDE number)
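
The fixed-format parts of the title page (date, default protocol code, metadata table) can be sketched as follows. The function names and sample values are hypothetical, and uppercase month abbreviations are an assumed reading of DD-MMM-YYYY.

```python
from datetime import date

# Assumption: uppercase English abbreviations, listed so output ignores the locale.
MONTHS = ("JAN", "FEB", "MAR", "APR", "MAY", "JUN",
          "JUL", "AUG", "SEP", "OCT", "NOV", "DEC")
NCT_PLACEHOLDER = "[TBD - to be assigned upon ClinicalTrials.gov registration]"


def format_document_date(d):
    """Format a date as DD-MMM-YYYY."""
    return f"{d.day:02d}-{MONTHS[d.month - 1]}-{d.year}"


def default_protocol_code(acronym, indication):
    """Fallback code used when the sponsor has no format of its own."""
    return f"PROTO-{acronym}-{indication}-001"


def metadata_table(title, doc_date, nct_number=None):
    """Build the markdown metadata table, using the placeholder if no NCT number exists."""
    return "\n".join([
        f"|Official Protocol Title:|{title}|",
        "|---|---|",
        f"|**NCT Number:**|{nct_number or NCT_PLACEHOLDER}|",
        f"|**Document Date:**|{format_document_date(doc_date)}|",
    ])


# Hypothetical sample values.
print(format_document_date(date(2025, 3, 7)))  # 07-MAR-2025
print(default_protocol_code("ABC", "T2D"))     # PROTO-ABC-T2D-001
```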

---

### Table of Contents

**Use the table of contents below exactly as written.**

STATEMENT OF COMPLIANCE

1 PROTOCOL SUMMARY
   1.1 Synopsis
   1.2 Schema
   1.3 Schedule of Activities (SoA)
2 INTRODUCTION
   2.1 Study Rationale
   2.2 Background
   2.3 Risk/Benefit Assessment
      2.3.1 Known Potential Risks
      2.3.2 Known Potential Benefits
      2.3.3 Assessment of Potential Risks and Benefits
3 OBJECTIVES AND ENDPOINTS
4 STUDY DESIGN
   4.1 Overall Design
   4.2 Scientific Rationale for Study Design
   4.3 Justification for Dose
   4.4 End of Study Definition
5 STUDY POPULATION
   5.1 Inclusion Criteria
   5.2 Exclusion Criteria
   5.3 Lifestyle Considerations
   5.4 Screen Failures
   5.5 Strategies for Recruitment and Retention
6 STUDY INTERVENTION
   6.1 Study Intervention(s) Administration
      6.1.1 Study Intervention Description
      6.1.2 Dosing and Administration
   6.2 Preparation/Handling/Storage/Accountability
      6.2.1 Acquisition and accountability
      6.2.2 Formulation, Appearance, Packaging, and Labeling
      6.2.3 Product Storage and Stability
      6.2.4 Preparation
   6.3 Measures to Minimize Bias: Randomization and Blinding
   6.4 Study Intervention Compliance
   6.5 Concomitant Therapy
      6.5.1 Rescue Medicine
7 STUDY INTERVENTION DISCONTINUATION AND PARTICIPANT DISCONTINUATION/WITHDRAWAL
   7.1 Discontinuation of Study Intervention
   7.2 Participant Discontinuation/Withdrawal from the Study
   7.3 Lost to Follow-Up
8 STUDY ASSESSMENTS AND PROCEDURES
   8.1 Efficacy Assessments
   8.2 Safety and Other Assessments
   8.3 Adverse Events and Serious Adverse Events
      8.3.1 Definition of Adverse Events (AE)
      8.3.2 Definition of Serious Adverse Events (SAE)
      8.3.3 Classification of an Adverse Event
      8.3.4 Time Period and Frequency for Event Assessment and Follow-Up
      8.3.5 Adverse Event Reporting
      8.3.6 Serious Adverse Event Reporting
      8.3.7 Reporting Events to Participants
      8.3.8 Events of Special Interest
      8.3.9 Reporting of Pregnancy
   8.4 Unanticipated Problems
      8.4.1 Definition of Unanticipated Problems (UP)
      8.4.2 Unanticipated Problem Reporting
      8.4.3 Reporting Unanticipated Problems to Participants
9 STATISTICAL CONSIDERATIONS
   9.1 Statistical Hypotheses
   9.2 Sample Size Determination
   9.3 Populations for Analyses
   9.4 Statistical Analyses
      9.4.1 General Approach
      9.4.2 Analysis of the Primary Efficacy Endpoint(s)
      9.4.3 Analysis of the Secondary Endpoint(s)
      9.4.4 Safety Analyses
      9.4.5 Baseline Descriptive Statistics
      9.4.6 Planned Interim Analyses
      9.4.7 Sub-Group Analyses
      9.4.8 Tabulation of Individual participant Data
      9.4.9 Exploratory Analyses
10 SUPPORTING DOCUMENTATION AND OPERATIONAL CONSIDERATIONS
   10.1 Regulatory, Ethical, and Study Oversight Considerations
      10.1.1 Informed Consent Process
      10.1.2 Study Discontinuation and Closure
      10.1.3 Confidentiality and Privacy
      10.1.4 Future Use of Stored Specimens and Data
      10.1.5 Key Roles and Study Governance
      10.1.6 Safety Oversight
      10.1.7 Clinical Monitoring
      10.1.8 Quality Assurance and Quality Control
      10.1.9 Data Handling and Record Keeping
      10.1.10 Protocol Deviations
      10.1.11 Publication and Data Sharing Policy
      10.1.12 Conflict of Interest Policy
   10.2 Additional Considerations
   10.3 Abbreviations
   10.4 Protocol Amendment History
11 REFERENCES

---

### STATEMENT OF COMPLIANCE (50 lines)

**Content to Generate:**

STATEMENT OF COMPLIANCE
Provide a statement that the trial will be conducted in compliance with the protocol, International Conference on Harmonisation Good Clinical Practice (ICH GCP) and applicable state, local and federal regulatory requirements. Each engaged institution must have a current Federal-Wide Assurance (FWA) issued by the Office for Human Research Protections (OHRP) and must provide this protocol and the associated informed consent documents and recruitment materials for review and approval by an appropriate Institutional Review Board (IRB) or Ethics Committee (EC) registered with OHRP. Any amendments to the protocol or consent materials must also be approved before implementation. Select one of the two statements below: 

(1)	[The trial will be carried out in accordance with International Conference on Harmonisation Good Clinical Practice (ICH GCP) and the following: 

•	United States (US) Code of Federal Regulations (CFR) applicable to clinical studies (45 CFR Part 46, 21 CFR Part 50, 21 CFR Part 56, 21 CFR Part 312, and/or 21 CFR Part 812) 

National Institutes of Health (NIH)-funded investigators and clinical trial site staff who are responsible for the conduct, management, or oversight of NIH-funded clinical trials have completed Human Subjects Protection and ICH GCP Training.

The protocol, informed consent form(s), recruitment materials, and all participant materials will be submitted to the Institutional Review Board (IRB) for review and approval.  Approval of both the protocol and the consent form must be obtained before any participant is enrolled.  Any amendment to the protocol will require review and approval by the IRB before the changes are implemented to the study.  In addition, all changes to the consent form will be IRB-approved; a determination will be made regarding whether a new consent needs to be obtained from participants who provided consent, using a previously approved consent form.]

OR

(2)	[The trial will be conducted in accordance with International Conference on Harmonisation Good Clinical Practice (ICH GCP), applicable United States (US) Code of Federal Regulations (CFR), and the <specify NIH Institute or Center (IC) > Terms and Conditions of Award. The Principal Investigator will assure that no deviation from, or changes to the protocol will take place without prior agreement from the Investigational New Drug (IND) or Investigational Device Exemption (IDE) sponsor, funding agency and documented approval from the Institutional Review Board (IRB), except where necessary to eliminate an immediate hazard(s) to the trial participants. All personnel involved in the conduct of this study have completed Human Subjects Protection and ICH GCP Training.

The protocol, informed consent form(s), recruitment materials, and all participant materials will be submitted to the IRB for review and approval.  Approval of both the protocol and the consent form must be obtained before any participant is enrolled.  Any amendment to the protocol will require review and approval by the IRB before the changes are implemented to the study.  All changes to the consent form will be IRB approved; a determination will be made regarding whether a new consent needs to be obtained from participants who provided consent, using a previously approved consent form.]


---

### Section 1: PROTOCOL SUMMARY (150 lines)

This section contains three major components. Generate each with appropriate detail.

#### Section 1.1: Synopsis (50 lines)

**Generate a comprehensive synopsis table** with the following rows (use two-column format: Field | Content):

1. **Title:** Generate full study title including:
   - Study type (e.g., "A Randomized, Double-Blind, Placebo-Controlled")
   - Phase (if drug: "Phase 2" or "Phase 3"; if device: may omit or use "Pivotal")
   - Intervention name
   - Indication
   - Population (e.g., "in Adults with [Condition]")

2. **Short Title:** Brief version (50 characters or less)

3. **Protocol Version and Date:** "Version 1.0 Draft" and current date

4. **Study Description:** 3-5 sentence summary including:
   - Study purpose
   - Population
   - Intervention(s)
   - Comparator (if applicable)
   - Primary outcome
   - Hypothesis statement

5. **Objectives:** List in bullets:
   - Primary objective (1 objective)
   - Secondary objectives (2-4 objectives)
   - Exploratory objectives (1-3 if applicable)
   - (Must match Section 4 exactly)

6. **Endpoints:** List in bullets:
   - Primary endpoint (1 endpoint with measurement timing)
   - Secondary endpoints (2-5 endpoints with timing)
   - Exploratory endpoints (if applicable)
   - (Must match Section 4 exactly)

7. **Study Population:** Describe:
   - Target enrollment (N=X)
   - Age range
   - Health status (healthy volunteers vs patients)
   - Key inclusion criteria summary (1-2 sentences)
   - Key exclusion criteria summary (1-2 sentences)

8. **Phase:** State "Phase 2" or "Phase 3" for drugs; "N/A" or "Pivotal Study" for devices

9. **Description of Sites:**
   - Multi-site or single-site
   - Geographic location (US sites, international, specify countries)
   - Approximate number of sites

10. **Description of Study Intervention(s):**
    - **For drugs:** Name, dose, route, frequency (e.g., "Pembrolizumab 200 mg IV Q3W")
    - **For devices:** Name, classification, brief description of intended use
    - Include comparator/control description

11. **Study Duration:**
    - Enrollment period: X months
    - Treatment/intervention period: X months
    - Follow-up period: X months
    - Total study duration: X months

12. **Participant Duration:**
    - Screening period: Up to X days
    - Treatment period: X weeks/months
    - Follow-up period: X weeks/months
    - Total participation duration: X months
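
The totals in rows 11 and 12 and the length limit in row 2 can be checked with simple arithmetic. This sketch assumes the periods run back to back, that total study duration ends when the last enrolled participant finishes follow-up, and that participant duration rounds up to whole months. The function names and sample numbers are hypothetical.

```python
import math

DAYS_PER_MONTH = 365.25 / 12  # Assumption: average calendar month.


def study_duration_months(enrollment, treatment, follow_up):
    """Assumes the last participant enrolls at the end of the enrollment period."""
    return enrollment + treatment + follow_up


def participant_duration_months(screening_days, treatment_weeks, follow_up_weeks):
    """Convert the three periods to days, then round up to whole months."""
    total_days = screening_days + 7 * (treatment_weeks + follow_up_weeks)
    return math.ceil(total_days / DAYS_PER_MONTH)


def short_title_ok(short_title):
    """The short title is limited to 50 characters."""
    return len(short_title) <= 50


# Hypothetical values.
print(study_duration_months(12, 6, 3))          # 21
print(participant_duration_months(28, 24, 12))  # 280 days, rounds up to 10
```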

#### Section 1.2: Schema (30 lines)

**Generate a text-based flow diagram** showing study progression. 

**Required Elements:**
- **Screening Period:** Show duration (e.g., "Within 28 days") and key activities (eligibility assessment)
- **Randomization:** If RCT, show randomization with allocation ratio (e.g., "1:1 randomization")
- **Study Arms:** Show each arm with:
  - Arm name/label (e.g., "Arm A: Intervention X", "Arm B: Control")
  - Target enrollment per arm (N=X)
  - Intervention details (dose, frequency)
  - Duration of treatment phase
- **Key Time Points:** Label major assessment points (Baseline, Week 4, Week 12, End of Treatment, Follow-up visits)
- **Follow-up Period:** Show duration and key assessments
- **Study End:** Mark endpoint
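
One possible layout for the required elements is a vertical chain of stages. The function `render_schema`, the arm dictionary keys, and all sample values are hypothetical; any layout that shows the same elements works.

```python
def render_schema(screening, ratio, arms, time_points, follow_up):
    """Hypothetical helper: build a text flow diagram. Pass ratio=None for single-arm."""
    total = sum(arm["n"] for arm in arms)
    stages = [f"Screening ({screening}): eligibility assessment"]
    if ratio:
        stages.append(f"Randomization ({ratio}), N={total}")

    # All arms share one stage because they run in parallel.
    stages.append("\n".join(
        f"+-- {arm['label']} (N={arm['n']}): {arm['details']}, {arm['duration']}"
        for arm in arms
    ))
    stages.append("Assessments: " + " -> ".join(time_points))
    stages.append(f"Follow-up ({follow_up})")
    stages.append("End of study")

    # Connect consecutive stages with a downward arrow.
    return "\n    |\n    v\n".join(stages)


# Hypothetical sample study.
print(render_schema(
    screening="Within 28 days",
    ratio="1:1",
    arms=[
        {"label": "Arm A: Intervention X", "n": 100, "details": "[dose, frequency]", "duration": "12 weeks"},
        {"label": "Arm B: Control", "n": 100, "details": "[dose, frequency]", "duration": "12 weeks"},
    ],
    time_points=["Baseline", "Week 4", "Week 12 (End of Treatment)"],
    follow_up="[duration, key assessments]",
))
```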

#### Section 1.3: Schedule of Activities (SoA) (50 lines)

**Generate comprehensive table.**

**Columns (15 columns):** Procedures | Screening (Day -28 to -1) | Baseline/V1 (Day 1) | Treatment Visits (V2-N with timing ± windows) | Follow-up Visits (± windows)

**Rows (20 rows) by Category:**

- **A. Administrative (3-5 rows):** Informed consent, I/E criteria, demographics, medical history, randomization, study ID
- **B. Intervention (1-2 rows):** Administer [intervention]; device implantation/procedure
- **C. Concomitant Meds (1 row):** X--------------X (continuous)
- **D. Clinical Assessments (5-8 rows):** Physical exam (complete at baseline/final, directed at interim), vital signs, height (screening only), weight, performance status (ECOG/Karnofsky), disease-specific exams
- **E. Laboratory (3-6 rows):** Hematology (CBC+diff), chemistry panel (see footnote), coagulation (if relevant), urinalysis (if relevant), pregnancy test (WOCBP: serum at screening, urine at visits), disease/intervention-specific labs
- **F. Imaging/Diagnostics (2-4 rows):** Disease assessment imaging (CT/MRI/PET per RECIST), ECG/Echo (if required), other disease-specific tests
- **G. Efficacy (2-4 rows):** Primary endpoint measurement, secondary endpoints, disease-specific assessments
- **H. Safety (2-3 rows):** AE assessment (X--------------X continuous), intervention-specific safety checks
- **I. PROs (1-2 rows, if applicable):** QoL questionnaire (specify instrument), symptom diary
- **J. Special Procedures (0-3 rows):** Biospecimen collection, PK sampling, research procedures

**Marking:** X = performed; X--------------X = continuous; Footnotes: ^a^, ^b^, ^c^
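
These markings can be applied mechanically when building the table. In this sketch, `render_soa` and the sample rows are hypothetical. Markdown tables cannot merge cells, so spreading the continuous bar across the row (one segment per cell) is an assumed convention.

```python
def render_soa(visits, rows):
    """Hypothetical helper: rows are (procedure, visit names or "continuous") pairs."""
    def to_row(cells):
        return "| " + " | ".join(cells) + " |"

    header = ["Procedures", *visits]
    lines = [to_row(header), "|" + "---|" * len(header)]

    for procedure, schedule in rows:
        if schedule == "continuous":
            # Assumption: at least two visits; the bar runs from first to last visit.
            cells = ["X---"] + ["------"] * (len(visits) - 2) + ["---X"]
        else:
            unknown = set(schedule) - set(visits)
            if unknown:
                raise ValueError(f"{procedure}: unknown visits {sorted(unknown)}")
            cells = ["X" if visit in schedule else "" for visit in visits]
        lines.append(to_row([procedure, *cells]))
    return "\n".join(lines)


# Hypothetical, abbreviated schedule.
print(render_soa(
    ["Screening", "Baseline/V1", "V2"],
    [
        ("Informed consent", ["Screening"]),
        ("Vital signs", ["Screening", "Baseline/V1", "V2"]),
        ("Concomitant meds", "continuous"),
    ],
))
```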

**Visit Windows:** Screening ≤28 days; Baseline Day 1; Early ±1-3d; Mid ±3-7d; Late/monthly ±7-14d; Follow-up ±14-28d
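
Because screening runs from Day -28 to -1 and baseline is Day 1, the schedule appears to have no Day 0. A minimal sketch of converting study days and windows to calendar dates under that assumption follows; the function names and the baseline date are hypothetical.

```python
from datetime import date, timedelta


def study_day_to_date(study_day, baseline):
    """Map a study day to a date. Assumes no Day 0: Day -1 is the day before Day 1."""
    if study_day == 0:
        raise ValueError("Day 0 is not defined")
    offset = study_day - 1 if study_day > 0 else study_day
    return baseline + timedelta(days=offset)


def visit_window(target_day, window_days, baseline):
    """Return the earliest and latest allowed dates for a symmetric window."""
    target = study_day_to_date(target_day, baseline)
    margin = timedelta(days=window_days)
    return target - margin, target + margin


baseline = date(2025, 1, 6)  # Hypothetical Day 1.
print(study_day_to_date(-28, baseline))  # 2024-12-09
earliest, latest = visit_window(29, 3, baseline)
print(earliest, latest)                  # 2025-01-31 2025-02-06
```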


---

### Section 2: INTRODUCTION (400 lines)

Generate three comprehensive subsections.

#### Section 2.1: Study Rationale (50 lines)

**Generate 2-4 paragraphs addressing:**

*Paragraph 1 - Clinical Problem* (15 lines):
- What is the disease/condition? (epidemiology, prevalence, incidence from Step 1 research)
- What is the current standard of care?
- What are the limitations of current treatments? (efficacy gaps, safety issues, access problems)

*Paragraph 2 - Evidence Gap* (15 lines):
- What is unknown or poorly understood about treating this condition?
- What specific question does THIS study answer?
- Why hasn't this been studied adequately before?

*Paragraph 3 - Why This Study Now* (15 lines):
- What recent developments make this study timely? (new intervention availability, new understanding of disease, recent FDA guidance from Step 1)
- What preliminary evidence supports this approach? (preclinical data, pilot studies, similar trials from Step 1 research)

*Paragraph 4 - Study Impact* (10 lines):
- What will this study contribute to the field?
- How will results inform clinical practice or regulatory decisions?
- What future research will this enable?

#### Section 2.2: Background (250 lines)

Generate comprehensive background with these subsections:

**A. Disease/Condition Overview** (50 lines):
- Disease definition, classification, and pathophysiology
- Natural history and disease progression
- Epidemiology: Prevalence, incidence, demographics, risk factors (cite sources from Step 1)
- Disease burden: Mortality rates, morbidity, QoL impact, economic costs
- Diagnosis: Diagnostic criteria, staging systems, biomarkers

**B. Current Standard of Care** (50 lines):
- First-line treatments (drugs, devices, procedures currently used)
- Treatment outcomes from pivotal trials (cite NCT numbers from Step 1 research)
- Response rates, survival data, symptom improvement statistics
- Limitations: Efficacy limitations (% responders), safety/tolerability issues (common AEs), practical barriers (cost, access), unmet needs in subgroups

**C. [FOR DEVICES ONLY] Device Background** (150 lines):

*C1. Device Description* (40 lines):
- Detailed physical description (size, weight, dimensions, materials)
- Components and their functions
- Principle of operation and mechanism of action at device level
- Intended use per proposed labeling
- Instructions for Use summary

*C2. Regulatory Classification* (30 lines):
- FDA classification: Class I, II, or III (specify with rationale)
- Product code (if known)
- Regulatory pathway:
  - **If 510(k):** List K-number, clearance date
  - **If De Novo:** List DEN-number, classification date
  - **If PMA:** List P-number, approval date
  - **If Investigational:** State "Investigational device, IDE application submitted/pending"
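
The pathway branches above map to a small lookup. In this sketch, `pathway_statement` and the output wording are hypothetical, and the prefix-plus-six-digits patterns are an assumption that covers common submission numbers but not every historical or center-specific format.

```python
import re

# Assumption: typical identifier shape is a prefix followed by six digits.
PATHWAYS = {
    "510(k)": (r"K\d{6}", "clearance date"),
    "De Novo": (r"DEN\d{6}", "classification date"),
    "PMA": (r"P\d{6}", "approval date"),
}


def pathway_statement(pathway, number=None, decision_date=None):
    """Hypothetical helper: build the regulatory pathway line for C2."""
    if pathway == "Investigational":
        return "Investigational device, IDE application submitted/pending"

    pattern, date_label = PATHWAYS[pathway]
    if number is not None and not re.fullmatch(pattern, number):
        raise ValueError(f"{number} does not look like a {pathway} number")

    # Unknown values stay as [TBD] rather than being guessed.
    return f"{pathway}: {number or '[TBD]'}, {date_label}: {decision_date or '[TBD]'}"
```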

*C3. Predicate Device(s)* (if 510(k) pathway) (40 lines):
- Predicate device name, manufacturer
- Predicate 510(k) number (K-number)
- Predicate device indications for use
- Substantial equivalence rationale:
  - Similar intended use (explain how)
  - Similar technological characteristics (materials, design, energy source)
  - Similar performance data
- Differences from predicate and justification that differences don't affect safety/effectiveness

*C4. Clinical Experience with Predicate/Similar Devices* (40 lines):
- Clinical data from predicate device (published studies - cite 3-5 from Step 1)
- Real-world experience (registry data, post-market surveillance)
- Efficacy outcomes and safety profile
- AE rates and device complications from predicate
- Gaps in evidence this study addresses

**C. [FOR DRUGS/BIOLOGICS ONLY] Drug Background** (150 lines):

*C1. Drug Description* (30 lines):
- Chemical name, generic name, trade name
- Drug class and mechanism category
- Molecular structure (brief description)
- Formulation: Active ingredient(s), excipients, dosage form, strengths

*C2. Mechanism of Action* (40 lines):
- Biological target (receptor, enzyme, pathway)
- How drug interacts with target (agonist, antagonist, inhibitor)
- Downstream cellular and tissue effects
- Why this mechanism is relevant to disease (connect to pathophysiology from subsection A)

*C3. Pharmacology* (40 lines):
- Pharmacokinetics (if known): Absorption (bioavailability, Tmax), Distribution (Vd, protein binding), Metabolism (CYP enzymes, metabolites), Excretion (t1/2, renal/hepatic elimination)
- Pharmacodynamics (if known): Dose-response, time course, target engagement
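
When Vd, clearance, and t1/2 are all reported, a quick consistency check can catch transcription errors. This sketch assumes a one-compartment model with first-order elimination (t1/2 = ln 2 × Vd / CL), which will not fit every drug; the function names and values are hypothetical.

```python
import math


def half_life_hours(vd_litres, clearance_l_per_h):
    """Elimination half-life, assuming one-compartment, first-order kinetics."""
    return math.log(2) * vd_litres / clearance_l_per_h


def fraction_of_steady_state(n_half_lives):
    """Fraction of steady state reached under constant-rate input, same assumption."""
    return 1 - 0.5 ** n_half_lives


# Hypothetical values: Vd = 50 L, CL = 5 L/h.
print(round(half_life_hours(50, 5), 2))  # 6.93
print(fraction_of_steady_state(5))       # 0.96875
```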

*C4. Nonclinical Studies* (40 lines):
- Preclinical efficacy: In vitro studies, animal models, dose-response
- Preclinical safety/toxicology: Acute/chronic toxicity, carcinogenicity/genotoxicity, reproductive toxicity, NOAEL
- Translation to humans: Human equivalent dose calculation, starting dose rationale
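
The human equivalent dose step can be sketched with body surface area scaling, assuming the Km factors and default safety factor of 10 from FDA's 2005 guidance on maximum safe starting dose in adult healthy volunteers. Other approaches may be more appropriate for some products (for example, many biologics or oncology agents). The function names and the NOAEL value are hypothetical.

```python
# Assumption: Km factors from the FDA 2005 starting dose guidance (60 kg adult human).
KM = {"mouse": 3, "rat": 6, "rabbit": 12, "monkey": 12, "dog": 20, "human": 37}


def human_equivalent_dose(noael_mg_per_kg, species):
    """HED (mg/kg) = animal dose (mg/kg) x animal Km / human Km."""
    return noael_mg_per_kg * KM[species] / KM["human"]


def max_recommended_starting_dose(hed_mg_per_kg, safety_factor=10):
    """MRSD (mg/kg) = HED divided by a safety factor (default of 10 assumed)."""
    return hed_mg_per_kg / safety_factor


# Hypothetical rat NOAEL of 50 mg/kg.
hed = human_equivalent_dose(50, "rat")
print(round(hed, 2))                                 # 8.11
print(round(max_recommended_starting_dose(hed), 2))  # 0.81
```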

*C5. Prior Clinical Experience* (40 lines):
- Phase 1 studies: First-in-human, dose escalation, MTD or RP2D, safety profile, PK/PD
- Phase 2 studies (if any): Indications studied, efficacy signals, safety in target population
- Approved indications (if any): Countries, approved indications and dosing, marketed experience
- Investigational use in other indications: Ongoing trials (NCT numbers from Step 1)

**D. Rationale for Current Study Intervention** (50 lines):
- Why is this intervention expected to work for this indication? (biological plausibility)
- What evidence supports this hypothesis? (preclinical, pilot studies, related indications)
- What is novel/innovative? (first in indication, new dose/regimen, new population)
- Rationale for study design choice (RCT vs single-arm, comparator choice, duration)

**E. Similar Clinical Trials and Lessons Learned** (50 lines):
- Identify 3-5 similar trials from Step 1 research (NCT numbers, titles, sponsors, design, N, key results)
- What did these trials teach us? (successes to replicate, challenges encountered, lessons for protocol design)
- How does the current study differ? (population, dose, duration, endpoints, design improvements)

#### Section 2.3: Risk/Benefit Assessment (100 lines)

Generate three comprehensive subsections:

**A. Known Potential Risks** (60 lines):

*Immediate Risks* (30 lines):
- List 5-10 specific risks occurring during/shortly after intervention
- **For drugs:** Common AEs by frequency and severity with citations (e.g., "Nausea 60-70%, mostly Grade 1-2 (Smith et al., NCT01234567)"), Serious AEs (e.g., "Infusion reactions 5-10%, rare anaphylaxis"), Organ toxicities with grades
- **For devices:** Procedural risks (infection rates, bleeding), Device malfunction rates, Immediate complications
- Risks from study procedures (blood draws, imaging contrast, biopsies)

*Long-Range Risks* (30 lines):
- List 3-5 potential long-term risks
- **For drugs:** Chronic toxicities (cumulative organ damage), Immunosuppression, Secondary malignancies, Reproductive risks
- **For devices:** Chronic foreign body reaction, Late device failure, Long-term tissue changes
- Acknowledge unknown risks for novel interventions

**B. Known Potential Benefits** (40 lines):

*Immediate Potential Benefits* (20 lines):
- Direct benefit: Symptom improvement potential (specify symptoms, magnitude, timeframe)
- Disease control or regression potential
- Access to novel intervention
- Be realistic: May state "No guarantee of benefit; participants may receive placebo"
- Monitoring benefits: Close study team monitoring, regular assessments, study-related care access

*Long-Range Potential Benefits* (20 lines):
- Potential for durable response or long-term disease control
- Potential for improved QoL
- Reduced need for other treatments
- Contribution to generalizable knowledge for future patients

**C. Assessment of Potential Risks and Benefits** (40 lines):

*Risk-Benefit Balance* (20 lines):
- Weigh identified risks against potential benefits
- Compare to risks of standard care or no treatment
- Justify higher risks (if applicable) by greater potential benefit or serious disease
- Ethical justification statement

*Risk Minimization Strategies* (20 lines):
- How are risks minimized? (patient selection via eligibility criteria, dose selection from prior data, frequent monitoring per SoA, stopping rules, trained staff, DSMB oversight)
- Participant protections (informed consent, voluntary participation, withdrawal rights, confidentiality)

---

### Section 4: OBJECTIVES AND ENDPOINTS (50 lines)

**Generate an objectives and endpoints table** with these columns: Objective | Endpoint | Justification

**Rows to include:**

1. **Primary Objective and Endpoint** (1 row, 15 lines):
   - Objective: State as clear hypothesis (e.g., "To evaluate the efficacy of [intervention] compared to [control] in [population]")
   - Endpoint: Specify measurement (e.g., "Mean change from baseline in [measure] at Week 24"), must be specific, measurable, clinically meaningful, regulatory-acceptable
   - Justification: Explain why this endpoint is appropriate (cite similar trials, FDA guidance from Step 1, clinical meaningfulness)

2. **Secondary Objectives and Endpoints** (2-4 rows, 20 lines):
   - For each secondary objective/endpoint pair:
     - State objective clearly
     - Define endpoint with timing
     - Justify choice
   - Examples: Safety, additional efficacy measures, QoL, biomarkers

3. **Exploratory Objectives and Endpoints** (1-3 rows if applicable, 10 lines):
   - Clearly label as exploratory (hypothesis-generating, not powered)
   - Examples: Mechanistic biomarkers, sub-group analyses, correlative studies

**NOTE:** Objectives and endpoints listed here must match exactly with Synopsis table (Section 2.1) and Statistical Analysis section (Section 10 - will be generated in Step 4).
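
The exact-match rule can be checked by comparing the wording tier by tier. This sketch assumes each section's objectives or endpoints have been collected into a dictionary keyed by tier, and that only whitespace differences are tolerated. The names and sample text are hypothetical.

```python
TIERS = ("primary", "secondary", "exploratory")


def normalize(text):
    """Collapse whitespace only; wording and case must still match."""
    return " ".join(text.split())


def find_mismatches(reference, other):
    """Hypothetical check: report items missing from or added to `other`, per tier."""
    problems = {}
    for tier in TIERS:
        expected = [normalize(item) for item in reference.get(tier, [])]
        actual = [normalize(item) for item in other.get(tier, [])]
        missing = [item for item in expected if item not in actual]
        extra = [item for item in actual if item not in expected]
        if missing or extra:
            problems[tier] = {"missing": missing, "extra": extra}
    return problems


# Hypothetical input: the synopsis uses a different time point.
endpoints_table = {"primary": ["Mean change from baseline in [measure] at Week 24"]}
synopsis = {"primary": ["Mean change from baseline in [measure] at Week 12"]}
print(find_mismatches(endpoints_table, synopsis))
```

An empty result means the two sections agree.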

---

### Section 4: STUDY DESIGN (150 lines)

Generate four subsections:

**4.1 Overall Design** (50 lines):
- Study type: Interventional clinical trial
- Study phase: Phase 2 or 3 (drugs) or Pivotal (devices) or N/A
- Design: Randomized vs single-arm, controlled vs uncontrolled
- Blinding: Open-label, single-blind, double-blind, triple-blind (specify who is blinded)
- Randomization: Allocation ratio (e.g., 1:1), stratification factors (if applicable)
- Study arms: Describe each arm (intervention, dose, duration)
- Number of sites: Single-center vs multi-center, approximate number, geographic distribution
- Study duration: Enrollment period, treatment period, follow-up period, total duration
- Sample size: Target enrollment (N=X per arm, total), per-arm breakdown
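
The per-arm breakdown should agree with both the total enrollment and the allocation ratio. A minimal sketch, assuming the ratio is written as colon-separated integers; `per_arm_enrollment` and the sample numbers are hypothetical.

```python
def per_arm_enrollment(total, ratio):
    """Hypothetical helper: split total N across arms for a ratio such as "2:1"."""
    parts = [int(part) for part in ratio.split(":")]
    unit, remainder = divmod(total, sum(parts))
    if remainder:
        # Suggest rounding up so the sample size is never reduced.
        suggested = (unit + 1) * sum(parts)
        raise ValueError(f"N={total} does not divide evenly at {ratio}; consider N={suggested}")
    return [unit * part for part in parts]


# Hypothetical totals.
print(per_arm_enrollment(200, "1:1"))  # [100, 100]
print(per_arm_enrollment(300, "2:1"))  # [200, 100]
```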

**4.2 Scientific Rationale for Study Design** (50 lines):
- Why was this design chosen?
  - **If RCT:** Why is a randomized controlled trial necessary? (gold standard for efficacy, regulatory requirement, ethical justification)
  - **If single-arm:** Why is a single-arm design acceptable? (rare disease, no standard comparator, ethical considerations, regulatory precedent; cite similar trials)
- Why this comparator/control?
  - **If placebo:** Justify placebo use (no effective treatment exists, or placebo + standard care design)
  - **If active comparator:** Why this specific comparator? (current standard of care, regulatory preference)
- Why this blinding approach? (minimize bias for subjective endpoints, or open-label acceptable for objective endpoints)
- Why this duration? (based on expected time to effect, disease natural history, similar trials)

**4.3 Justification for Dose** (30 lines):
- **For drugs:**
  - How was dose selected? (Phase 1 MTD/RP2D, Phase 2 dose-finding, PK/PD modeling)
  - Dose rationale from preclinical data (animal studies, HED calculation)
  - Dose rationale from prior clinical data (safety, efficacy signals)
  - Route and frequency rationale
  - Cite specific studies/data supporting dose choice
- **For devices:**
  - Device specifications and settings (if applicable)
  - Procedure specifications (surgical technique, implantation approach)
  - Rationale for procedure timing/frequency

**4.4 End of Study Definition** (20 lines):
- Participant completes study: When? (completion of last visit/procedure in SoA, including final follow-up)
- Study ends globally: When? (last participant completes last visit, database lock, or specific date)
- Early termination criteria: Under what circumstances might study end early? (safety concerns, futility, external data, regulatory decision, sponsor decision)

---

### Section 5: STUDY POPULATION (200 lines)

This is a critical section requiring detailed criteria.

**5.1 Inclusion Criteria** (100 lines):

**Generate 10-15 numbered, detailed inclusion criteria. Structure:**

1. **Diagnostic/Disease Criteria** (2-3 criteria):
   - Confirmed diagnosis (specify how: histological, imaging, clinical criteria, specify staging system)
   - Disease stage/severity requirements (specify measurable disease if applicable)
   - Duration of disease (if relevant)

2. **Age Requirements** (1 criterion):
   - Age range (e.g., "Age ≥18 years and ≤75 years") with rationale for limits

3. **Performance Status** (1 criterion):
   - Specify scale and threshold (e.g., "ECOG Performance Status 0-1" or "Karnofsky Performance Status ≥70%")

4. **Organ Function/Laboratory Requirements** (1 criterion referencing table):
   - State: "Adequate organ function as defined in Table X" or list specific values
   - **Generate Table X: Laboratory Values for Inclusion** (if complex, 15 parameters):
     - Hematological: ANC ≥1.5 × 10^9/L, Platelets ≥100 × 10^9/L, Hemoglobin ≥9 g/dL
     - Renal: Creatinine clearance ≥50 mL/min (Cockcroft-Gault), or Serum creatinine ≤1.5 × ULN
     - Hepatic: Total bilirubin ≤1.5 × ULN, AST/ALT ≤2.5 × ULN (or ≤5 × ULN if liver metastases)
     - Coagulation: INR ≤1.5, aPTT ≤1.5 × ULN
     - Other organ-specific parameters as relevant

5. **Prior Treatment Requirements** (1-2 criteria):
   - Treatment-naive OR specific prior treatments required
   - Specify washout periods if prior treatments allowed

6. **Life Expectancy** (1 criterion, if applicable):
   - Minimum life expectancy (e.g., "Life expectancy ≥6 months per investigator judgment")

7. **Contraception Requirements** (2 criteria - separate for WOCBP and males):
   - Women of childbearing potential (WOCBP): Define WOCBP, require effective contraception method (specify acceptable methods), specify duration (during study and X months after)
   - Males: Require effective contraception if partner is WOCBP, specify duration

8. **Pregnancy Testing** (1 criterion):
   - WOCBP must have negative pregnancy test within X hours prior to first dose (specify serum or urine)

9. **Tissue/Biomarker Requirements** (0-2 criteria, if applicable):
   - Tissue availability for biomarker analysis (specify type: archival vs fresh biopsy, processing requirements)
   - Specific biomarker status required (e.g., PD-L1 expression, HER2 status)

10. **Consent and Compliance** (2 criteria):
    - Ability to understand and provide written informed consent
    - Willingness and ability to comply with study procedures and follow-up

11-15. **Disease/Intervention-Specific Criteria** (3-5 additional criteria):
    - Add criteria specific to this intervention and indication
    - Examples: Measurable disease per RECIST, specific symptom severity, no active CNS metastases, candidate for specific procedure, etc.
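
The laboratory thresholds in category 4 can be expressed as explicit checks, which helps confirm that units and ULN multiples are unambiguous. This is a minimal sketch: the thresholds come from Table X, while the function names and dictionary keys are hypothetical. It assumes actual body weight for Cockcroft-Gault and reads the renal criterion as "either condition suffices"; the protocol should state both choices.

```python
def cockcroft_gault(age_years, weight_kg, creatinine_mg_dl, female):
    """Estimated creatinine clearance in mL/min (assumes actual body weight)."""
    crcl = (140 - age_years) * weight_kg / (72 * creatinine_mg_dl)
    return crcl * 0.85 if female else crcl


def failed_lab_criteria(labs, uln, crcl, liver_metastases=False):
    """Hypothetical helper: names of Table X criteria the participant fails."""
    transaminase_limit = 5.0 if liver_metastases else 2.5  # multiple of ULN
    checks = {
        "ANC": labs["anc"] >= 1.5,              # x 10^9/L
        "Platelets": labs["platelets"] >= 100,  # x 10^9/L
        "Hemoglobin": labs["hemoglobin"] >= 9,  # g/dL
        # Assumption: either renal condition is sufficient
        "Renal": crcl >= 50 or labs["creatinine"] <= 1.5 * uln["creatinine"],
        "Bilirubin": labs["bilirubin"] <= 1.5 * uln["bilirubin"],
        "AST": labs["ast"] <= transaminase_limit * uln["ast"],
        "ALT": labs["alt"] <= transaminase_limit * uln["alt"],
        "INR": labs["inr"] <= 1.5,
        "aPTT": labs["aptt"] <= 1.5 * uln["aptt"],
    }
    return [name for name, passed in checks.items() if not passed]


# Illustrative inputs: 68-year-old male, 72 kg, creatinine 1.0 mg/dL
print(cockcroft_gault(68, 72, 1.0, female=False))  # 72.0
```

ULN values are passed in rather than hard-coded because they depend on each site's laboratory reference ranges.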

**5.2 Exclusion Criteria** (60 lines):

**Generate 15-30 numbered exclusion criteria covering:**

- **A. Prior Therapy (3-5):** Prior same/similar intervention; recent chemotherapy, targeted, or investigational therapy (specify washout); recent radiation to the target site; recent major surgery; recent immunotherapy/biologics
- **B. Active Infections (2-3):** HIV (specify whether controlled infection is acceptable); active hepatitis B/C (specify testing and whether controlled infection is acceptable); active systemic infection requiring IV antibiotics
- **C. Pregnancy/Nursing (1):** Pregnant or breastfeeding
- **D. Intervention Contraindications (3-5):** Hypersensitivity/allergy; **Devices:** anatomical contraindications; **Drugs:** class-specific contraindications (e.g., autoimmune disease for immunotherapy); prior severe reaction; conditions precluding safe administration
- **E. Cardiovascular (2-3):** Uncontrolled hypertension (define threshold); recent MI/unstable angina/CABG; significant arrhythmia/QTc prolongation
- **F. Other Comorbidities (3-5):** Severe pulmonary disease (specify); active neurological disease (seizures, recent stroke); psychiatric condition impairing compliance/consent; active autoimmune disease requiring treatment; bleeding disorders/coagulopathy
- **G. Concurrent Medications (2-3):** Prohibited medications (list them); chronic immunosuppressants (specify exceptions); concurrent enrollment in another trial
- **H. Other Malignancies (1-2):** Other active malignancy within X years (specify exceptions); prior malignancy at high risk of recurrence
- **I. Lab/Functional (1-2):** Lab abnormalities not covered by the inclusion criteria; functional impairments precluding participation
- **J. Logistical (1-2):** Unable to comply with procedures/follow-up; unsuitable in the investigator's opinion
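
Washout periods (category A) are easiest to verify when each one is a fixed number of days measured against the planned first dose. A minimal sketch follows; the therapy names, day counts, and function names are hypothetical placeholders, not recommended values, and it assumes the participant is eligible on the day the full washout has elapsed.

```python
from datetime import date, timedelta

# Hypothetical washout windows in days; replace with protocol-specific values
WASHOUT_DAYS = {"chemotherapy": 21, "investigational": 28, "radiation": 14}


def washout_violations(last_exposure, first_dose, washout=WASHOUT_DAYS):
    """Map each therapy still in washout to its earliest eligible date."""
    violations = {}
    for therapy, last_date in last_exposure.items():
        # Assumption: eligibility starts on the day the full window has elapsed
        eligible_on = last_date + timedelta(days=washout[therapy])
        if first_dose < eligible_on:
            violations[therapy] = eligible_on
    return violations


# Illustrative treatment history
history = {"chemotherapy": date(2026, 1, 10), "radiation": date(2026, 1, 5)}
print(washout_violations(history, first_dose=date(2026, 1, 25)))
```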

**5.3 Lifestyle Considerations** (20 lines):
- Dietary restrictions (if any specific to intervention or assessments)
- Activity restrictions (if any during treatment or recovery)
- Contraception requirements (reference back to inclusion criteria)
- Other lifestyle considerations

**5.4 Screen Failures** (20 lines):
- Definition: A participant who consents but does not meet the eligibility criteria
- Documentation: Record each screen failure together with its reason
- Re-screening: Specify whether re-screening is allowed and under what circumstances
- Reporting: Report screen failures to the IRB and retain them in study records
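
One way to make these rules concrete is a screen-failure record that requires a reason and encodes the re-screening policy. The field names, reason codes, and single-re-screen limit in this sketch are all assumptions for illustration.

```python
from dataclasses import dataclass
from datetime import date

# Hypothetical policy: only reversible failures, and at most one re-screen
RESCREENABLE_REASONS = {"lab_out_of_range", "washout_incomplete"}
MAX_RESCREENS = 1


@dataclass(frozen=True)
class ScreenFailure:
    """Hypothetical log entry for a consented but ineligible participant."""
    screening_id: str
    consent_date: date
    criterion: str  # e.g. "Inclusion 4"
    reason: str
    prior_rescreens: int = 0

    def __post_init__(self):
        # Every screen failure must be documented with a reason
        if not self.reason.strip():
            raise ValueError("Screen failure reason is required")

    def can_rescreen(self):
        return (self.reason in RESCREENABLE_REASONS
                and self.prior_rescreens < MAX_RESCREENS)


record = ScreenFailure("S-014", date(2026, 2, 3), "Inclusion 4", "lab_out_of_range")
print(record.can_rescreen())  # True
```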

**5.5 Strategies for Recruitment and Retention** (30 lines):
- Recruitment methods: How will participants be identified? (clinic populations, registries, advertisements, referrals)
- Recruitment materials: Subject to IRB approval
- Retention strategies: How will participants be retained? (regular communication, flexible scheduling, minimizing participant burden, reimbursement for time/travel)
- Enrollment targets and timeline: Target enrollment rate, enrollment period duration
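
The enrollment rate, enrollment period, and target size must agree arithmetically. A rough planning sketch, assuming all sites open at once and enroll at a constant rate (real trials usually ramp up); the function name and all input values are hypothetical.

```python
import math


def enrollment_plan(target, sites, enrolled_per_site_month, screen_failure_rate):
    """Hypothetical helper: (months to enroll, participants to screen)."""
    # Assumption: simultaneous site activation and a constant enrollment rate.
    # round() keeps floating-point noise from pushing ceil() up by one.
    months = math.ceil(round(target / (sites * enrolled_per_site_month), 9))
    to_screen = math.ceil(round(target / (1 - screen_failure_rate), 9))
    return months, to_screen


# Illustrative: 120 participants, 8 sites, 1.5 per site-month, 25% screen failure
print(enrollment_plan(120, 8, 1.5, 0.25))  # (10, 160)
```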


---

### Step 6: Write Protocol Foundation Waypoint

Create `waypoints/02_protocol_foundation.md` with:
- Title Page (from Step 4)
- Sections 1-6 (from Step 5 synthesis) in markdown format

**IMPORTANT:** This is a NEW FILE creation. Write all content starting with Title Page, followed by Sections 1-6.

Create `waypoints/02_protocol_metadata.json` with:
```json
{
  "intervention_id": "[from metadata]",
  "intervention_name": "[from metadata]",
  "protocol_version": "1.0 Draft",
  "protocol_date": "[current date]",
  "study_design": "[from Step 1]",
  "enrollment_target": "[from Step 1]",
  "primary_endpoint": "[generated in Section 4]",
  "duration_months": "[from Step 1 or generated]",
  "regulatory_pathway": "[IDE or IND]",
  "protocol_status": "foundation_complete",
  "step_2_status": "completed",
  "step_3_status": "pending",
  "step_4_status": "pending",
  "sections_completed": [1, 2, 3, 4, 5, 6],
  "sections_pending": [7, 8, 9, 10, 11, 12],
  "notes": [
    "DRAFT for planning purposes",
    "Protocol foundation (Sections 1-6) completed",
    "Continue to Step 3 for intervention details",
    "Requires biostatistician review",
    "Requires IRB approval",
    "Requires FDA feedback",
    "Sponsor TBD items require completion"
  ]
}
```
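
A minimal sketch of filling in this template. It reads the top-level `intervention_id` and `intervention_name` keys of `intervention_metadata.json`, and the caller supplies the design fields; `write_protocol_metadata` and its `fields` argument are hypothetical names.

```python
import json
from datetime import date
from pathlib import Path

DESIGN_KEYS = ("study_design", "enrollment_target", "primary_endpoint",
               "duration_months", "regulatory_pathway")
NOTES = [
    "DRAFT for planning purposes",
    "Protocol foundation (Sections 1-6) completed",
    "Continue to Step 3 for intervention details",
    "Requires biostatistician review",
    "Requires IRB approval",
    "Requires FDA feedback",
    "Sponsor TBD items require completion",
]


def write_protocol_metadata(waypoints: Path, fields: dict) -> Path:
    """Hypothetical helper: create 02_protocol_metadata.json and return its path."""
    if fields["regulatory_pathway"] not in ("IDE", "IND"):
        raise ValueError("regulatory_pathway must be IDE or IND")
    source_path = waypoints / "intervention_metadata.json"
    source = json.loads(source_path.read_text(encoding="utf-8"))
    metadata = {
        # Both keys sit at the top level of the source file
        "intervention_id": source["intervention_id"],
        "intervention_name": source["intervention_name"],
        "protocol_version": "1.0 Draft",
        "protocol_date": date.today().isoformat(),
        **{key: fields[key] for key in DESIGN_KEYS},
        "protocol_status": "foundation_complete",
        "step_2_status": "completed",
        "step_3_status": "pending",
        "step_4_status": "pending",
        "sections_completed": list(range(1, 7)),
        "sections_pending": list(range(7, 13)),
        "notes": NOTES,
    }
    out_path = waypoints / "02_protocol_metadata.json"
    out_path.write_text(json.dumps(metadata, indent=2), encoding="utf-8")
    return out_path
```

Writing the metadata only after the foundation file is saved avoids marking Step 2 as `completed` when the protocol text is missing.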

### Step 7: Display Summary

Display a concise summary with:
- Intervention name, protocol version, date
- Step 2 completion status
- Content completed: Title Page + Sections 1-6
- Path, size, and line count of the protocol foundation file
- DRAFT disclaimer
- Next steps: Review protocol foundation, continue to Step 3 for intervention details (Sections 7-8)

**Example output:**
```
✅ Step 2: Protocol Foundation - COMPLETED

Intervention: [Name]
Protocol: Version 1.0 Draft (2025-12-03)

Protocol Structure:
  ✓ Title Page (Protocol Cover Page with regulatory identifiers)

Sections Completed (1-6):
  ✓ Section 1: Statement of Compliance
  ✓ Section 2: Protocol Summary (Synopsis, Schema, SoA)
  ✓ Section 3: Introduction (Rationale, Background, Risk/Benefit)
  ✓ Section 4: Objectives and Endpoints
  ✓ Section 5: Study Design
  ✓ Section 6: Study Population (Inclusion/Exclusion Criteria)

Files Created:
  • waypoints/02_protocol_foundation.md (~[size]KB, [lines] lines)
  • waypoints/02_protocol_metadata.json
```
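
The `[size]` and `[lines]` placeholders should be measured from the written file rather than estimated. A small sketch, assuming 1 KB = 1,024 bytes; `describe_file` is a hypothetical name.

```python
from pathlib import Path


def describe_file(path: Path) -> str:
    """Hypothetical helper: format one 'Files Created' line from real file stats."""
    size_kb = round(path.stat().st_size / 1024)  # assumption: 1 KB = 1,024 bytes
    with path.open(encoding="utf-8") as handle:
        line_count = sum(1 for _ in handle)
    return f"  • {path.as_posix()} (~{size_kb}KB, {line_count:,} lines)"
```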

## Output Files

**Created:**
- `waypoints/02_protocol_foundation.md` (~100KB - Title Page + Sections 1-6, ~1,500 lines)
- `waypoints/02_protocol_metadata.json` (~1KB - protocol metadata with step status tracking)

**NOT updated yet:**
- `waypoints/intervention_metadata.json` (will be updated after Step 4 completes)

## Error Handling

**If waypoint files missing:**
```
Error: Required waypoint files not found.
Cannot draft protocol without previous phase data.
Please run steps in order (Step 0, Step 1, then Step 2).
```

**If user declines protocol foundation:**
```
Protocol foundation skipped at user request.
Step 2 not completed - no waypoint files created.
User can return to this step later if needed.
```

**If Step 2 already completed:**
```
Warning: Phase 2 appears to be already completed.
Files exist: waypoints/02_protocol_foundation.md
Would you like to:
  1. Skip Phase 2 and continue to Phase 3
  2. Regenerate Phase 2 (will overwrite existing content)
  3. Exit
```
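
The two file-based cases (missing waypoints, already completed) can be detected before any drafting starts. This is a sketch only: `preflight` and its status strings are hypothetical, and the user-declines case is conversational, so it is not covered.

```python
from pathlib import Path

REQUIRED = ("intervention_metadata.json", "01_clinical_research_summary.json")
OUTPUT = "02_protocol_foundation.md"


def preflight(waypoints: Path) -> tuple[str, list[str]]:
    """Hypothetical helper: return (status, relevant file names)."""
    # Missing inputs take priority: without them, regeneration is impossible
    missing = [name for name in REQUIRED if not (waypoints / name).is_file()]
    if missing:
        return "missing_waypoints", missing
    if (waypoints / OUTPUT).is_file():
        return "already_completed", [OUTPUT]  # ask: skip, regenerate, or exit
    return "ready", []
```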

## Quality Checks

Before finalizing, verify:
- [ ] Title page is included with all required elements (metadata table, protocol ID, confidentiality statement, sponsor info, title, regulatory IDs, footer)
- [ ] All 6 sections (1-6) are included after the title page
- [ ] Synopsis table matches objectives/endpoints table
- [ ] Schedule of Activities table is comprehensive (20-30 rows, 12-20 columns)
- [ ] Inclusion criteria: 10-15 detailed items with specific values
- [ ] Exclusion criteria: 15-30 detailed items covering all categories
- [ ] Study design rationale references Phase 1 findings
- [ ] Background section leverages Phase 1 research extensively
- [ ] Intervention-specific terminology used correctly (device vs drug)
- [ ] Protocol foundation length: ~1,500 lines (appropriate for sections 1-6)
- [ ] File created successfully at waypoints/02_protocol_foundation.md
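
The countable items in this checklist (section presence and criteria counts) can be spot-checked mechanically; the rest need human review. This sketch assumes the protocol uses `#`-style headings such as `## Section 1: ...` or `## 1. ...`, that the criteria headings are titled exactly "Inclusion Criteria" and "Exclusion Criteria" (optionally numbered), and that criteria are unindented numbered list items. The function names are hypothetical.

```python
import re

HEADING = re.compile(r"^(#+)\s+(.*)")
ITEM = re.compile(r"^\d+\.\s")  # assumption: criteria are unindented "N. " items


def count_criteria(markdown, title):
    """Count numbered items under the heading `title`, including its subheadings."""
    target = re.compile(r"[\d.\s]*" + re.escape(title), re.IGNORECASE)
    count, level = 0, None
    for line in markdown.splitlines():
        heading = HEADING.match(line)
        if heading:
            depth = len(heading.group(1))
            if target.fullmatch(heading.group(2).strip()):
                level = depth  # entered the target section
            elif level is not None and depth <= level:
                level = None   # a same-or-higher heading ends the section
        elif level is not None and ITEM.match(line):
            count += 1
    return count


def check_foundation(markdown):
    """Hypothetical helper: list checklist problems found in the draft."""
    problems = []
    for n in range(1, 7):
        pattern = rf"^#+\s+(?:Section\s+)?{n}[.:]?\s"
        if not re.search(pattern, markdown, re.MULTILINE | re.IGNORECASE):
            problems.append(f"Section {n} heading not found")
    for title, low, high in (("Inclusion Criteria", 10, 15),
                             ("Exclusion Criteria", 15, 30)):
        found = count_criteria(markdown, title)
        if not low <= found <= high:
            problems.append(f"{title}: {found} items, expected {low}-{high}")
    return problems
```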

## Notes

- This subskill generates approximately 1,500 lines of protocol content
- Output stays well within token limits by focusing on Sections 1-6 only
- Phases 2b and 2c will append to this foundation to complete the protocol
- Protocol foundation provides the structural framework; intervention details and operational content follow in subsequent phases
