# Step 3: Clinical Protocol Intervention Details

## Purpose

This subskill generates the intervention-specific sections (6-7) of a clinical study protocol. Building on the protocol foundation from Step 2, it covers intervention administration, dose modifications (if applicable), preparation/handling, randomization/blinding, compliance monitoring, concomitant therapy, and discontinuation procedures.

## Prerequisites

**Required Files:**
- `waypoints/intervention_metadata.json` (must contain `protocol_template` field from Step 2)
- `waypoints/01_clinical_research_summary.json`
- `waypoints/02_protocol_foundation.md` (sections 1-5 from Step 2)
- `waypoints/02_protocol_metadata.json` (must show step_2_status: "completed")

## What This Subskill Does

1. Verifies Step 2 completion
2. Reads protocol template (from metadata) and shared guidance
3. Synthesizes intervention-specific content for Sections 6-7
4. Creates new file `waypoints/03_protocol_intervention.md` with Sections 6-7
5. Updates protocol metadata tracking file

## Execution Flow

### Step 1: Verify Step 2 Completion

Read `waypoints/02_protocol_metadata.json` and verify:
- `step_2_status` is "completed"
- `waypoints/02_protocol_foundation.md` exists (Step 2 output)

**If Step 2 not completed:**
```
Error: Step 2 must be completed before Step 3.
Step 2 status: [current status]

Please complete Step 2 first to generate protocol foundation (Sections 1-6).
```
Exit.

**If Step 2 completed:** Proceed to the next execution step (Read Protocol Template and Shared Guidance).
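
The gate above can be sketched as a single function. File names and the `step_2_status` field come from this document; the name `check_step_2` is hypothetical, and reporting a missing status as `"unknown"` is an assumption.

```python
import json
from pathlib import Path


def check_step_2(waypoints: Path) -> None:
    """Hypothetical helper: exit unless both Step 2 prerequisites hold."""
    metadata_file = waypoints / "02_protocol_metadata.json"
    metadata = json.loads(metadata_file.read_text(encoding="utf-8"))

    # Assumption: a missing key is reported as "unknown".
    status = metadata.get("step_2_status", "unknown")
    foundation_exists = (waypoints / "02_protocol_foundation.md").is_file()

    # Both conditions are required: the status flag and the output file.
    if status != "completed" or not foundation_exists:
        raise SystemExit(
            "Error: Step 2 must be completed before Step 3.\n"
            f"Step 2 status: {status}"
        )
```

Checking the file as well as the flag catches the case where the metadata says "completed" but the foundation file has been moved or deleted.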

### Step 2: Read Protocol Template and Shared Guidance

1. Read `waypoints/intervention_metadata.json` to get the `protocol_template` and `template_source` field values
2. **Read the protocol template file:**
   - The path is stored in `protocol_template` field (could be `assets/[name].md` OR a user-provided path)
   - Read the file at that path (focus on Sections 6-7)
   - Note: The `template_source` field indicates whether this is `"directory"` or `"user_provided"` (for logging/debugging only)
3. Read `waypoints/02_protocol_foundation.md` to understand existing context (especially study design, endpoints, and population from Sections 1-5)
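
A minimal sketch of these three reads. The name `load_step_3_inputs` and the keys of the returned dictionary are hypothetical.

```python
import json
from pathlib import Path


def load_step_3_inputs(waypoints: Path) -> dict:
    """Hypothetical helper: load the template and foundation text."""
    metadata_file = waypoints / "intervention_metadata.json"
    metadata = json.loads(metadata_file.read_text(encoding="utf-8"))

    template_file = Path(metadata["protocol_template"])
    foundation_file = waypoints / "02_protocol_foundation.md"

    return {
        "template": template_file.read_text(encoding="utf-8"),
        # Kept for logging only; it does not change how the path is read.
        "template_source": metadata.get("template_source", "unknown"),
        "foundation": foundation_file.read_text(encoding="utf-8"),
    }
```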

**Internalize:**
- Template structure for Sections 6-7
- Content depth targets from shared guidance
- Intervention-specific terminology (device vs drug)
- Dose modification table requirements (for complex drugs)
- Quality principles (comprehensive over brief, specific over generic)

### Step 3: Synthesize Intervention Details Content

Generate Sections 6-7 following template structure, adapted for this specific intervention and indication.

**Use data from:**
- Intervention metadata (intervention type, name, classification, regulatory status)
- Step 1 clinical research summary (similar trials, dosing information, safety profiles)
- Step 2 protocol foundation (study design, endpoints, schedule of activities)

**Follow guidance from:**
- Selected protocol template from Step 2 (structure, regulatory requirements)

---

## Section Generation Instructions

### Section 6: STUDY INTERVENTION (1,000 lines)

This section varies based on intervention complexity.

#### 6.1 Study Intervention(s) Administration (300 lines)

**For DEVICES** (300 lines):

**Device Identification and Regulatory Status** (30 lines):
- Device name (commercial/investigational)
- Manufacturer name and location
- FDA classification: Class I/II/III with product code
- Regulatory status:
  - **If 510(k) cleared:** K-number and clearance date
  - **If De Novo:** DEN-number and classification date
  - **If PMA approved:** P-number and approval date
  - **If investigational:** "Investigational device, IDE application [submitted/pending/approved], IDE number [if applicable]"

**If 510(k) Pathway** (40 lines):
- Predicate device(s): Name, manufacturer
- Predicate 510(k) number (K-number)
- Substantial equivalence rationale:
  - Similar intended use (explain how)
  - Similar technological characteristics (materials, design, energy source)
  - Similar performance data
- Key differences from predicate and justification that differences don't affect safety/effectiveness

**Detailed Device Description** (100 lines):
- Physical characteristics: Size, weight, dimensions, shape
- Materials: List all materials in contact with tissue/blood
- Components and their functions: Describe each major component
- Principle of operation: How the device works at a technical level
- Mechanism of action: How the device achieves its clinical effect
- Power source (if applicable): Battery type, recharging, expected life
- Software/firmware (if applicable): Version, key functions

**Intended Use** (20 lines):
- Intended use per proposed labeling
- Specific indications
- Patient population
- Anatomical location
- Clinical setting

**Instructions for Use Summary** (100 lines):

*Patient Selection per IFU* (20 lines):
- Indications from IFU
- Contraindications from IFU
- Warnings and precautions

*Pre-Procedure Requirements* (30 lines):
- Patient preparation (fasting, medications, positioning)
- Equipment setup and testing
- Sterility requirements
- Anesthesia/sedation requirements

*Procedure Steps* (50 lines):
- Step-by-step implantation/use procedure
- Anatomical landmarks
- Imaging guidance (if applicable)
- Device settings and programming
- Intraoperative testing/verification
- Expected procedure duration

*Post-Procedure Care* (30 lines):
- Immediate post-procedure monitoring
- Hospital stay duration
- Activity restrictions
- Follow-up schedule for device checks
- Patient instructions

*Device Settings/Parameters* (20 lines):
- Programmable settings (if applicable)
- Adjustment procedures
- Optimization protocol

**Device-Specific Training Requirements** (30 lines):
- Investigator training requirements
- Site staff training
- Certification requirements
- Proctoring requirements (if applicable)

---

**For DRUGS/BIOLOGICS** (300 lines):

**Drug Identification and Regulatory Status** (30 lines):
- Drug name: Generic name, trade name (if applicable)
- Manufacturer name and location
- Regulatory status:
  - **If FDA approved:** List approved indications and approval date
  - **If investigational:** "Investigational drug, IND number [if known], IND application [submitted/approved]"

**Formulation Details** (30 lines):
- Dosage form: Tablet, capsule, injection, infusion, etc.
- Strength(s): Available strengths
- Active ingredient(s): Chemical name, quantity per unit
- Excipients: List inactive ingredients
- Appearance: Physical description
- Packaging: How supplied

**Mechanism of Action** (100 lines):
- Biological target: Receptor, enzyme, pathway, cell type
- Drug-target interaction: How drug binds/interacts with target (agonist, antagonist, inhibitor, etc.)
- Downstream cellular effects: Intracellular signaling, gene expression changes, metabolic effects
- Tissue-level effects: How cellular changes manifest at tissue level
- Clinical effects: How mechanism translates to clinical benefit
- Why mechanism is relevant to disease: Connect to disease pathophysiology (from Section 3.2)
- Supporting evidence: Cite preclinical and clinical data

**Pharmacokinetics Summary** (40 lines, if known):
- Absorption: Route-specific bioavailability, Tmax (time to peak concentration), food effects
- Distribution: Volume of distribution (Vd), protein binding (%), tissue distribution
- Metabolism: Metabolizing enzymes (CYP450 isoforms), active metabolites, drug-drug interaction potential
- Excretion: Elimination half-life (t1/2), primary route of elimination (renal/hepatic), renal/hepatic impairment considerations

**Pharmacodynamics** (30 lines, if known):
- Dose-response relationship
- Time course of effect
- Target engagement biomarkers
- Duration of action

**Dosing Details** (50 lines):

*Dose Specification*:
- Dose amount: [X] mg/kg or fixed dose [Y] mg
- Dose calculation: If weight-based or BSA-based, specify the calculation method
  - Body surface area (BSA) cap: Maximum BSA for calculation (e.g., "BSA capped at 2.0 m²")
  - Rounding: Specify rounding rules (e.g., "Round to nearest 10 mg")
- Route of administration: IV, PO, SC, IM, etc.
- Frequency: QD (once daily), BID (twice daily), Q3W (every 3 weeks), etc.
- Duration: Number of cycles or total treatment duration
  - Cycle definition: Define cycle length (e.g., "One cycle = 21 days")
  - Number of cycles: Specify planned number or duration criteria
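
To sanity-check example doses before writing them into the protocol, the cap and rounding rules can be sketched as below. The 2.0 m² cap and 10 mg rounding are the example values above; the Mosteller BSA formula, round-half-up tie handling, and both function names are assumptions, so substitute whatever the protocol specifies.

```python
import math


def bsa_mosteller(height_cm: float, weight_kg: float) -> float:
    """Assumption: Mosteller formula, sqrt(height * weight / 3600), in m²."""
    return math.sqrt(height_cm * weight_kg / 3600)


def bsa_dose_mg(
    dose_per_m2: float,
    height_cm: float,
    weight_kg: float,
    bsa_cap: float = 2.0,
    round_to: int = 10,
) -> int:
    """Hypothetical helper: BSA-based dose with a cap and rounding."""
    # Apply the cap to BSA before multiplying by the per-m² dose.
    bsa = min(bsa_mosteller(height_cm, weight_kg), bsa_cap)
    raw_mg = dose_per_m2 * bsa
    # Assumption: ties round up (built-in round() sends ties to even).
    return math.floor(raw_mg / round_to + 0.5) * round_to
```

For a hypothetical 75 mg/m² dose, a 190 cm, 110 kg participant has a BSA of about 2.41 m², which is capped at 2.0 m² and gives 150 mg.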

*Administration Instructions*:
- **If IV:** Infusion preparation, infusion rate/duration, infusion pump requirements, line flushing
- **If PO:** Timing relative to meals, instructions for swallowing (with water, do not crush)
- **If SC:** Injection technique, rotation of injection sites, needle specifications
- Administration schedule: Specify days within cycle (e.g., "Days 1, 8, and 15 of each 21-day cycle")
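
A short sketch of how a cycle-day schedule maps to calendar dates, using the example of Days 1, 8, and 15 of a 21-day cycle. It assumes Cycle 1 Day 1 is the start date and ignores dose holds and visit windows; `dosing_dates` is a hypothetical name.

```python
from datetime import date, timedelta


def dosing_dates(
    start: date,
    cycles: int,
    cycle_days: int = 21,
    dose_days: tuple = (1, 8, 15),
) -> list:
    """Hypothetical helper: (cycle, day, date) for every planned dose."""
    # Assumption: no holds or visit windows shift the schedule.
    return [
        # Days are 1-indexed, so Day 1 is an offset of zero within the cycle.
        (cycle, day, start + timedelta(days=(cycle - 1) * cycle_days + day - 1))
        for cycle in range(1, cycles + 1)
        for day in dose_days
    ]
```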

*Pre-medications* (if required):
- List all required pre-medications
- For each: Drug name, dose, route, timing relative to study intervention
- Rationale: Why pre-medication needed (prevent infusion reactions, nausea, etc.)
- Examples: Antihistamines, antipyretics, antiemetics, corticosteroids

*Supportive Care Medications*:
- Medications to manage expected toxicities
- Growth factors (G-CSF, erythropoietin)
- Prophylactic medications (antiviral, antifungal, PCP prophylaxis)
- Criteria for use

---

#### 6.2 Dose Modifications (IF applicable for drugs - 300 lines)

**NOTE: Only generate this subsection if intervention requires dose modifications (complex chemotherapy, immunotherapy, targeted therapy with known toxicities). For simple interventions, devices, or fixed-dose drugs without modifications, state: "No dose modifications are planned for this study. If unacceptable toxicity occurs, study intervention will be discontinued per Section 7."**

**If dose modifications required:**

**General Principles** (40 lines):
- When to hold intervention: Typically for Grade 3-4 toxicities
- Maximum hold duration: Specify (e.g., "Hold up to 4 weeks for toxicity resolution")
- Dose reduction levels: Specify the maximum number of levels by which the dose may be reduced
- Re-escalation policy: State whether dose can be increased after reduction (typically NO)
- Permanent discontinuation criteria: Conditions requiring permanent stop

**1. Generate Dose Level Table** (20 lines):

| Dose Level | [Drug Name] Dose | % of Starting Dose |
|------------|------------------|---------------------|
| Level 0 (Starting) | [Full dose, e.g., 200 mg] | 100% |
| Level -1 | [Reduced dose, e.g., 150 mg] | 75% |
| Level -2 | [Further reduced, e.g., 100 mg] | 50% |
| Level -3 | Discontinue | 0% |
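
One way to keep the dose and percentage columns consistent is to derive the table from the starting dose. This sketch uses the 100/75/50% steps from the example table; `dose_level_table` is a hypothetical name, and it assumes the computed doses match available strengths, which should be confirmed against the formulation details.

```python
def dose_level_table(
    drug: str, starting_mg: float, percents: tuple = (100, 75, 50)
) -> str:
    """Hypothetical helper: render the dose level table as Markdown."""
    rows = [
        f"| Dose Level | {drug} Dose | % of Starting Dose |",
        "|------------|------------------|---------------------|",
    ]
    for index, pct in enumerate(percents):
        label = "Level 0 (Starting)" if index == 0 else f"Level -{index}"
        # Assumption: the computed dose is an available strength.
        dose_mg = starting_mg * pct / 100
        rows.append(f"| {label} | {dose_mg:g} mg | {pct}% |")
    # The level below the lowest active dose is discontinuation.
    rows.append(f"| Level -{len(percents)} | Discontinue | 0% |")
    return "\n".join(rows)
```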

**2. Generate Dose Modification Tables by Toxicity Category** (200 lines total):

Generate 3-5 tables (one per major toxicity category relevant to the intervention):

**Table: Hematologic Toxicity Dose Modifications** (60 lines):

| Toxicity | CTCAE Grade | Action | Hold Until | Dose Level on Restart | Discontinuation Criteria |
|----------|-------------|--------|-----------|----------------------|--------------------------|
| Neutropenia (ANC) | Grade 3 (0.5-<1.0 × 10^9/L) | Hold intervention | ANC ≥1.5 × 10^9/L | Continue same level if recovery ≤7 days;<br>Reduce 1 level if >7 days | Grade 4 neutropenia after 2 dose reductions |
| Neutropenia (ANC) | Grade 4 (<0.5 × 10^9/L) | Hold intervention | ANC ≥1.5 × 10^9/L | Reduce 1 level | Grade 4 neutropenia recurrence |
| Febrile Neutropenia | Grade 3-4 | Hold, hospitalize, broad-spectrum antibiotics | Afebrile for 48 hrs AND ANC ≥1.5 × 10^9/L | Reduce 1 level;<br>Consider G-CSF prophylaxis | Second occurrence despite G-CSF |
| Thrombocytopenia | Grade 3 (25-<50 × 10^9/L) | Hold intervention | Platelets ≥75 × 10^9/L | Continue same level if recovery ≤7 days;<br>Reduce 1 level if >7 days | Grade 4 thrombocytopenia despite 2 reductions |
| Thrombocytopenia | Grade 4 (<25 × 10^9/L) | Hold intervention | Platelets ≥75 × 10^9/L | Reduce 1 level | Second Grade 4 occurrence |
| Thrombocytopenia with bleeding | Any grade with bleeding | Hold, transfuse as needed | Platelets ≥75 × 10^9/L AND bleeding resolved | Reduce 1 level | Grade 3-4 bleeding despite management |
| Anemia | Grade 3 (Hgb <8 g/dL) | Continue intervention, transfuse PRN | N/A | Continue same level | Persistent Grade 3 anemia despite transfusions |
| Anemia | Grade 4 (life-threatening) | Hold, transfuse | Hgb ≥9 g/dL | Reduce 1 level | Recurrent Grade 4 anemia |
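
The neutropenia and thrombocytopenia rows share one rule and differ only in their thresholds, which a sketch makes explicit. The numbers come from the example table (units of 10^9/L); the names are hypothetical, and febrile neutropenia, bleeding, anemia, and the discontinuation column are not modeled.

```python
# Thresholds from the example table; the dictionary layout is hypothetical.
THRESHOLDS = {
    "anc": {"grade_4_below": 0.5, "grade_3_below": 1.0, "restart_at": 1.5},
    "platelets": {"grade_4_below": 25, "grade_3_below": 50, "restart_at": 75},
}


def must_hold(lab: str, count: float) -> bool:
    """Grade 3 or 4 counts trigger a hold."""
    return count < THRESHOLDS[lab]["grade_3_below"]


def can_restart(lab: str, count: float) -> bool:
    """A held intervention restarts once the count reaches the threshold."""
    return count >= THRESHOLDS[lab]["restart_at"]


def levels_to_reduce(lab: str, nadir: float, recovery_days: int) -> int:
    """Dose levels to drop on restart, given the lowest count observed."""
    limits = THRESHOLDS[lab]
    if nadir < limits["grade_4_below"]:
        return 1  # Grade 4: reduce regardless of recovery time
    if nadir < limits["grade_3_below"]:
        return 1 if recovery_days > 7 else 0  # Grade 3: depends on recovery
    return 0
```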

**Table: Hepatic Toxicity Dose Modifications** (40 lines):

| Toxicity | CTCAE Grade | Action | Hold Until | Dose Level on Restart | Discontinuation Criteria |
|----------|-------------|--------|-----------|----------------------|--------------------------|
| ALT/AST elevation | Grade 3 (>5-20× ULN) | Hold intervention | ALT/AST ≤2.5× ULN or baseline | Continue same level if recovery ≤14 days;<br>Reduce 1 level if >14 days | Grade 3-4 recurrence |
| ALT/AST elevation | Grade 4 (>20× ULN) | Hold intervention, monitor closely | ALT/AST ≤2.5× ULN or baseline | Reduce 1 level | Second occurrence |
| Bilirubin elevation | Grade 3 (>3-10× ULN) | Hold intervention | Bilirubin ≤1.5× ULN | Reduce 1 level | Grade 4 bilirubin |
| Bilirubin elevation | Grade 4 (>10× ULN) | Permanently discontinue | N/A | Discontinue | N/A |
| Drug-induced hepatitis | ALT/AST >3× ULN AND bilirubin >2× ULN | Permanently discontinue | N/A | Discontinue | N/A |
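
The hepatic rows can overlap, so evaluation order matters. This sketch assumes the most severe action wins and takes lab values as multiples of ULN; thresholds come from the example table, and `hepatic_action` is a hypothetical name.

```python
def hepatic_action(alt_ast_xuln: float, bilirubin_xuln: float) -> str:
    """Hypothetical helper: initial action from the hepatic example table.

    alt_ast_xuln is the higher of ALT and AST as a multiple of ULN.
    """
    # Assumption: discontinuation rows take precedence over hold rows.
    if alt_ast_xuln > 3 and bilirubin_xuln > 2:
        return "permanently discontinue"  # combined elevation
    if bilirubin_xuln > 10:
        return "permanently discontinue"  # Grade 4 bilirubin
    if alt_ast_xuln > 5 or bilirubin_xuln > 3:
        return "hold"  # Grade 3-4 ALT/AST or Grade 3 bilirubin
    return "no modification"
```

ALT at 4× ULN with bilirubin at 2.5× ULN meets neither single-test hold threshold, yet the combined row still requires discontinuation.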

**Table: Renal Toxicity Dose Modifications** (40 lines):

| Toxicity | CTCAE Grade or CrCl | Action | Hold Until | Dose Level on Restart | Discontinuation Criteria |
|----------|---------------------|--------|-----------|----------------------|--------------------------|
| Creatinine elevation | Grade 2 (Cr 1.5-3× baseline) | Continue, monitor weekly | N/A | Continue same level | Progression to Grade 3 |
| Creatinine elevation | Grade 3 (Cr >3-6× baseline) | Hold intervention | Cr ≤1.5× baseline or CrCl ≥50 mL/min | Reduce 1 level | Grade 3 recurrence |
| Creatinine elevation | Grade 4 (Cr >6× baseline or dialysis) | Permanently discontinue | N/A | Discontinue | N/A |
| CrCl-based dosing | CrCl 30-50 mL/min | Reduce 1 dose level | N/A | Continue at reduced level | CrCl <30 mL/min |
| CrCl-based dosing | CrCl <30 mL/min | Hold or discontinue | CrCl ≥30 mL/min | Reduce 1 level | Dialysis requirement |
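
The CrCl rows do not name an estimation method, so the protocol should state one. A minimal sketch, assuming the Cockcroft-Gault equation with actual body weight and serum creatinine in mg/dL; the 30 and 50 mL/min cutoffs come from the example table, and both function names are hypothetical.

```python
def crcl_cockcroft_gault(
    age_years: float, weight_kg: float, creatinine_mg_dl: float, female: bool
) -> float:
    """Assumption: Cockcroft-Gault estimate in mL/min, actual body weight."""
    crcl = (140 - age_years) * weight_kg / (72 * creatinine_mg_dl)
    return crcl * 0.85 if female else crcl


def crcl_action(crcl_ml_min: float) -> str:
    """Hypothetical helper: map CrCl to the example table's action."""
    if crcl_ml_min < 30:
        return "hold or discontinue"
    if crcl_ml_min <= 50:  # the 30-50 band is read as inclusive
        return "reduce 1 dose level"
    return "no modification"
```

For a hypothetical 70-year-old, 72 kg man with creatinine of 1.75 mg/dL, the estimate is 40 mL/min, which falls in the one-level reduction band.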

**Table: [Intervention-Specific Toxicity] Dose Modifications** (60 lines):

**For immunotherapy:**
- Immune-related pneumonitis
- Immune-related colitis/diarrhea
- Immune-related hepatitis
- Immune-related endocrinopathies (thyroid, pituitary, adrenal)
- Immune-related dermatitis
- Include management algorithms: Corticosteroid dosing (prednisone 1-2 mg/kg/day), taper schedule, resumption criteria

**For chemotherapy:**
- Peripheral neuropathy (with functional impact grading)
- Ototoxicity
- Cardiotoxicity (with LVEF thresholds)
- Mucositis/stomatitis

**For targeted therapy:**
- Rash/dermatologic toxicity
- Diarrhea
- Hypertension
- Hand-foot syndrome
- Target-specific toxicities

**Example format:**

| Toxicity | CTCAE Grade | Action | Management | Intervention Restart | Discontinuation |
|----------|-------------|--------|------------|---------------------|-----------------|
| Pneumonitis | Grade 2 | Hold intervention | Prednisone 1 mg/kg/day, taper over 4-6 weeks | Resume at reduced level after resolution to Grade ≤1 AND steroid taper complete | Grade 3-4 or Grade 2 recurrence |

**3. General Toxicity Management Guidelines** (100 lines):

**Criteria to Hold Intervention:**
- Any Grade 4 toxicity (other than specified exceptions, such as lab abnormalities without clinical sequelae)
- Grade 3 toxicity that is symptomatic or clinically significant
- Specific organ toxicities at lower grades (specify)
- Inability to manage toxicity with supportive care

**Duration of Hold:**
- Standard hold: Hold until toxicity resolves to Grade ≤1 or baseline
- Maximum hold duration: Specify (e.g., "Maximum 4 weeks")
- If toxicity does not resolve within maximum hold: Permanently discontinue

**Dose Reduction Guidelines:**
- Reduce by one dose level for specified toxicities
- Maximum number of dose reductions: Specify (typically 2-3 levels)
- No dose re-escalation once reduced
- If toxicity recurs at lowest dose level: Permanently discontinue
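
The hold and reduction rules above combine into one decision for a participant whose intervention is currently held. In this sketch the 28-day limit is the "Maximum 4 weeks" example and Level -2 is the lowest active level from the dose level table; the function and parameter names are hypothetical, and `reduce` stands in for the toxicity-specific table's verdict.

```python
def action_after_hold(
    grade: int,
    hold_days: int,
    level: int,
    reduce: bool,
    baseline_grade: int = 0,
    max_hold_days: int = 28,
    lowest_level: int = -2,
) -> tuple:
    """Hypothetical helper: return (action, dose level or None)."""
    # Assumption: the limit is breached only after the last allowed day.
    if hold_days > max_hold_days:
        return ("discontinue", None)
    # Resolved means Grade <=1 or back to baseline.
    if grade > max(1, baseline_grade):
        return ("hold", level)
    if not reduce:
        return ("resume", level)  # same level; never re-escalate
    if level <= lowest_level:
        return ("discontinue", None)  # no lower active level remains
    return ("resume", level - 1)
```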

**Permanent Discontinuation Criteria:**
- Grade 4 toxicity recurrence after dose reduction
- Inability to tolerate lowest dose level
- Specific life-threatening toxicities (list)
- Failure of toxicity to resolve within maximum hold period
- Participant or investigator decision

**Supportive Care Management by Toxicity Type:**
- Hematologic: G-CSF indications, transfusion thresholds
- Gastrointestinal: Antiemetics, antidiarrheals, nutritional support
- Immune-related (for immunotherapy): Corticosteroid protocols, additional immunosuppression
- Organ-specific: Targeted management strategies

**Re-challenge Considerations:**
- Criteria for re-challenging after toxicity resolution
- Conditions where re-challenge is contraindicated

---

#### 6.3 Preparation/Handling/Storage/Accountability (100 lines)

**Acquisition** (20 lines):
- How intervention is obtained: Sponsor provides, commercial source, pharmacy procurement
- Shipping: Temperature controlled, special handling
- Receipt verification: Pharmacy procedures

**Storage Requirements** (30 lines):
- Temperature: Specify range (e.g., "Store at 2-8°C", "Room temperature 20-25°C", "Frozen -20°C")
- Light protection: State if light-sensitive ("Store in original carton to protect from light")
- Humidity considerations
- Storage location: Pharmacy, investigational drug storage area
- Expiration dating: Shelf life, beyond-use dating after reconstitution
- Stability: Stability data supporting storage conditions

**Preparation Instructions** (40 lines):
- Reconstitution (if applicable): Diluent type and volume, mixing instructions, final concentration, stability after reconstitution
- Dilution (if applicable): Final volume, compatible diluents (e.g., 0.9% NaCl, D5W), incompatibilities
- Special handling: Cytotoxic precautions, biohazard handling, personal protective equipment (PPE)
- Preparation area: Biological safety cabinet, sterile compounding area
- Visual inspection: Appearance after preparation, rejection criteria (particulates, discoloration)
- Labeling: Required label elements

**Handling Precautions** (30 lines):
- Cytotoxic precautions (if applicable): NIOSH guidelines, closed-system transfer devices, double gloves, gown
- Biohazard considerations: Bloodborne pathogens, infectious material handling
- Spill management: Spill kit availability, cleanup procedures, reporting
- Personnel training: Training requirements for handling

**Dispensing and Accountability** (30 lines):
- Dispensing process: Pharmacy verification, double-check procedures
- Tracking: Drug accountability logs, participant ID assignment
- Documentation: Date dispensed, quantity, lot number, expiration date
- Return of unused product: Procedures for return, reconciliation
- Destruction: Procedures for expired or unused product destruction
- Audit trail: Record-keeping for regulatory inspection
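
Reconciliation reduces to comparing the logged balance with a physical count for each lot. A minimal sketch, assuming units returned by participants stay on site and are counted until destroyed; the event names and `reconcile` are hypothetical.

```python
from collections import defaultdict

# Hypothetical event names: +1 adds units on site, -1 removes them.
SIGN = {"received": 1, "returned": 1, "dispensed": -1, "destroyed": -1}


def reconcile(log: list, counted: dict) -> dict:
    """Hypothetical helper: per-lot discrepancy (counted minus expected).

    log holds (lot, event, units) entries; counted maps lot to units on site.
    """
    expected = defaultdict(int)
    for lot, event, units in log:
        expected[lot] += SIGN[event] * units

    # Cover lots seen only in the log or only in the physical count.
    lots = set(expected) | set(counted)
    gaps = {lot: counted.get(lot, 0) - expected[lot] for lot in lots}
    return {lot: gap for lot, gap in gaps.items() if gap != 0}
```

An empty result means every lot balances; any other entry needs a documented explanation.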

**Expiration and Stability** (20 lines):
- Expiration dating: Check expiration before dispensing
- Stability after preparation: Use immediately or within X hours
- Temperature excursions: Procedures if storage conditions breached

---

#### 6.4 Measures to Minimize Bias: Randomization and Blinding (50 lines)

**If Randomized:**

**Randomization Method** (20 lines):
- Randomization procedure: Computer-generated randomization schedule, permuted blocks, stratified randomization
- Allocation ratio: 1:1, 2:1, etc.
- Stratification factors (if applicable): List factors (e.g., age <65 vs ≥65, disease stage, site)
- Randomization system: Interactive Web Response System (IWRS), Interactive Voice Response System (IVRS), sealed envelopes (specify method)
- Who performs randomization: Independent statistician, central randomization service, pharmacy
- Timing: When is participant randomized? (after consent and eligibility confirmation, before first dose)
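
A minimal sketch of stratified permuted-block randomization, to show how the allocation ratio, block size, and strata interact. It assumes a fixed block size; the function name, arm labels, and seed are hypothetical, and the trial's actual schedule comes from whoever the protocol assigns to perform randomization.

```python
import random


def stratified_schedule(
    strata: list, ratio: dict, block_size: int, n_blocks: int, seed: int
) -> dict:
    """Hypothetical helper: one permuted-block sequence per stratum."""
    unit = sum(ratio.values())
    if block_size % unit != 0:
        raise ValueError("block_size must be a multiple of the ratio total")

    # Each block holds the arms in exactly the allocation ratio.
    repeats = block_size // unit
    block = [arm for arm, share in ratio.items() for _ in range(share * repeats)]

    rng = random.Random(seed)  # seeded so the schedule is reproducible
    schedule = {}
    for stratum in strata:
        sequence = []
        for _ in range(n_blocks):
            # Sampling the full block yields a random permutation of it.
            sequence.extend(rng.sample(block, len(block)))
        schedule[stratum] = sequence
    return schedule
```

With a 2:1 ratio and blocks of 6, every completed block assigns 4 participants to one arm and 2 to the other within each stratum. A fixed block size makes late assignments in a block easier to guess when treatment is unblinded, so the block size is usually kept from site staff.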

**Randomization Code Security** (10 lines):
- Code storage: Sealed, stored securely
- Access restrictions: Only authorized unblinded personnel

**If Blinded:**

**Blinding Methods** (30 lines):
- Who is blinded: Participants, investigators, outcome assessors, data analysts
- How blinding achieved: Matching placebo (identical appearance), identical packaging, masked labeling
- Labeling: Blinded labels with study ID and randomization number
- Administration: Identical administration procedures for all arms
- Blinding maintenance: Procedures to maintain blinding throughout study

**Unblinding Procedures** (20 lines):
- Emergency unblinding: When permitted (medical emergency requiring knowledge of treatment), how to unblind (24/7 phone line, break-the-seal envelope), documentation required
- Planned unblinding: When does unblinding occur (after database lock, after primary analysis)
- Impact of unblinding: Participant continues or discontinues after emergency unblinding (specify)

**If Open-Label:**

**Justification** (20 lines):
- Why open-label design: Objective endpoint not susceptible to bias, blinding not feasible (e.g., device vs medical therapy), regulatory precedent for indication
- Bias mitigation: Blinded outcome assessment, blinded data analysis

---

#### 6.5 Study Intervention Compliance (30 lines)

**Compliance Monitoring Methods:**
- **For oral medications:** Pill counts (count returned pills), participant diary (daily log), pharmacy dispensing records
- **For IV/injectable:** Direct observation (administered in clinic), infusion logs
- **For devices:** Device interrogation (if applicable), device diary, follow-up assessments
- Pharmacy records review
- IWRS tracking

**Compliance Calculation** (if applicable):
- Formula: (Actual doses taken / Expected doses) × 100%
- For continuous dosing: Compliance = (Days with medication taken / Total days in period) × 100%

**Acceptable Compliance Threshold:**
- Typically ≥80% compliance expected
- Per-protocol population: Participants with ≥80% compliance
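
The formula and threshold can be sketched together for an oral medication. The pill-count step assumes one pill per dose and that every unreturned pill was taken; the function names are hypothetical.

```python
def compliance_pct(actual: int, expected: int) -> float:
    """(Actual / expected) x 100; works for doses or for days."""
    if expected <= 0:
        raise ValueError("expected must be positive")
    return 100 * actual / expected


def pill_count_compliance(dispensed: int, returned: int, expected: int) -> float:
    """Assumption: one pill per dose, and unreturned pills were taken."""
    return compliance_pct(dispensed - returned, expected)


def meets_threshold(pct: float, threshold: float = 80.0) -> bool:
    """The threshold is inclusive (>=80%)."""
    return pct >= threshold
```

For example, 60 pills dispensed, 12 returned, and 56 expected gives 48/56, or about 85.7%, which meets the threshold.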

**Documentation of Compliance:**
- Record compliance at each visit
- Document reasons for non-compliance
- Review compliance with participant at visits

**Procedures for Non-Compliance:**
- Investigator discusses with participant
- Assess barriers to compliance
- Provide education and support
- If persistent non-compliance: Consider study discontinuation per Section 7

---

#### 6.6 Concomitant Therapy (50 lines)

**Allowed Medications** (20 lines):
- Permitted concomitant medications: Standard of care for underlying disease, supportive care, medications for comorbidities
- Required medications: Specify if any medications must be continued (e.g., "Participants must continue standard of care [specific therapy]")
- Rescue medications: Permitted rescue therapies for breakthrough symptoms
- Over-the-counter medications: Generally permitted unless contraindicated
- Vitamins and supplements: Generally permitted (document)

**Prohibited Medications** (20 lines):
- Specific drugs or drug classes not allowed during study
- Examples:
  - Other investigational agents
  - Chemotherapy (unless specified as combination)
  - Immunosuppressive agents (specify exceptions for immune-related AE management)
  - Strong CYP450 inhibitors/inducers (if drug-drug interactions expected)
  - [List specific drugs relevant to this intervention]
- Washout requirements: If previously taken, specify washout period before enrollment

**Required Standard of Care** (10 lines):
- Medications that must be continued: Specify standard of care that cannot be withheld for ethical reasons
- Background therapy: If study intervention is added to standard of care

**Documentation:**
- All concomitant medications documented at each visit: Drug name, dose, route, frequency, indication, start date, stop date
- Medication changes documented in real-time
- Concomitant medications recorded in eCRF

**Review and Management:**
- Investigator reviews medications at each visit
- Assess for drug-drug interactions
- Assess for prohibited medications
- Document compliance with concomitant therapy restrictions

---

### Section 7: STUDY INTERVENTION DISCONTINUATION AND PARTICIPANT DISCONTINUATION/WITHDRAWAL (80 lines)

Generate three subsections:

#### 7.1 Discontinuation of Study Intervention (30 lines)

Participant stops receiving study intervention but continues in study follow-up.

**Criteria for Discontinuing Intervention:**
- Disease progression: Per protocol-defined criteria (reference Section 9 for assessment)
- Unacceptable toxicity: Toxicity meeting permanent discontinuation criteria (reference Section 7.2 or list specific toxicities)
- Intercurrent illness: Illness or condition preventing safe continuation of intervention
- Investigator decision: Safety concern identified by investigator
- Participant decision: Participant withdraws consent for intervention but agrees to continued follow-up
- Protocol deviation: Major deviation requiring intervention discontinuation
- Pregnancy: Pregnancy detected during study (reference Section 9.3.9)
- Non-compliance: Persistent non-compliance with study intervention (reference Section 7.5)
- Death: Participant dies
- Sponsor decision: Study termination or intervention deemed unsafe

**Procedures After Intervention Discontinuation:**
- Continue study follow-up: Participants continue scheduled visits per Schedule of Activities (Section 2.3)
- Safety follow-up: Continue AE monitoring for 30 days after last dose (or longer for devices/long-acting agents)
- Efficacy assessments: Continue primary and secondary endpoint assessments per protocol
- Survival follow-up: If survival is an endpoint, continue survival status collection
- End-of-treatment visit: Complete end-of-treatment assessments per SoA
- Document reason: Clearly document reason for intervention discontinuation in eCRF

---

#### 7.2 Participant Discontinuation/Withdrawal from the Study (30 lines)

Participant withdraws completely from study (no further participation).

**Criteria for Study Withdrawal:**
- Participant withdraws consent: Participant withdraws consent for all study procedures (no further data collection)
- Lost to follow-up: Unable to contact participant despite documented attempts (see Section 7.3)
- Investigator decision: Safety concern requiring immediate study discontinuation
- Sponsor decision: Entire study terminated
- Death: Participant dies (continue to collect date and cause of death)

**Procedures for Withdrawn Participants:**
- Document reason for withdrawal: Record specific reason in eCRF
- Perform safety assessments if possible: Encourage participant to complete safety follow-up visit
- Collect data up to withdrawal: All data collected prior to withdrawal will be included in analyses
- No replacement: Withdrawn participants are not replaced unless protocol specifies otherwise
- Intent-to-treat analysis: Withdrawn participants included in ITT population

**Withdrawal of Consent:**
- Partial withdrawal: Participant may withdraw from intervention but continue follow-up visits
- Complete withdrawal: No further data collection after withdrawal
- Use of previously collected data: Clarify whether previously collected data may be used (per informed consent)

**Death:**
- Document date and cause: Obtain death certificate or medical records if possible
- Report as SAE: All deaths reported as serious adverse events (Section 9.3.6)
- Continue survival follow-up for other participants

---

#### 7.3 Lost to Follow-Up (20 lines)

**Definition:**
- Lost to follow-up (LTFU): Participant who fails to return for scheduled study visits and cannot be contacted despite documented attempts

**Differentiation:**
- LTFU ≠ Withdrawal: LTFU is passive (cannot contact); withdrawal is active (participant declines)
- Participant is not considered LTFU until all contact attempts exhausted

**Contact Attempt Procedures:**
- Minimum contact attempts: At least 3 documented attempts via different methods
- Contact methods: Phone calls (multiple times, different times of day), certified mail, email (if permitted by IRB), text message (if permitted), contact of emergency contact person (per consent), query site staff/coordinators, check medical records for recent visits
- Documentation: Document each contact attempt (date, time, method, outcome) in study records
- Timing: Attempts made over at least 2-4 weeks
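
The minimums above can be sketched as a check on the contact log. The 3 attempts and 14 days (the low end of 2-4 weeks) come from this list; reading "different methods" as at least two distinct methods is an assumption, and `ltfu_minimums_met` is a hypothetical name.

```python
from datetime import date


def ltfu_minimums_met(
    attempts: list,
    min_attempts: int = 3,
    min_methods: int = 2,  # assumption: at least two distinct methods
    min_span_days: int = 14,
) -> bool:
    """Hypothetical helper: attempts holds (date, method, reached) entries."""
    if any(reached for _, _, reached in attempts):
        return False  # a participant who was reached is not LTFU
    if len(attempts) < min_attempts:
        return False
    methods = {method for _, method, _ in attempts}
    dates = [when for when, _, _ in attempts]
    span_days = (max(dates) - min(dates)).days
    return len(methods) >= min_methods and span_days >= min_span_days


# Hypothetical log: three failed attempts over 15 days.
contact_log = [
    (date(2025, 3, 3), "phone", False),
    (date(2025, 3, 10), "email", False),
    (date(2025, 3, 18), "certified mail", False),
]
```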

**Reporting:**
- Report to sponsor: Notify sponsor of LTFU
- Report to IRB: Per IRB requirements

**Analysis:**
- ITT population: LTFU participants included in ITT analysis
- Last observation: Use data up to last contact
- Missing data: Handle per statistical analysis plan (Section 10.4.10)

**Do Not:**
- Do not consider participant withdrawn without documented contact attempts
- Do not replace LTFU participants (unless protocol specifies)

---

### Step 4: Create Intervention Details File

**IMPORTANT:** Create a NEW file, `waypoints/03_protocol_intervention.md`, containing only Sections 6-7. Do not append to the Step 2 foundation file.

**Procedure:**
1. Generate Section 6 content
2. Generate Section 7 content
3. Write both sections to new file `waypoints/03_protocol_intervention.md`
4. Confirm file creation successful
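
The write-and-confirm steps can be sketched as follows. The name `write_intervention_file` is hypothetical, and refusing to overwrite by default is an assumption meant to match the "Regenerate Step 3" prompt under Error Handling.

```python
from pathlib import Path


def write_intervention_file(
    waypoints: Path, section_6: str, section_7: str, overwrite: bool = False
) -> int:
    """Hypothetical helper: write Sections 6-7 and return the line count."""
    target = waypoints / "03_protocol_intervention.md"
    content = f"{section_6.rstrip()}\n\n{section_7.rstrip()}\n"

    # Assumption: mode "x" guards an existing file unless regenerating.
    with target.open("w" if overwrite else "x", encoding="utf-8") as handle:
        handle.write(content)

    # Read the file back to confirm it exists and to report its length.
    return len(target.read_text(encoding="utf-8").splitlines())
```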

### Step 5: Update Protocol Metadata

Update `waypoints/02_protocol_metadata.json`:
- Set `step_3_status` to "completed"
- Add sections 7 and 8 to `sections_completed` array
- Update `protocol_status` to "intervention_complete"
- Update notes

**Example:**
```json
{
  "intervention_id": "[from metadata]",
  "intervention_name": "[from metadata]",
  "protocol_version": "1.0 Draft",
  "protocol_date": "[current date]",
  "study_design": "[from Phase 1]",
  "enrollment_target": "[from Phase 1]",
  "primary_endpoint": "[from Section 4]",
  "duration_months": "[from Phase 1 or generated]",
  "regulatory_pathway": "[IDE or IND]",
  "protocol_status": "intervention_complete",
  "step_2_status": "completed",
  "step_3_status": "completed",
  "step_4_status": "pending",
  "sections_completed": [1, 2, 3, 4, 5, 6, 7, 8],
  "sections_pending": [9, 10, 11, 12],
  "notes": [
    "DRAFT for planning purposes",
    "Protocol foundation and intervention details (Sections 1-8) completed",
    "Continue to Step 4 for assessments, statistics, and operations",
    "Requires biostatistician review",
    "Requires IRB approval",
    "Requires FDA feedback",
    "Sponsor TBD items require completion"
  ]
}
```
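
A minimal sketch of the update as a read-modify-write, so fields set by Step 2 are preserved. The field names come from the example; `mark_step_3_complete` is a hypothetical name, `sections` defaults to 7 and 8 (the sections this step adds to `sections_completed`), and the free-text `notes` are left to the caller.

```python
import json
from pathlib import Path


def mark_step_3_complete(path: Path, sections: tuple = (7, 8)) -> dict:
    """Hypothetical helper: update status fields and section lists."""
    metadata = json.loads(path.read_text(encoding="utf-8"))

    # A set union keeps the list free of duplicates when Step 3 is rerun.
    done = set(metadata.get("sections_completed", [])) | set(sections)
    metadata["sections_completed"] = sorted(done)
    metadata["sections_pending"] = [
        number for number in metadata.get("sections_pending", [])
        if number not in done
    ]
    metadata["step_3_status"] = "completed"
    metadata["protocol_status"] = "intervention_complete"

    path.write_text(json.dumps(metadata, indent=2) + "\n", encoding="utf-8")
    return metadata
```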

### Step 6: Display Summary

Display concise summary with:
- Intervention name, protocol version, date
- Step 3 completion status
- Sections completed: 7-8 (Study Intervention, Discontinuation)
- Protocol file updated with size
- DRAFT disclaimer
- Next steps: Review intervention details, continue to Phase 4 for assessments and statistics (Sections 9-12)

**Example output:**
```
✅ Step 3: Intervention Details - COMPLETED

Intervention: [Name]
Protocol: Version 1.0 Draft (2025-12-03)

Sections Completed (7-8):
  ✓ Section 7: Study Intervention
    - Administration procedures and dosing
    - Dose modifications [if applicable]
    - Preparation, handling, storage
    - Randomization and blinding
    - Compliance monitoring
    - Concomitant therapy
  ✓ Section 7: Study Intervention Discontinuation and Participant Discontinuation/Withdrawal

Files Updated:
  • waypoints/03_protocol_intervention.md (appended ~[size]KB, now [total lines] lines)
  • waypoints/02_protocol_metadata.json

Protocol Status: Sections 1-8 complete (Foundation + Intervention)

```

## Output Files

**Created:**
- `waypoints/03_protocol_intervention.md` (Sections 6-7 only, ~1,200 lines)

**Updated:**
- `waypoints/02_protocol_metadata.json` (step 3 marked complete)

**NOT updated yet:**
- `waypoints/intervention_metadata.json` (will be updated after Step 4 completes)
- `waypoints/02_protocol_draft.md` (will be created by Step 4 concatenation)

## Error Handling

**If Step 2 not completed:**
```
Error: Step 2 must be completed first.
Current status: step_2_status = [status]

Please complete Step 2 to generate protocol foundation (Sections 1-6) before proceeding to Phase 3.
```

**If protocol foundation file missing:**
```
Error: Protocol foundation file not found.
Expected: waypoints/02_protocol_foundation.md

Please run Step 2 first to create the protocol foundation.
```

**If user declines intervention details:**
```
Intervention details skipped at user request.
Step 3 not completed.
User can return to this phase later if needed.
```

**If Step 3 already completed:**
```
Warning: Phase 3 appears to be already completed.
Metadata shows: step_3_status = "completed"

Would you like to:
  1. Skip Step 3 and continue to Phase 4
  2. Regenerate Step 3 (will overwrite Sections 6-7)
  3. Exit
```

## Quality Checks

Before finalizing, verify:
- [ ] Section 6 generated with all required subsections (6.1-6.6)
- [ ] Intervention-specific content (device vs drug terminology used correctly)
- [ ] Dose modifications section appropriate for intervention type
- [ ] Section 7 includes all three subsections (7.1-7.3)
- [ ] Content appended successfully to existing protocol draft
- [ ] Protocol metadata updated correctly
- [ ] Intervention details length: ~1,200 lines (appropriate for complexity)
- [ ] Total protocol now contains Sections 1-7
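
The subsection checks (6.1-6.6 and 7.1-7.3) can be partly automated. This sketch assumes each subsection has a Markdown heading that starts with its number followed by a space, which may differ for a user-provided template; `missing_subsections` is a hypothetical name.

```python
import re

REQUIRED = [f"6.{n}" for n in range(1, 7)] + [f"7.{n}" for n in range(1, 4)]


def missing_subsections(markdown: str) -> list:
    """Hypothetical helper: required subsection numbers with no heading."""
    missing = []
    for number in REQUIRED:
        # Assumption: headings look like "### 6.1 Title".
        pattern = rf"^#+\s*{re.escape(number)}\s"
        if not re.search(pattern, markdown, flags=re.MULTILINE):
            missing.append(number)
    return missing
```

This confirms structure only; terminology and the fit of the dose modification content still need review.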

## Notes

- This subskill generates approximately 1,200 lines of protocol content
- Output stays within token limits by focusing on Sections 6-7 only
- Step 4 will complete the protocol by adding assessments, statistics, and operational content
