# Step 4: Clinical Protocol Operations and Statistics

## Purpose

This subskill generates the operational, assessment, and statistical sections (8-11) of a clinical study protocol. It adds efficacy and safety assessments, adverse event reporting, statistical analysis plan with sample size calculation, regulatory/operational considerations, and references to complete the protocol.

## Prerequisites

**Required Files:**
- `waypoints/intervention_metadata.json` (must contain `protocol_template` field from Step 2)
- `waypoints/01_clinical_research_summary.json`
- `waypoints/02_protocol_foundation.md` (sections 1-5 from Step 2)
- `waypoints/03_protocol_intervention.md` (sections 6-7 from Step 3)
- `waypoints/02_protocol_metadata.json` (must show step_3_status: "completed")
- `scripts/sample_size_calculator.py` (for sample size calculation)

## What This Subskill Does

1. Verifies Step 3 completion
2. **Performs sample size calculation** (asks user for parameters, runs calculator script)
3. Reads protocol template (from metadata) and shared guidance
4. Synthesizes operational and statistical content for Sections 8-11
5. Creates new file `waypoints/04_protocol_operations.md` with Sections 8-11
6. **Concatenates all protocol sections** into `waypoints/02_protocol_draft.md`
7. Updates protocol and intervention metadata

## Execution Flow

### Step 1: Verify Step 3 Completion

Read `waypoints/02_protocol_metadata.json` and verify:
- `step_3_status` is "completed"
- `waypoints/02_protocol_foundation.md` exists (Sections 1-5)
- `waypoints/03_protocol_intervention.md` exists (Sections 6-7)

**If Step 3 not completed:**
```
Error: Step 3 must be completed before Phase 4.
Phase 3 status: [current status]

Please complete Step 3 first to generate intervention details (Sections 6-7).
```
Exit.

**If Step 3 completed:** Proceed to Step 2 (Calculate Sample Size).
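
The three checks above can be sketched as one function that reports every unmet prerequisite at once. File names come from this document; the helper name `check_step3_complete` is hypothetical.

```python
import json
from pathlib import Path


def check_step3_complete(waypoints: Path) -> list:
    """Hypothetical helper: return problems found; an empty list means proceed."""
    problems = []
    metadata_path = waypoints / "02_protocol_metadata.json"
    if not metadata_path.is_file():
        problems.append(f"missing file: {metadata_path.name}")
    else:
        metadata = json.loads(metadata_path.read_text(encoding="utf-8"))
        status = metadata.get("step_3_status")
        if status != "completed":
            problems.append(f"step_3_status is {status!r}, expected 'completed'")
    # Sections 1-5 and Sections 6-7 must already have been written.
    for name in ("02_protocol_foundation.md", "03_protocol_intervention.md"):
        if not (waypoints / name).is_file():
            problems.append(f"missing file: {name}")
    return problems
```

Call it as `check_step3_complete(Path("waypoints"))` and exit with the error message if the returned list is non-empty.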

### Step 2: Calculate Sample Size

**BEFORE generating Section 9, perform sample size calculation.**

#### 2.1 Extract Endpoint Information

Read from `waypoints/02_protocol_draft.md` Section 3 (Objectives and Endpoints):
- Primary endpoint description
- Classify endpoint type:
  - Continuous: Mean change, score change (e.g., "Mean change from baseline in systolic blood pressure")
  - Binary: Proportion, success rate, response rate (e.g., "Proportion of participants achieving treatment success")
  - Time-to-event: Survival, time to progression (Note: Not commonly used for primary endpoint in Phase 2/3, but possible)

#### 2.2 Determine Study Design

From Section 4 (Study Design):
- RCT (randomized controlled trial) vs Single-arm
- Superiority vs Non-inferiority

#### 2.3 Prompt User for Statistical Parameters

**For CONTINUOUS endpoints:**

Ask user conversationally:
```
📊 Sample Size Calculation - Continuous Endpoint

Primary Endpoint: [From Section 3, e.g., "Mean reduction in systolic blood pressure at 6 months"]

To calculate sample size, I need the following information from you:

1. Expected effect size (mean difference between groups):
   Based on similar trials from Phase 1: [e.g., "5 mmHg reduction expected"]

   Please confirm or provide your expected effect size (as a number): ___

2. Expected standard deviation:
   Based on similar trials from Phase 1: [e.g., "Standard deviation typically 15 mmHg"]

   Please confirm or provide expected standard deviation: ___

3. Study design (default: superiority):
   - Superiority (showing intervention is better than control)
   - Non-inferiority (showing intervention is not worse than control)

   Your choice (superiority/noninferiority, default: superiority): ___

Optional parameters (press Enter to use defaults):
- Alpha (Type I error rate): 0.05 (5%)
- Power: 0.80 (80%)
- Expected dropout rate: 0.15 (15%)

Would you like to customize these optional parameters? (Yes/No, default: No)
```

If user wants to customize optional parameters, ask for each.

**For BINARY endpoints:**

Ask user conversationally:
```
📊 Sample Size Calculation - Binary Endpoint

Primary Endpoint: [From Section 3, e.g., "Treatment success rate at 6 months"]

To calculate sample size, I need the following information from you:

1. Expected proportion in CONTROL group:
   Based on similar trials from Phase 1: [e.g., "60% success rate in control"]

   Please provide control group proportion (0 to 1, e.g., 0.60 for 60%): ___

2. Expected proportion in TREATMENT group:
   Based on similar trials from Phase 1: [e.g., "75% success rate in treatment"]

   Please provide treatment group proportion (0 to 1, e.g., 0.75 for 75%): ___

3. Study design (default: superiority):
   - Superiority (showing intervention is better than control)
   - Non-inferiority (showing intervention is not worse than control)

   Your choice (superiority/noninferiority, default: superiority): ___

Optional parameters (press Enter to use defaults):
- Alpha (Type I error rate): 0.05 (5%)
- Power: 0.80 (80%)
- Expected dropout rate: 0.15 (15%)

Would you like to customize these optional parameters? (Yes/No, default: No)
```

**For TIME-TO-EVENT endpoints (if applicable):**

Note: The sample size calculator may not support time-to-event endpoints. If the primary endpoint is time-to-event, base the enrollment target on similar trials from Step 1 research and add the disclaimer given in 2.5.

#### 2.4 Run Sample Size Calculator Script

**BEFORE running the calculator, display this message to the user:**

```
🔬 Calculating Sample Size

Running statistical power calculation with your parameters...

This will:
• Calculate the required sample size per arm
• Adjust for expected dropout rate
• Generate detailed assumptions for the statistical section
• Save results to waypoints/02_sample_size_calculation.json

Please wait while the calculation completes.
```

**For continuous endpoints:**

```bash
python scripts/sample_size_calculator.py \
  --type continuous \
  --effect-size [user provided value] \
  --std-dev [user provided value] \
  --alpha [user provided or 0.05] \
  --power [user provided or 0.80] \
  --dropout [user provided or 0.15] \
  --design [superiority or noninferiority] \
  --output waypoints/02_sample_size_calculation.json
```

**For binary endpoints:**

```bash
python scripts/sample_size_calculator.py \
  --type binary \
  --p1 [control proportion] \
  --p2 [treatment proportion] \
  --alpha [user provided or 0.05] \
  --power [user provided or 0.80] \
  --dropout [user provided or 0.15] \
  --design [superiority or noninferiority] \
  --output waypoints/02_sample_size_calculation.json
```
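
User-supplied values can be validated before they reach the script. A minimal sketch that assembles either command above as an argument list: the flags and defaults are those shown in this document, while the helper name `build_calculator_command` and the range checks are assumptions, not part of the script.

```python
def build_calculator_command(endpoint_type, design="superiority", alpha=0.05,
                             power=0.80, dropout=0.15, **params):
    """Hypothetical helper: validate inputs and return the calculator argv."""
    required = {"continuous": ("effect_size", "std_dev"), "binary": ("p1", "p2")}
    if endpoint_type not in required:
        raise ValueError(f"unsupported endpoint type: {endpoint_type}")
    if design not in ("superiority", "noninferiority"):
        raise ValueError(f"unsupported design: {design}")
    # Assumed range checks; the script may apply its own validation.
    if not (0 < alpha < 1 and 0 < power < 1 and 0 <= dropout < 1):
        raise ValueError("alpha, power, and dropout must be proportions")
    missing = [name for name in required[endpoint_type] if name not in params]
    if missing:
        raise ValueError(f"missing parameters: {missing}")
    if endpoint_type == "binary" and not all(0 < params[p] < 1 for p in ("p1", "p2")):
        raise ValueError("p1 and p2 must be between 0 and 1 (0.60, not 60)")
    if endpoint_type == "continuous" and params["std_dev"] <= 0:
        raise ValueError("std_dev must be positive")

    cmd = ["python", "scripts/sample_size_calculator.py", "--type", endpoint_type]
    for name in required[endpoint_type]:
        # effect_size becomes --effect-size, std_dev becomes --std-dev.
        cmd += ["--" + name.replace("_", "-"), str(params[name])]
    cmd += ["--alpha", str(alpha), "--power", str(power), "--dropout", str(dropout),
            "--design", design,
            "--output", "waypoints/02_sample_size_calculation.json"]
    return cmd
```

Passing the list to `subprocess.run(cmd, check=True)` avoids shell quoting issues and raises an exception on a non-zero exit code.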

**AFTER running the calculator successfully, display this message to the user:**

```
✅ Sample Size Calculation Complete

Results:
• Sample Size Per Arm: [n_per_arm from calculation]
• Total Sample Size (Unadjusted): [n_total from calculation]
• Adjusted for Dropout ([dropout]%): [adjusted_n_total from calculation]
• Final Enrollment Target: [adjusted_n_total] participants

These results will be incorporated into Section 9.2 (Sample Size Determination) of the protocol.
```

#### 2.5 Read Calculation Results

If script succeeds:
- Read `waypoints/02_sample_size_calculation.json`
- Extract:
  - Endpoint type
  - Sample size per arm (n_per_arm)
  - Total sample size (n_total)
  - All input assumptions (effect_size, std_dev or p1/p2, alpha, power, dropout)
  - Sample size adjusted for dropout (adjusted_n_total)

If script fails:
- Use pattern-based approach: Look at similar trials from Step 1 research, use their enrollment numbers
- Add prominent disclaimer: "Sample size calculation could not be performed. Enrollment target based on similar trials: [NCT numbers]. Requires biostatistician review and validation."
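
The success and failure branches can be sketched as follows. The disclaimer text comes from this document; `load_sample_size` and `script_ok` are hypothetical names.

```python
import json
from pathlib import Path

DISCLAIMER = (
    "Sample size calculation could not be performed. Enrollment target based on "
    "similar trials: {ncts}. Requires biostatistician review and validation."
)


def load_sample_size(path: Path, script_ok: bool, similar_ncts: list) -> dict:
    """Hypothetical helper: return calculator results or the fallback disclaimer."""
    if script_ok:
        try:
            data = json.loads(path.read_text(encoding="utf-8"))
            return {"results": data, "disclaimer": None}
        except (OSError, ValueError):
            pass  # Missing or malformed output is treated as a script failure.
    return {"results": None,
            "disclaimer": DISCLAIMER.format(ncts=", ".join(similar_ncts))}
```

Checking `script_ok` first prevents a stale JSON file from an earlier run being mistaken for a fresh result.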

### Step 3: Read Protocol Template and Shared Guidance

1. Read `waypoints/intervention_metadata.json` to get the `protocol_template` and `template_source` field values
2. **Read the protocol template file:**
   - The path is stored in `protocol_template` field (could be `assets/[name].md` OR a user-provided path)
   - Read the file at that path (focus on Sections 8-11)
   - Note: The `template_source` field indicates whether this is `"directory"` or `"user_provided"` (for logging/debugging only)
3. Read `waypoints/02_protocol_foundation.md` and `waypoints/03_protocol_intervention.md` to understand existing context (especially study design, endpoints, population, and Schedule of Activities)

**Internalize:**
- Template structure for Sections 8-11
- Content depth targets from shared guidance
- Sample size calculation results (from Step 2)
- Quality principles (comprehensive over brief, specific over generic)

### Step 4: Synthesize Operations and Statistics Content

Generate Sections 8-11 following template structure, adapted for this specific intervention and indication.

**Use data from:**
- Sample size calculation results (`waypoints/02_sample_size_calculation.json`)
- Intervention metadata
- Phase 1 clinical research summary
- Existing protocol draft (Sections 1-8)

**Follow guidance from:**
- Protocol template read in Step 3 of this execution flow (structure, regulatory requirements)

---

## Section Generation Instructions

### Section 8: STUDY ASSESSMENTS AND PROCEDURES (800 lines)

#### 8.1 Efficacy Assessments (100 lines)

**Primary Endpoint Measurement** (40 lines):
- Endpoint name: [From Section 3]
- Detailed description of measurement procedure
- Instrument or scale used: Include name, range, clinically meaningful difference
  - If validated scale: Cite validation reference, describe domains
  - If clinical measurement: Describe procedure in detail
- Timing of assessments: Reference Schedule of Activities (Section 2.3)
- Who performs assessment: Trained investigator, blinded assessor, central reader, participant self-report
- Standardization procedures: Training requirements, quality control procedures, calibration (for devices)
- Data collection: Source documents, eCRF entry

**Secondary Endpoint Measurements** (60 lines):

For EACH secondary endpoint (2-5 endpoints):
- Endpoint name: [From Section 3]
- Measurement procedure: Similar detail as primary
- Validated instrument specification: Name, version, scoring
- Timing: Per SoA
- Assessor: Who performs
- Quality control

**Common validated instruments** (examples - use appropriate for indication):
- Quality of life: EQ-5D-5L, EORTC QLQ-C30, SF-36
- Symptom scales: Disease-specific scales
- Functional assessments: Karnofsky, ECOG, Barthel Index
- Cognitive assessments: MMSE, MoCA
- Imaging criteria: RECIST v1.1 for solid tumors, Lugano for lymphoma

#### 8.2 Safety and Other Assessments (200 lines)

**Laboratory Tests** (60 lines):
- Timing: Reference Schedule of Activities
- Hematology specifications:
  - Complete blood count (CBC) with differential
  - Parameters: WBC, RBC, hemoglobin, hematocrit, platelets, ANC, lymphocytes, monocytes, eosinophils, basophils
  - Method: Automated hematology analyzer
  - Fasting: Not required
- Chemistry panel specifications:
  - Comprehensive metabolic panel
  - Parameters: Sodium, potassium, chloride, CO2, glucose, BUN, creatinine, calcium, albumin, total protein, alkaline phosphatase, ALT, AST, total bilirubin
  - Additional: Creatinine clearance (calculated by Cockcroft-Gault equation)
  - Fasting: Specify if required for glucose
- Coagulation (if relevant): PT/INR, aPTT
- Urinalysis (if relevant): Dipstick or microscopic
- Disease-specific labs: Thyroid function, cardiac biomarkers, tumor markers, etc.
- Sample handling: Collection, processing, storage, shipping to central lab
- Reference ranges: Local lab normal ranges
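
The creatinine clearance entry relies on the Cockcroft-Gault equation, so the protocol should state its units. A minimal sketch, assuming serum creatinine in mg/dL and actual body weight in kg (some protocols specify ideal or adjusted weight instead); the function name and example values are hypothetical.

```python
def cockcroft_gault(age_years: float, weight_kg: float,
                    serum_creatinine_mg_dl: float, female: bool) -> float:
    """Estimated creatinine clearance in mL/min (Cockcroft-Gault)."""
    # Assumption: actual body weight; the protocol should name the weight used.
    crcl = (140 - age_years) * weight_kg / (72 * serum_creatinine_mg_dl)
    # The equation applies a 0.85 multiplier for female participants.
    return crcl * 0.85 if female else crcl


# Hypothetical participant: 60 years, 72 kg, creatinine 1.0 mg/dL.
print(round(cockcroft_gault(60, 72, 1.0, female=False), 1))  # 80.0
print(round(cockcroft_gault(60, 72, 1.0, female=True), 1))   # 68.0
```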

**Imaging** (40 lines):
- Modality: CT, MRI, PET, X-ray, ultrasound
- Anatomical coverage: Chest/abdomen/pelvis, brain, etc.
- Protocol specifications: Contrast vs non-contrast, slice thickness, image acquisition parameters
- Timing: Per Schedule of Activities
- Quality control: Central imaging review (if applicable)
- Assessment criteria: RECIST v1.1, modified RECIST, WHO criteria
- Image storage: PACS, DICOM format

**Physical Examinations** (30 lines):
- Complete physical examination: Baseline and final visit - all body systems
- Directed physical examination: Interim visits - focus on intervention-related findings
- Components: General appearance, vital signs, HEENT, cardiovascular, pulmonary, abdominal, neurological, musculoskeletal, skin
- Disease-specific exams: Tumor measurements, neurological exam, etc.

**Vital Signs** (20 lines):
- Parameters: Blood pressure, heart rate, respiratory rate, temperature, oxygen saturation
- Measurement procedures: Position (seated, supine), rest period before measurement, equipment specifications
- Timing: Per SoA
- Clinically significant changes: Define thresholds requiring action

**Electrocardiogram (ECG)** (if required) (30 lines):
- Type: 12-lead ECG
- Timing: Per SoA
- Interpretation: Investigator interpretation, central reading (if applicable)
- QTc calculation: Specify formula (Fridericia, Bazett)
- QTc prolongation criteria: Define threshold for concern (e.g., QTc >480 ms or increase >60 ms from baseline)
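
The choice of formula matters because the two corrections diverge away from 60 bpm. A sketch of both, using the example thresholds above as defaults; function names and ECG values are hypothetical.

```python
def qtc_ms(qt_ms: float, heart_rate_bpm: float, formula: str = "fridericia") -> float:
    """Heart-rate-corrected QT interval in ms."""
    rr_seconds = 60 / heart_rate_bpm
    # Fridericia divides by the cube root of RR, Bazett by the square root.
    exponent = {"fridericia": 1 / 3, "bazett": 1 / 2}[formula]
    return qt_ms / rr_seconds ** exponent


def qtc_flagged(qtc: float, baseline_qtc: float,
                absolute_ms: float = 480, increase_ms: float = 60) -> bool:
    """True if either example threshold is exceeded (assumed defaults)."""
    return qtc > absolute_ms or (qtc - baseline_qtc) > increase_ms


# Hypothetical ECG: QT 360 ms at 90 bpm.
print(round(qtc_ms(360, 90, "fridericia")))  # 412
print(round(qtc_ms(360, 90, "bazett")))      # 441
```

Bazett over-corrects at faster heart rates, so the same formula should be used at baseline and on treatment.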

**Cardiac Assessments** (if required) (30 lines):
- Echocardiogram or MUGA scan
- Left ventricular ejection fraction (LVEF)
- Timing: Per SoA
- LVEF decline criteria: Define threshold for dose modification or discontinuation

**Disease-Specific Assessments** (30 lines):
- Tumor measurements: Bidimensional or RECIST
- Symptom scores: Disease-specific validated scales
- Functional assessments: ADL, IADL
- Other disease-specific measures

**Quality Control for All Assessments** (20 lines):
- Training of assessors: Required training, certification
- Standard operating procedures: SOPs for each assessment
- Calibration: Equipment calibration schedules
- Data quality checks: Range checks, consistency checks
- Central review: Specify assessments requiring central review

---

#### 8.3 Adverse Events and Serious Adverse Events (300 lines)

**CRITICAL: Generate ALL subsections 8.3.1-8.3.9 with complete regulatory definitions.**

**8.3.1 Definition of Adverse Events (AE)** (20 lines):
- ICH-GCP definition: Any untoward medical occurrence in a participant administered a pharmaceutical product or medical device, whether or not related to treatment. Includes unfavorable signs, symptoms, or disease temporally associated with intervention use.
- Examples in this study context: [List 5-10 anticipated AEs based on intervention]
- Distinguish AEs from expected disease symptoms: [Specify how to differentiate]
- Pre-existing conditions: Worsening = AE

**8.3.2 Definition of Serious Adverse Events (SAE)** (20 lines):
- Regulatory definition per 21 CFR 312.32 (drugs) or 21 CFR 812.3(s) (devices)
- SAE criteria (any one of):
  1. Death
  2. Life-threatening
  3. Hospitalization (new or prolonged)
  4. Persistent/significant disability
  5. Congenital anomaly/birth defect
  6. Important medical event that may jeopardize the participant and may require medical or surgical intervention to prevent one of the outcomes above
- Exclusions: Planned protocol hospitalizations, elective procedures, social admissions
- Examples: [List 5-10 potential SAEs for this intervention]

**8.3.3 Classification of an Adverse Event** (100 lines):

*8.3.3.1 Severity of Event* (30 lines):
- CTCAE v5.0 grading system (Common Terminology Criteria for Adverse Events)
- **Grade 1 (Mild):** Asymptomatic/mild; no intervention; [2-3 examples for intervention]
- **Grade 2 (Moderate):** Minimal intervention indicated; limiting instrumental ADL; [2-3 examples]
- **Grade 3 (Severe):** Medically significant; hospitalization/disabling; limiting self-care ADL; [2-3 examples]
- **Grade 4 (Life-threatening):** Urgent intervention indicated; [2-3 examples]
- **Grade 5 (Death):** Death related to AE

**Important:** Severity (Grade) ≠ Seriousness (SAE). Example: a Grade 1 reaction that leads to an inpatient admission is an SAE; a Grade 3 headache managed at home is not.

**CTCAE reference:** https://ctep.cancer.gov/protocoldevelopment/electronic_applications/ctc.htm

*8.3.3.2 Relationship to Study Intervention* (30 lines):

**5-point attribution scale:**
- **Not Related:** Clearly explained by other causes; [1 example]
- **Unlikely:** Doubtfully related; alternatives more likely; [1 example]
- **Possible:** Reasonable temporal relationship but other factors possible; [1 example]
- **Probable:** Likely related; alternatives less likely; [1 example]
- **Definite:** Clear temporal relationship, known pattern, no other explanation; [1 example]

**Assessment:** Investigator assesses each AE; document rationale; when uncertain, use "Possible" or "Probable"

**Reporting:** Related = Possible/Probable/Definite; Unrelated = Not Related/Unlikely; Unexpected related SAEs require expedited FDA reporting

*8.3.3.3 Expectedness* (20-40 lines):
- **Expected:** Listed in Investigator's Brochure, device labeling/IFU, Protocol Section 3.3, or FDA-approved labeling
- **Unexpected:** Not listed OR greater severity/frequency/different body system than listed

**SUSAR:** Suspected Unexpected Serious Adverse Reaction = Unexpected + Related + Serious (requires expedited FDA/IRB reporting)

**Reference documents for this study:** [List specific IB, device labeling, Protocol Section 3.3]
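
The seriousness, relationship, and expectedness rules in 8.3.2 and 8.3.3 combine as sketched here. The attribution labels come from the 5-point scale; the function name and input format are hypothetical, and the inputs are assumed to be investigator or sponsor judgments already made.

```python
RELATED = {"Possible", "Probable", "Definite"}
UNRELATED = {"Not Related", "Unlikely"}


def classify_event(sae_criteria_met: list, attribution: str, expected: bool) -> dict:
    """Hypothetical helper: derive serious, related, and SUSAR flags."""
    if attribution not in RELATED | UNRELATED:
        raise ValueError(f"unknown attribution: {attribution}")
    serious = len(sae_criteria_met) > 0  # Any one SAE criterion is sufficient.
    related = attribution in RELATED
    # SUSAR = Unexpected + Related + Serious.
    return {"serious": serious, "related": related,
            "susar": serious and related and not expected}


print(classify_event(["hospitalization"], "Possible", expected=False)["susar"])  # True
print(classify_event(["hospitalization"], "Unlikely", expected=False)["susar"])  # False
```

CTCAE grade is deliberately not an input, since severity does not determine seriousness.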

**8.3.4 Time Period and Frequency for Event Assessment and Follow-Up** (50 lines):

**AE Collection Start:**
- AE collection begins: At time of informed consent OR at first dose of study intervention (specify)
- Pre-treatment AEs: AEs occurring after consent but before first dose are captured as baseline conditions (medical history)

**AE Collection End:**
- For drugs: AE collection ends 30 days after last dose of study intervention
- For devices: AE collection may extend longer (specify: 90 days, 6 months, or through final visit) depending on device type and potential for late effects
- For long-acting agents or biologics: May extend AE collection period (specify)
- SAEs: Continue to collect SAEs beyond 30-day period if related to study intervention

**Frequency of Assessment:**
- At each study visit per Schedule of Activities (Section 2.3)
- Continuous: Participants instructed to report new symptoms immediately between visits (provide contact information)
- Elicited by investigator: "Have you had any health problems since your last visit?"
- Volunteered by participant: Any symptoms volunteered by participant

**Follow-Up:**
- AEs followed until: Resolution, stabilization, or determination that event is unlikely to resolve (chronic condition)
- Ongoing AEs at study completion: Continue follow-up until resolution or for 30 days after last dose (minimum)
- SAEs: Follow until resolution or stabilization

**Late-Onset Events:**
- Events occurring after 30-day follow-up: If participant contacts site with event potentially related to intervention, report as AE
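
The start, end, and late-onset rules in 8.3.4 can be sketched as one decision. This assumes collection starts at first dose and that the last day of the window is included; the function name, return labels, and dates are hypothetical.

```python
from datetime import date, timedelta


def ae_disposition(onset: date, first_dose: date, last_dose: date,
                   related: bool, window_days: int = 30) -> str:
    """Hypothetical helper: decide how an event is captured from its onset date."""
    # Assumption: the protocol starts AE collection at first dose.
    if onset < first_dose:
        return "medical history"
    # Assumption: the final day of the window is inclusive.
    if onset <= last_dose + timedelta(days=window_days):
        return "collect"
    # After the window, only potentially related events are reported.
    return "collect" if related else "not collected"


first, last = date(2025, 1, 6), date(2025, 3, 1)
print(ae_disposition(date(2025, 3, 31), first, last, related=False))  # collect
print(ae_disposition(date(2025, 4, 1), first, last, related=False))   # not collected
```

Devices, biologics, and long-acting agents would pass a longer `window_days`.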

**8.3.5 Adverse Event Reporting** (50 lines):

**Participant Responsibility:**
- Participants instructed to report all new symptoms, health problems, or changes in health status immediately
- Contact information: 24/7 contact number provided on wallet card

**Site Responsibility:**
- Document ALL AEs in participant's medical record (source documentation)
- Record AEs in electronic Case Report Form (eCRF)
- Timeframe: Within 24 hours of becoming aware of AE

**AE Documentation (for each AE):**
- AE term: Use participant's words, then translate to medical terminology
- Start date: Date AE first occurred or was first observed
- Stop date: Date AE resolved or stabilized
- Severity: CTCAE Grade (1-5)
- Seriousness: SAE criteria met (Yes/No)
- Relationship: Attribution (Not Related, Unlikely, Possible, Probable, Definite)
- Action taken: Intervention held, dose reduced, discontinued, none, etc.
- Outcome: Resolved, resolved with sequelae, ongoing, fatal
- Treatment: Medications or interventions given for AE
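
These fields constrain one another, which makes them suitable for eCRF edit checks. A minimal sketch of the record: the fields mirror the list above, while the class name, field names, and the specific checks are assumptions rather than any EDC system's schema.

```python
from dataclasses import dataclass
from datetime import date
from typing import Optional


@dataclass
class AdverseEventRecord:
    """Hypothetical AE record; field names are illustrative."""
    term: str
    start: date
    stop: Optional[date]
    grade: int
    serious: bool
    relationship: str
    action_taken: str
    outcome: str
    treatment: str

    def queries(self) -> list:
        """Return data queries raised by assumed consistency checks."""
        found = []
        if self.grade not in range(1, 6):
            found.append("CTCAE grade must be 1-5")
        if self.stop is not None and self.stop < self.start:
            found.append("stop date precedes start date")
        if self.outcome.startswith("resolved") and self.stop is None:
            found.append("resolved event needs a stop date")
        # Grade 5 means death, so it must coincide with a fatal outcome.
        if (self.grade == 5) != (self.outcome == "fatal"):
            found.append("Grade 5 and fatal outcome must agree")
        # Death is an SAE criterion.
        if self.outcome == "fatal" and not self.serious:
            found.append("fatal event must be marked serious")
        return found
```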

**MedDRA Coding:**
- All AEs coded using Medical Dictionary for Regulatory Activities (MedDRA) version [specify version, e.g., 25.1]
- Lowest Level Term (LLT) and Preferred Term (PT) assigned
- System Organ Class (SOC) assigned for analysis

**Routine Submission to Sponsor:**
- Non-serious AEs: Reported to sponsor per scheduled data transmission (typically weekly or monthly)
- Sponsor monitors AE data for trends and signals

**8.3.6 Serious Adverse Event Reporting** (80 lines):

**IMMEDIATE Reporting Requirements:**

**To Sponsor:**
- Timeframe: Within 24 hours of site becoming aware that AE meets SAE criteria
- Method: Phone call or email to sponsor safety contact (provide contact information)
- Initial report: May be preliminary if full information not yet available
- Follow-up report: Complete SAE report form within 24-48 hours
- Ongoing follow-up: Updates as new information becomes available until resolution

**SAE Report Form Contents:**
- Participant information: Study ID, initials, age, sex
- SAE details: Event term, start/stop dates, outcome
- Seriousness criteria: Which SAE criterion met (death, life-threatening, hospitalization, etc.)
- Severity: CTCAE grade
- Relationship to intervention: Attribution
- Expectedness: Expected vs unexpected
- Action taken with intervention: Held, reduced, discontinued, none
- Concomitant medications and procedures
- Investigator narrative: Description of event, clinical course, outcome

**To IRB:**
- Timeframe: Per IRB requirements (typically within 5-10 calendar days for unexpected related SAEs)
- Method: IRB submission portal or email
- Events reportable to IRB: Unexpected + Related SAEs, deaths, protocol deviations involving increased risk
- Annual report: Summary of all SAEs in annual continuing review

**To FDA (Sponsor Responsibility):**
- Sponsor submits IND Safety Reports (for drugs, 21 CFR 312.32) or IDE reports (for devices, 21 CFR 812.150)
- Fatal or life-threatening unexpected related SAEs: 7 calendar days (initial report), 15 days (follow-up)
- Other unexpected related SAEs: 15 calendar days
- Annual report: Summary of SAEs in IND/IDE annual report
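
The 7-day and 15-day IND timelines can be sketched as date arithmetic. The 7-day clock starts on the day the sponsor first receives the information, and the 15-day clock starts on the day the sponsor determines that the information qualifies for reporting; the function name and dates are hypothetical, and device (IDE) timelines are not covered.

```python
from datetime import date, timedelta


def ind_report_deadlines(received: date, qualified: date, serious: bool,
                         unexpected: bool, related: bool,
                         fatal_or_life_threatening: bool) -> dict:
    """Hypothetical helper: expedited IND safety report due dates."""
    # received: the sponsor's first receipt of the information.
    # qualified: the sponsor determines the information qualifies for reporting.
    if not (serious and unexpected and related):
        return {}  # Not expedited; covered by the annual report summary.
    if fatal_or_life_threatening:
        return {"initial": received + timedelta(days=7),
                "follow_up": qualified + timedelta(days=15)}
    return {"initial": qualified + timedelta(days=15)}


due = ind_report_deadlines(date(2025, 3, 3), date(2025, 3, 5),
                           True, True, True, True)
print(due["initial"], due["follow_up"])  # 2025-03-10 2025-03-20
```

These are calendar days, so weekends are counted.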

**Expedited Reporting (SUSARs):**
- Suspected Unexpected Serious Adverse Reactions (SUSARs): Serious + Unexpected + Related
- Reported by sponsor to FDA within regulatory timeframes
- Investigators at all sites notified of SUSARs

**Follow-Up Reports:**
- Submit follow-up SAE reports as new information becomes available
- Final report when SAE resolves or stabilizes

**8.3.7 Reporting Events to Participants** (30 lines):

**When to Inform Participants:**
- New safety information emerges that may affect risk/benefit or willingness to participate
- SUSAR occurs at this site or other sites
- Protocol amended to address new risks

**Process:**
- Investigator notifies participants of new safety information
- Provide written summary of new information
- Allow participants to ask questions
- Document notification in study records

**Consent Form Updates:**
- If new risks identified, informed consent form amended
- Amendment submitted to IRB for approval
- Re-consent process required for currently enrolled participants
- New participants sign updated consent form

**Participant Right to Withdraw:**
- Participants always have right to withdraw from study
- New safety information may prompt some participants to withdraw

**8.3.8 Events of Special Interest** (30 lines):

**Intervention-Specific Events Requiring Special Monitoring:**

**For drugs/biologics:**
- Infusion reactions: Hypersensitivity, cytokine release syndrome
- Immune-related AEs (for immunotherapy): Pneumonitis, colitis, hepatitis, endocrinopathies, dermatitis, neuropathies
- Organ-specific toxicities: Cardiotoxicity, nephrotoxicity, hepatotoxicity, neurotoxicity
- Hypersensitivity reactions: Anaphylaxis, severe allergic reactions
- Tumor lysis syndrome (for oncology interventions)

**For devices:**
- Device malfunctions: Any failure of device to operate as intended
- Device migration or displacement
- Device fracture or breakage
- Infections related to device: Surgical site infections, device-related infections
- Need for device removal or revision
- Thrombosis or embolism related to device

**Reporting and Management:**
- All events of special interest reported to sponsor within 24 hours
- Follow protocol-specific management algorithms (reference Section 7.2 for dose modifications)
- **For devices:** Device malfunctions reported to sponsor and manufacturer immediately; may require device return for analysis
- Document detailed description, management, and outcome

**8.3.9 Reporting of Pregnancy** (40 lines):

**All Pregnancies Reported Immediately:**
- Pregnancy in female participant
- Pregnancy in partner of male participant

**Detection:**
- Pregnancy testing per Schedule of Activities: Serum β-hCG at screening, urine pregnancy tests at subsequent visits for women of childbearing potential (WOCBP)
- Participant self-report: Any missed menstrual period or suspected pregnancy reported immediately

**Reporting:**
- Report pregnancy to sponsor within 24 hours of awareness
- Pregnancy report form: Estimated date of conception, estimated due date, pregnancy test result

**Study Intervention:**
- Intervention discontinued immediately upon pregnancy confirmation
- No further doses administered

**Follow-Up:**
- Follow pregnancy to outcome: Live birth, miscarriage, elective termination, ectopic pregnancy, stillbirth
- Outcome report: Include pregnancy outcome, complications, birth defects (if any)
- Infant follow-up: Obtain information on infant health at birth (if participant consents)
- Timeframe: Follow through delivery and obtain outcome information

**Partner Pregnancies:**
- Male participants must report if their partner becomes pregnant during study
- Report to sponsor within 24 hours
- Follow to outcome

**Pregnancy Registry (if applicable):**
- If pregnancy registry exists for intervention, provide information to participant
- Encourage participation in registry (voluntary)

---

#### 8.4 Unanticipated Problems (40 lines)

**Definition of Unanticipated Problems Involving Risks (per OHRP/FDA):**

An unanticipated problem involving risks to participants or others is any incident, experience, or outcome that meets ALL of the following criteria:
1. **Unexpected:** Not described in terms of nature, severity, or frequency in protocol, consent form, investigator brochure, or device labeling
2. **Related or possibly related** to participation in research
3. **Suggests that research places participants or others at greater risk** of harm than previously known or recognized

**Examples:**
- Cluster of similar AEs suggesting increased risk
- Single occurrence of serious injury that was not anticipated
- Protocol deviation that increases risk to participants
- Breach of confidentiality
- Loss of study drug/device
- Complaint from participant about research conduct raising safety concerns
- Error in informed consent process affecting participant rights/welfare

**Not Unanticipated Problems:**
- Individual SAEs that are expected and consistent with known risks (these are just SAEs, not UPs)
- Protocol deviations that do not increase risk or affect participant rights

**Reporting:**
- To IRB: Report to IRB within timeframe specified by IRB (typically 5-10 days)
- To Sponsor: Report to sponsor within 24 hours
- To FDA: Sponsor determines if FDA reporting required

**Documentation:**
- Description of unanticipated problem
- Analysis of how it meets UP criteria
- Actions taken to prevent recurrence
- Impact on research and participants
- Protocol amendments or corrective actions implemented

---

### Section 9: STATISTICAL CONSIDERATIONS (600 lines)

**Use sample size calculation results from Step 2 (`waypoints/02_sample_size_calculation.json`) throughout this section.**

#### 9.1 Statistical Hypotheses (30 lines)

**For Primary Endpoint:**
- Null hypothesis (H0): [State null hypothesis, typically "There is no difference between [intervention] and [control] in [primary endpoint]"]
- Alternative hypothesis (Ha or H1): [State alternative, typically "There is a difference between [intervention] and [control] in [primary endpoint]" for superiority, or "[Intervention] is non-inferior to [control]" for non-inferiority]
- One-sided vs two-sided testing: State whether testing is one-sided or two-sided (typically two-sided for superiority, one-sided for non-inferiority)
- Alpha level: 0.05 (two-sided) or 0.025 (one-sided)
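
In symbols, the two designs differ in both hypotheses. A sketch for a continuous endpoint, assuming higher values are better; $\mu_T$ and $\mu_C$ (treatment and control means) and $\delta > 0$ (non-inferiority margin) are notation introduced here.

$$
\begin{aligned}
\text{Superiority (two-sided } \alpha = 0.05\text{):} \quad & H_0: \mu_T - \mu_C = 0, & & H_1: \mu_T - \mu_C \neq 0 \\
\text{Non-inferiority (one-sided } \alpha = 0.025\text{):} \quad & H_0: \mu_T - \mu_C \le -\delta, & & H_1: \mu_T - \mu_C > -\delta
\end{aligned}
$$

Under these assumptions, non-inferiority is concluded when the lower bound of the two-sided 95% confidence interval for $\mu_T - \mu_C$ lies above $-\delta$. If lower values are better, the inequalities and the sign of $\delta$ reverse.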

**If Multiple Primary Endpoints:**
- State hypotheses for each
- Specify multiplicity adjustment (see Section 10.4.2)

**For Key Secondary Endpoints (if formal testing planned):**
- State hypotheses
- Specify if testing is conditional on primary endpoint significance

#### 9.2 Sample Size Determination (150 lines):

**Use exact values from `waypoints/02_sample_size_calculation.json`.**

**Paragraph 1: Primary Endpoint for Sample Size** (15-20 lines):
- The sample size calculation is based on the primary efficacy endpoint: [Endpoint name from Section 4]
- Endpoint type: [Continuous/Binary/Time-to-event]

**Paragraph 2: Detailed Assumptions and Calculations** (80 lines):

**For Continuous Endpoints:**
- Primary endpoint: [Specify, e.g., "Mean change from baseline in systolic blood pressure at 6 months"]
- Expected mean difference between groups: [X] units [From calculation: effect_size]
  - Based on: [Cite 2-3 similar trials from Step 1 research that informed this assumption]
- Common standard deviation: [Y] units [From calculation: std_dev]
  - Based on: [Cite similar trials]
- Statistical test: Two-sample t-test or ANCOVA adjusting for baseline
- Two-sided alpha: [From calculation: alpha, typically 0.05]
- Power: [From calculation: power, typically 0.80 or 80%]
- Allocation ratio: 1:1 [or specify different ratio]
- Sample size formula: [Specify formula or software]
- Calculated sample size per arm: [n_per_arm from calculation]
- Total sample size (both arms): [n_total from calculation]
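
As a plausibility check on the calculator output, here is a sketch of the standard normal-approximation formula for two means, assuming a superiority design with 1:1 allocation. It may differ from what `scripts/sample_size_calculator.py` implements; the function name is hypothetical, and the inputs reuse the blood pressure example (5 mmHg, SD 15 mmHg).

```python
from math import ceil
from statistics import NormalDist


def n_per_arm_continuous(effect_size: float, std_dev: float,
                         alpha: float = 0.05, power: float = 0.80) -> int:
    """n = 2 * (z_(1-alpha/2) + z_power)^2 * sd^2 / effect^2, rounded up."""
    # Assumptions: two-sided superiority test, 1:1 allocation, common SD.
    z = NormalDist().inv_cdf
    z_sum = z(1 - alpha / 2) + z(power)
    return ceil(2 * (z_sum * std_dev / effect_size) ** 2)


print(n_per_arm_continuous(5, 15))  # 142
```

An exact t-test calculation gives a slightly larger number, so always report the JSON values in the protocol.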

**For Binary Endpoints:**
- Primary endpoint: [Specify, e.g., "Proportion of participants achieving treatment success at 6 months"]
- Expected proportion in control group (P1): [From calculation: p1]
  - Based on: [Cite 2-3 similar trials]
- Expected proportion in treatment group (P2): [From calculation: p2]
  - Based on: [Cite similar trials]
- Absolute difference (P2 - P1): [Calculate and state]
- Statistical test: Chi-square test or Fisher's exact test
- Two-sided alpha: [From calculation: alpha, typically 0.05]
- Power: [From calculation: power, typically 0.80 or 80%]
- Allocation ratio: 1:1 [or specify different ratio]
- Sample size formula: [Specify formula or software]
- Calculated sample size per arm: [n_per_arm from calculation]
- Total sample size (both arms): [n_total from calculation]
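
A comparable sketch for two proportions, assuming a superiority design, 1:1 allocation, pooled variance under the null, and no continuity correction. The calculator script may use a different method; the function name is hypothetical, and the inputs reuse the 60% vs 75% example.

```python
from math import ceil, sqrt
from statistics import NormalDist


def n_per_arm_binary(p1: float, p2: float,
                     alpha: float = 0.05, power: float = 0.80) -> int:
    """Normal-approximation sample size per arm for two proportions."""
    # Assumptions: two-sided superiority test, 1:1, no continuity correction.
    z = NormalDist().inv_cdf
    p_bar = (p1 + p2) / 2
    null_term = z(1 - alpha / 2) * sqrt(2 * p_bar * (1 - p_bar))  # Pooled under H0.
    alt_term = z(power) * sqrt(p1 * (1 - p1) + p2 * (1 - p2))     # Unpooled under H1.
    return ceil((null_term + alt_term) ** 2 / (p2 - p1) ** 2)


print(n_per_arm_binary(0.60, 0.75))  # 152
```

This approximation matches the uncorrected chi-square test; Fisher's exact test is more conservative and generally needs more participants.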

**For Time-to-Event Endpoints (if applicable):**
- Primary endpoint: [Specify]
- Median time in control group: [M1] months
- Median time in treatment group: [M2] months
- Hazard ratio (HR, treatment vs control): [M1 / M2, assuming exponential event times]
- Statistical test: Log-rank test
- Accrual period: [X] months
- Follow-up period: [Y] months
- Number of events required: [Calculated number]
- Calculated sample size per arm: [n_per_arm]
- Total enrollment target: [n_total]
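
One way to connect these quantities is Schoenfeld's approximation for the number of events, divided by the probability that a participant has an event during the study. This is a technique chosen for illustration, assuming exponential event times, uniform accrual, 1:1 allocation, and no dropout; the function name and example durations are hypothetical.

```python
from math import ceil, exp, log
from statistics import NormalDist


def time_to_event_size(m1: float, m2: float, accrual: float, follow_up: float,
                       alpha: float = 0.05, power: float = 0.80) -> dict:
    """Schoenfeld event count and per-arm size; m1/m2 are control/treatment medians."""
    z = NormalDist().inv_cdf
    hr = m1 / m2  # Assumption: exponential times, so hazard = ln(2) / median.
    events = ceil(4 * (z(1 - alpha / 2) + z(power)) ** 2 / log(hr) ** 2)

    def event_probability(median: float) -> float:
        # Average over uniform entry: exposure runs from follow_up to accrual + follow_up.
        rate = log(2) / median
        mean_survival = (exp(-rate * follow_up)
                         - exp(-rate * (accrual + follow_up))) / (rate * accrual)
        return 1 - mean_survival

    p_event = (event_probability(m1) + event_probability(m2)) / 2
    return {"hr": hr, "events": events, "n_per_arm": ceil(events / p_event / 2)}


# Hypothetical medians 12 vs 18 months, 24-month accrual, 12-month follow-up.
result = time_to_event_size(12, 18, accrual=24, follow_up=12)
print(result["events"], result["n_per_arm"])  # 191 145
```

Power depends on the number of events, so longer follow-up lowers enrollment without changing the event target.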

**Paragraph 3: Adjustment for Dropout** (30-40 lines):
- Expected dropout rate: [From calculation: dropout, typically 15%]
  - Based on: [Cite similar trials showing dropout rates]
- Rationale: Account for participants lost to follow-up, withdrawals, and missing data
- Adjusted sample size per arm: [n_per_arm] / (1 - [dropout]) = [adjusted_n_per_arm]
- Total enrollment target: [adjusted_n_total]

**Formula shown:**
```
Adjusted N = N / (1 - dropout rate)
Adjusted N per arm = [n_per_arm] / (1 - [dropout]) = [adjusted_n_per_arm]
Total enrollment: [adjusted_n_total]
```
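
The formula rarely yields a whole number. A minimal sketch, assuming two equal arms and rounding up per arm before totaling (the calculator script may round differently); the function name and the input of 142 per arm are hypothetical.

```python
from math import ceil


def adjust_for_dropout(n_per_arm: int, dropout: float) -> tuple:
    """Return (adjusted_n_per_arm, adjusted_n_total) for a two-arm 1:1 trial."""
    # round() removes floating-point noise that could push ceil() up by one.
    adjusted = ceil(round(n_per_arm / (1 - dropout), 9))
    # Assumption: round up per arm first so both arms stay equal.
    return adjusted, 2 * adjusted


print(adjust_for_dropout(142, 0.15))  # (168, 336)
```

Multiplying by 1.15 instead would give 164 per arm, which leaves about 139 completers after 15% dropout, short of the 142 required.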

**Paragraph 4: Sensitivity Analyses** (40 lines):
- To assess robustness of sample size, calculations performed under alternative assumptions:

**Alternative Scenario 1: Lower effect size (20% reduction):**
- Effect size: [X * 0.8] [or P2-P1 reduced by 20%]
- Calculated N per arm: [Calculate alternative N]
- Interpretation: [State whether study still adequately powered]

**Alternative Scenario 2: Higher effect size (20% increase):**
- Effect size: [X * 1.2] [or P2-P1 increased by 20%]
- Calculated N per arm: [Calculate alternative N]
- Interpretation: [State increased power]

**Alternative Scenario 3: Higher variance (20% increase in SD; continuous endpoints only):**
- Standard deviation: [Y * 1.2]
- Calculated N per arm: [Calculate alternative N]
- Interpretation: [State impact on power]
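
The three scenarios can be tabulated as both the required N and the power retained at the planned N. A sketch for a continuous endpoint, assuming the normal approximation (slightly smaller N than a t-test calculation), equal SDs, and 1:1 allocation. The effect size, SD, and function names are hypothetical.

```python
from math import ceil, sqrt
from statistics import NormalDist

Z = NormalDist()


def n_per_arm(delta, sd, alpha=0.05, power=0.80):
    z = Z.inv_cdf(1 - alpha / 2) + Z.inv_cdf(power)
    return ceil(2 * (z * sd / delta) ** 2)


def power_at(n, delta, sd, alpha=0.05):
    # Ignores the negligible probability of rejecting in the wrong direction
    return Z.cdf(delta / (sd * sqrt(2 / n)) - Z.inv_cdf(1 - alpha / 2))


delta, sd = 5.0, 12.0  # assumed planning values
planned = n_per_arm(delta, sd)
scenarios = {
    "Base case": (delta, sd),
    "Effect -20%": (delta * 0.8, sd),
    "Effect +20%": (delta * 1.2, sd),
    "SD +20%": (delta, sd * 1.2),
}
for name, (d, s) in scenarios.items():
    print(name, n_per_arm(d, s), f"{power_at(planned, d, s):.2f}")
# Base case 91 0.80
# Effect -20% 142 0.61
# Effect +20% 63 0.92
# SD +20% 131 0.65
```

Required N scales with (SD / effect)², so a 20% smaller effect raises N by about 56% and a 20% larger SD raises it by 44%.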

**Conclusion:** The proposed sample size is robust to moderate deviations from assumptions. If actual effect size or variance differs substantially from assumptions, study may be underpowered or overpowered.

**Paragraph 5: Power for Secondary Endpoints** (20 lines):
- Sample size is powered for the primary efficacy endpoint only
- Secondary endpoints:
  - Expected to have [greater/similar/lower] effect sizes
  - Study may have [sufficient/insufficient] power to detect clinically meaningful differences in secondary endpoints
  - If power is limited, secondary endpoint analyses may be considered exploratory and hypothesis-generating
- Acknowledge that study is not formally powered for multiple comparisons across all secondary endpoints

**Paragraph 6: Justification and Biostatistician Review** (40 lines):
- Sample size assumptions informed by similar trials:
  - [NCT number and citation 1]
  - [NCT number and citation 2]
  - [NCT number and citation 3]
- Sample size calculation performed using [software, e.g., "nQuery version X", "PASS version X", "R statistical software", "SAS PROC POWER"]
- **IMPORTANT DISCLAIMER:** "Sample size calculations are preliminary and subject to biostatistician review and validation prior to study initiation. Final sample size may be adjusted based on updated assumptions or regulatory feedback."

#### 9.3 Populations for Analyses (50 lines):

Define each analysis population clearly:

**Intent-to-Treat (ITT) Population:**
- Definition: All randomized participants, analyzed according to treatment assignment as randomized, regardless of treatment actually received
- Inclusions: All participants who undergo randomization
- Exclusions: None
- Use: Primary population for efficacy analyses (preserves randomization; generally conservative for superiority trials, but not for non-inferiority or equivalence trials)

**Modified Intent-to-Treat (mITT) Population** (if applicable):
- Definition: All randomized participants who received at least one dose of study intervention
- Inclusions: Randomized participants with ≥1 dose
- Exclusions: Randomized but never dosed (e.g., consent withdrawal before dosing)
- Use: May be primary efficacy population if specified; supportive efficacy analysis
- Rationale: [If using mITT as primary, justify - e.g., "Participants never dosed have no opportunity to benefit"]

**Per-Protocol (PP) Population:**
- Definition: All participants who completed study per protocol without major protocol deviations
- Inclusions: Participants who:
  - Received ≥[X]% of planned intervention doses (e.g., ≥80%)
  - Completed all required efficacy assessments
  - Did not have major protocol deviations affecting efficacy
- Exclusions: Major protocol deviations (specify what constitutes major)
- Use: Supportive efficacy analysis (estimates the treatment effect among adherent participants; subject to selection bias because exclusions occur after randomization)

**Safety Population:**
- Definition: All participants who received at least one dose (or partial dose) of study intervention
- Analyzed according to treatment actually received (as-treated)
- Inclusions: All participants with ≥1 dose
- Exclusions: Randomized but never dosed
- Use: Primary population for all safety analyses

**Evaluable Population** (if applicable):
- Definition: Participants with adequate data for specific endpoint assessment
- Inclusions: Participants with valid baseline and post-baseline measurements for specific endpoint
- Use: Sensitivity analysis for specific endpoints

**Primary Population Specification:**
- Primary efficacy analyses: ITT population [or mITT if specified]
- Safety analyses: Safety population
- Supportive efficacy analyses: PP population
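
The population definitions reduce to filters plus a choice of arm (randomized vs received). A minimal sketch with hypothetical field names and records, assuming the 80% dose threshold and that mITT and PP are analyzed by randomized arm.

```python
from dataclasses import dataclass
from typing import Optional


@dataclass
class Participant:  # hypothetical record layout
    subject_id: str
    randomized_arm: str
    received_arm: Optional[str]  # None if never dosed
    doses_received: int
    doses_planned: int
    assessments_complete: bool
    major_deviation: bool


def populations(participants, min_adherence=0.80):
    """Map each population to {subject_id: analysis arm}."""
    dosed = [p for p in participants if p.doses_received >= 1]
    per_protocol = [
        p for p in dosed
        if p.doses_received / p.doses_planned >= min_adherence
        and p.assessments_complete and not p.major_deviation
    ]
    return {
        "ITT": {p.subject_id: p.randomized_arm for p in participants},
        "mITT": {p.subject_id: p.randomized_arm for p in dosed},
        "PP": {p.subject_id: p.randomized_arm for p in per_protocol},
        "Safety": {p.subject_id: p.received_arm for p in dosed},  # as-treated
    }


pops = populations([
    Participant("001-001", "A", "A", 10, 10, True, False),
    Participant("001-002", "A", "B", 10, 10, True, True),  # wrong treatment given
    Participant("001-003", "B", None, 0, 10, False, False),  # never dosed
])
print(pops["ITT"]["001-002"], pops["Safety"]["001-002"])  # A B
```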

#### 9.4 Statistical Analyses (400 lines):

**CRITICAL: Generate ALL subsections 9.4.1-9.4.9 with detailed methods.**

**9.4.1 General Approach** (30 lines):

**Descriptive Statistics:**
- Categorical: n (%)
- Continuous: mean ± SD, median, IQR, min, max

**Inferential Statistics:**
- Alpha: 0.05 (two-sided unless specified)
- 95% confidence intervals for treatment effects
- Missing data per Section 10.4.10

**Statistical Software:** [R/SAS/Stata version X.X]

**Pre-Specified Covariates:** Age, sex, baseline primary endpoint value, stratification factors, [other relevant covariates]

**Assumptions:** Normality (Shapiro-Wilk, Q-Q plots), homogeneity of variance (Levene's), proportional hazards (Schoenfeld residuals). If violated: transformations or nonparametric tests.

**Multiplicity:** Single primary endpoint: no adjustment (multiple primary endpoints: see Section 9.4.2). Secondary endpoints: [Specify adjustment method or state exploratory]

**9.4.2 Analysis of the Primary Efficacy Endpoint(s)** (50 lines):

**For EACH primary endpoint, generate:**

**Endpoint:** [Name from Section 3]
**Definition:** [Full definition]
**Timing:** [Timepoint]
**Scale:** [Continuous/Binary/Time-to-event, units]
**Population:** Intent-to-Treat (ITT) [or mITT]

**Statistical Procedure:**

**If Continuous:**
- ANCOVA: `Y = Treatment + Baseline_Value + Age + Sex + [Stratification_Factors] + Error`
- Least squares means, treatment effect (difference), 95% CI, two-sided p-value, effect size
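
To show what the adjustment does, this sketch fits a reduced ANCOVA with baseline as the only covariate and a common slope in both arms; age, sex, and stratification factors are omitted. The function name and data are hypothetical.

```python
from math import sqrt
from statistics import mean


def ancova_effect(treat, control):
    """Each arm is a list of (baseline, outcome). Returns (effect, SE, df)."""
    sxx = sxy = syy = 0.0
    means = []
    for arm in (treat, control):
        xbar, ybar = mean(x for x, _ in arm), mean(y for _, y in arm)
        means.append((xbar, ybar))
        # Pool within-arm sums of squares and cross-products
        sxx += sum((x - xbar) ** 2 for x, _ in arm)
        sxy += sum((x - xbar) * (y - ybar) for x, y in arm)
        syy += sum((y - ybar) ** 2 for _, y in arm)
    slope = sxy / sxx
    dx, dy = means[0][0] - means[1][0], means[0][1] - means[1][1]
    df = len(treat) + len(control) - 3  # intercept, treatment, baseline
    mse = (syy - slope * sxy) / df
    se = sqrt(mse * (1 / len(treat) + 1 / len(control) + dx ** 2 / sxx))
    return dy - slope * dx, se, df  # difference in least squares means


# Made-up data: raw difference is 4, but the treated arm starts 1 unit higher
effect, se, df = ancova_effect(
    [(11, 15), (13, 18), (15, 19), (17, 22)],
    [(10, 12), (12, 13), (14, 16), (16, 17)],
)
print(f"{effect:.2f} {se:.3f} {df}")  # 3.00 0.458 5
```

The 95% CI is effect ± t(0.975, df) × SE.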

**If Binary:**
- Logistic regression: `logit(P[success]) = Intercept + Treatment + [Covariates]`
- OR with 95% CI, p-value (Wald/likelihood ratio), risk difference, relative risk
- Alternative: Chi-square or Fisher's exact (if counts <5)
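
A minimal sketch of the unadjusted effect measures from a 2×2 table, using Wald intervals and assuming no zero cells. With treatment as the only term, logistic regression gives the same OR; covariate-adjusted estimates will differ. The function name and counts are hypothetical.

```python
from math import exp, log, sqrt
from statistics import NormalDist


def two_by_two(x_t, n_t, x_c, n_c, level=0.95):
    """x = successes, n = arm size. Assumes all four cells are nonzero."""
    z = NormalDist().inv_cdf((1 + level) / 2)
    p_t, p_c = x_t / n_t, x_c / n_c
    rd = p_t - p_c
    se_rd = sqrt(p_t * (1 - p_t) / n_t + p_c * (1 - p_c) / n_c)
    rr = p_t / p_c
    se_log_rr = sqrt(1 / x_t - 1 / n_t + 1 / x_c - 1 / n_c)
    odds_ratio = x_t * (n_c - x_c) / (x_c * (n_t - x_t))
    se_log_or = sqrt(1 / x_t + 1 / (n_t - x_t) + 1 / x_c + 1 / (n_c - x_c))
    # Smallest expected cell count = smallest row total * smallest column total / N
    successes, total = x_t + x_c, n_t + n_c
    min_expected = min(n_t, n_c) * min(successes, total - successes) / total
    return {
        "RD": (rd, rd - z * se_rd, rd + z * se_rd),
        "RR": (rr, exp(log(rr) - z * se_log_rr), exp(log(rr) + z * se_log_rr)),
        "OR": (odds_ratio, exp(log(odds_ratio) - z * se_log_or),
               exp(log(odds_ratio) + z * se_log_or)),
        "use_fisher": min_expected < 5,
    }


result = two_by_two(45, 100, 30, 100)  # made-up counts
print({k: round(result[k][0], 2) for k in ("RD", "RR", "OR")})
# {'RD': 0.15, 'RR': 1.5, 'OR': 1.91}
```

When the outcome is common, the OR sits further from 1 than the RR, so the two should not be read interchangeably.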

**If Time-to-Event:**
- Cox regression: `h(t) = h0(t) × exp(β1 × Treatment + [β × Covariates])`, where HR = exp(β1)
- HR with 95% CI, p-value, Kaplan-Meier curves, log-rank test, median time-to-event
- Check proportional hazards (Schoenfeld residuals)
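
A sketch of the Kaplan-Meier median and unstratified log-rank test, assuming non-informative censoring. The Cox model itself is left to validated software. Function names and data are hypothetical.

```python
from fractions import Fraction
from math import sqrt
from statistics import NormalDist


def km_median(data):
    """data: (time, event) pairs, event=1 or 0 (censored). None if not reached."""
    survival = Fraction(1)
    for t in sorted({t for t, e in data if e}):
        at_risk = sum(1 for s, _ in data if s >= t)
        events = sum(1 for s, e in data if s == t and e)
        survival *= Fraction(at_risk - events, at_risk)
        if survival <= Fraction(1, 2):
            return t
    return None


def log_rank(treat, control):
    """Returns (chi-square statistic with 1 df, two-sided p-value)."""
    o_minus_e = variance = 0.0
    for t in sorted({t for t, e in treat + control if e}):
        n1 = sum(1 for s, _ in treat if s >= t)
        n = n1 + sum(1 for s, _ in control if s >= t)
        d1 = sum(1 for s, e in treat if s == t and e)
        d = d1 + sum(1 for s, e in control if s == t and e)
        o_minus_e += d1 - d * n1 / n
        if n > 1:  # hypergeometric variance at this event time
            variance += d * (n1 / n) * (1 - n1 / n) * (n - d) / (n - 1)
    z = o_minus_e / sqrt(variance)
    return z ** 2, 2 * (1 - NormalDist().cdf(abs(z)))


treat = [(4, 1), (6, 0), (8, 1)]  # made-up months
control = [(2, 1), (3, 1), (5, 1)]
print(km_median(treat), km_median(control))  # 8 3
chi2, p = log_rank(treat, control)
```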

**Diagnostics:** Check assumptions, examine residuals, identify outliers

**Presentation:** Table (statistics, effect, CI, p-value), Figure (mean change/proportion/KM curves)

**Sensitivity Analyses:** Per-protocol, complete case, alternative missing data methods, unadjusted

**If Multiple Primary Endpoints:** [Specify multiplicity adjustment method or hierarchical testing order]

**9.4.3 Analysis of the Secondary Endpoint(s)** (40 lines):

**For EACH secondary endpoint (2-5 endpoints):**

**Secondary Endpoint [N]:** [Name]
- Definition: [Full definition]
- Scale: [Continuous/Binary/Time-to-event]
- Population: ITT
- Method: [ANCOVA/Logistic/Cox regression - similar to 10.4.2]
- Treatment effect: [Mean difference/OR/HR with 95% CI], p-value
- Presentation: Table, figure

[Repeat for each secondary endpoint]

**Multiplicity Strategy:** [Hierarchical testing (specify order) OR No adjustment (exploratory) OR Bonferroni/Holm adjustment]
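
The strategies can reach different conclusions from the same p-values. A minimal sketch of fixed-sequence (hierarchical) testing and the Holm procedure, with hypothetical function names and p-values.

```python
def fixed_sequence(p_values, alpha=0.05):
    """Test in the pre-specified order at full alpha; stop at the first failure."""
    rejected, gate_open = [], True
    for p in p_values:
        gate_open = gate_open and p <= alpha
        rejected.append(gate_open)
    return rejected


def holm(p_values, alpha=0.05):
    """Step-down: compare the k-th smallest p-value with alpha / (m - k), k from 0."""
    m = len(p_values)
    rejected = [False] * m
    for k, i in enumerate(sorted(range(m), key=lambda j: p_values[j])):
        if p_values[i] > alpha / (m - k):
            break
        rejected[i] = True
    return rejected


p_values = [0.012, 0.030, 0.040]  # made-up values, in hierarchy order
print(fixed_sequence(p_values))  # [True, True, True]
print(holm(p_values))  # [True, False, False]
```

Fixed-sequence testing keeps full alpha for each test, but an early failure blocks every later endpoint, so the order must be fixed before unblinding.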

**9.4.4 Safety Analyses** (60 lines):

**Analysis Population:** Safety population (all participants with ≥1 dose)

**Adverse Events (AEs):**
- MedDRA Coding: All AEs coded using MedDRA version [X.X] (System Organ Class, Preferred Term)
- Summary tables: Frequency (n) and percentage (%) of participants with:
  - Any AE
  - Treatment-related AEs (Possible, Probable, or Definite relationship)
  - Grade 3-4 AEs (by CTCAE grading)
  - Serious AEs (SAEs)
  - AEs leading to dose reduction
  - AEs leading to treatment discontinuation
  - Fatal AEs (Grade 5)
- AEs by System Organ Class and Preferred Term: Sorted by decreasing frequency
- Denominator: Number of participants in safety population
- Comparison between arms: Descriptive only (no formal statistical testing), but may calculate risk difference if clinically relevant
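
Because the tables report participants rather than events, a participant with repeated occurrences of a Preferred Term counts once. A minimal sketch with hypothetical records, assuming per-arm denominators and sorting by overall frequency (SOC nesting omitted).

```python
from collections import Counter, defaultdict


def ae_incidence(safety_pop, events):
    """safety_pop: {subject_id: arm}; events: (subject_id, SOC, PT) tuples."""
    denominators = Counter(safety_pop.values())
    subjects = defaultdict(set)  # a set counts each participant once per term
    for subject_id, soc, pt in events:
        if subject_id in safety_pop:
            subjects[(soc, pt)].add(subject_id)
    rows = []
    # Decreasing overall frequency; ties broken alphabetically (assumed rule)
    for term, ids in sorted(subjects.items(), key=lambda kv: (-len(kv[1]), kv[0])):
        counts = Counter(safety_pop[s] for s in ids)
        rows.append((term, {arm: (counts[arm], 100 * counts[arm] / n)
                            for arm, n in denominators.items()}))
    return rows


rows = ae_incidence(
    {"001": "A", "002": "A", "003": "B", "004": "B"},
    [("001", "Gastrointestinal disorders", "Nausea"),
     ("001", "Gastrointestinal disorders", "Nausea"),  # repeat event
     ("003", "Gastrointestinal disorders", "Nausea"),
     ("002", "Nervous system disorders", "Headache")],
)
print(rows[0][1])  # {'A': (1, 50.0), 'B': (1, 50.0)}
```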

**Serious Adverse Events (SAEs):**
- Separate detailed table for SAEs
- Frequency by SOC and PT
- Relationship to study intervention
- Outcomes: Resolved, ongoing, fatal, resolved with sequelae

**AEs Leading to Discontinuation:**
- Separate table
- By SOC and PT
- Treatment group comparison

**Deaths:**
- Individual participant listings with narratives
- Cause of death
- Relationship to study intervention
- Timing relative to last dose

**Laboratory Data:**
- Shift tables: Baseline CTCAE grade → Worst post-baseline CTCAE grade
  - For key lab parameters: Hemoglobin, ANC, platelets, creatinine, ALT, AST, bilirubin
- Potentially Clinically Significant (PCS) values: Define thresholds for each parameter
  - Example: Hemoglobin <8 g/dL, ANC <1.0 × 10^9/L, ALT >3× ULN
- Frequency of PCS values by treatment group
- Summary statistics: Mean, SD, change from baseline for continuous lab values
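
A minimal sketch of a shift table for one lab parameter in one arm, assuming values are already graded per CTCAE and that participants without a post-baseline value are excluded. Names and grades are hypothetical.

```python
from collections import Counter


def shift_table(baseline, post_baseline):
    """Count participants by (baseline grade, worst post-baseline grade)."""
    return Counter(
        (grade, max(post_baseline[subject_id]))
        for subject_id, grade in baseline.items()
        if post_baseline.get(subject_id)  # assumed rule: needs >= 1 follow-up value
    )


baseline = {"001": 0, "002": 0, "003": 1, "004": 0}
post_baseline = {"001": [0, 2, 1], "002": [1, 2], "003": [1, 1], "004": []}
table = shift_table(baseline, post_baseline)
print(sorted(table.items()))  # [((0, 2), 2), ((1, 1), 1)]
```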

**Vital Signs:**
- Summary statistics at each time point: Mean, SD
- Change from baseline: Mean change, 95% CI
- Outliers: Frequency of values outside normal ranges (e.g., SBP >180 mmHg, HR >120 bpm)

**ECG/Cardiac Assessments (if applicable):**
- QTc interval: Mean, SD, change from baseline, frequency of QTc >480 ms or increase >60 ms
- LVEF: Mean, SD, change from baseline, frequency of LVEF decline >10% or LVEF <50%
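
A minimal sketch of the cardiac outlier flags, assuming Fridericia correction (QTcF) and reading the LVEF decline as absolute percentage points. Function names and readings are hypothetical.

```python
def qtcf(qt_ms, heart_rate_bpm):
    """Fridericia correction (assumed): QT / RR^(1/3), with RR in seconds."""
    rr_seconds = 60 / heart_rate_bpm
    return qt_ms / rr_seconds ** (1 / 3)


def cardiac_flags(qtc_base, qtc_post, lvef_base, lvef_post):
    return {
        "qtc_over_480": qtc_post > 480,
        "qtc_increase_over_60": qtc_post - qtc_base > 60,
        "lvef_drop_over_10_points": lvef_base - lvef_post > 10,  # assumed absolute
        "lvef_below_50": lvef_post < 50,
    }


# Made-up readings: QT 400 ms at 60 bpm, then 420 ms at 80 bpm
base, post = qtcf(400, 60), qtcf(420, 80)
flags = cardiac_flags(base, post, lvef_base=62, lvef_post=54)
print(round(base), round(post))  # 400 462
```

Here a 20 ms rise in raw QT becomes a QTcF increase above 60 ms because heart rate also rose.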

**Device-Related Complications (for devices):**
- Device malfunctions: Frequency and type
- Device-related infections
- Need for device removal or revision
- Comparison to predicate device rates (if available)

**9.4.5 Baseline Descriptive Statistics** (30 lines):

**Table 1: Baseline Characteristics by Treatment Arm**

**Purpose:** Demonstrate comparability of treatment groups at baseline

**Population:** ITT population

**Variables included:**
- Demographics:
  - Age: Mean ± SD, median, range
  - Sex: n (%) Male, Female
  - Race: n (%) for each category (White, Black/African American, Asian, Other)
  - Ethnicity: n (%) Hispanic/Latino, Not Hispanic/Latino
- Disease Characteristics:
  - Disease duration: Mean ± SD, median
  - Disease stage/severity: n (%) for each category
  - Baseline primary endpoint value: Mean ± SD, median
- Prior Treatments:
  - Prior [specific treatment 1]: n (%)
  - Prior [specific treatment 2]: n (%)
  - Number of prior treatments: Mean ± SD, median
- Baseline Efficacy Measures:
  - Baseline values for primary and key secondary endpoints: Mean ± SD for continuous, n (%) for categorical
- Baseline Laboratory Values:
  - Key lab parameters: Mean ± SD

**Presentation:**
- Three columns: Intervention Arm, Control Arm, Total
- Continuous variables: Mean ± SD, median (range)
- Categorical variables: n (%)
- **NO statistical testing between arms**: Baseline comparisons are descriptive only; no p-values presented
- Rationale: Randomization ensures balance; hypothesis testing at baseline is inappropriate

**9.4.6 Planned Interim Analyses** (40 lines):

**If Interim Analyses Planned:**

**Purpose:** [Efficacy/futility/safety monitoring]
**Timing:** [X% enrollment/X months/X events]
**Number:** [1, 2, or more]
**DSMB:** Conducts analyses; investigators/sponsor blinded; recommends continue/modify/terminate

**Methods:**

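**Efficacy:** Group sequential design with O'Brien-Fleming boundaries or a Lan-DeMets alpha-spending function; overall two-sided alpha = 0.05 maintained
**Futility:** Conditional power approach [specify assumed effect: current trend or design alternative]; stop if conditional power < [threshold, e.g., 20%]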
**Safety:** DSMB reviews unblinded data; no formal boundary
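
Conditional power depends heavily on the effect assumed for the remaining data. A sketch using the B-value (Brownian motion) formulation, assuming a fixed final critical value and ignoring any intermediate looks. The function name and interim Z are hypothetical.

```python
from math import sqrt
from statistics import NormalDist

Z = NormalDist()


def conditional_power(z_interim, t, drift=None, z_final=1.96):
    """t: information fraction. drift: expected final Z; None uses the current trend."""
    b_value = z_interim * sqrt(t)
    if drift is None:
        drift = z_interim / sqrt(t)
    expected_final = b_value + drift * (1 - t)
    return Z.cdf((expected_final - z_final) / sqrt(1 - t))


design_drift = Z.inv_cdf(0.975) + Z.inv_cdf(0.80)  # 80% power, two-sided 0.05
trend = conditional_power(0.8, 0.5)  # made-up interim Z = 0.8 at 50% information
design = conditional_power(0.8, 0.5, drift=design_drift)
print(f"{trend:.2f} {design:.2f}")  # 0.12 0.50
```

The same interim result crosses a 20% futility threshold under the current trend but not under the design alternative.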

**Interim Analysis Plan:**

| Analysis | Timing | Info Fraction | Efficacy Boundary | Futility Boundary | Alpha Spent |
|----------|--------|---------------|-------------------|-------------------|-------------|
| Interim 1 | 50% | 0.50 | 3.47 (p=0.001) | <20% | 0.001 |
| Interim 2 | 75% | 0.75 | 2.51 (p=0.012) | <30% | 0.011 |
| Final | 100% | 1.00 | 2.00 (p=0.045) | N/A | 0.045 |

**Impact:** CIs and p-values adjusted for multiple looks; estimates adjusted for early stopping bias if applicable

**Reporting:** If early stop, report reason, results, analyses conducted

---

**If NO Interim Analyses:**
- No formal efficacy/futility analyses; study continues to full enrollment unless safety concerns
- **Safety Monitoring:** Investigators (continuous); DSMB/SMC reviews aggregate data [frequency]; DSMB may recommend termination; operates under charter (Section 10.6)

**9.4.7 Sub-Group Analyses** (50 lines):

**Purpose:** Explore consistency of treatment effect across participant subgroups (hypothesis-generating, not confirmatory)

**Pre-Specified Subgroups:**
1. Age: <65 years vs ≥65 years
2. Sex: Male vs Female
3. Race/Ethnicity: [Specify categories based on enrollment, e.g., White vs Non-White]
4. Baseline disease severity: [Define categories, e.g., Mild vs Moderate/Severe]
5. Disease-specific subgroups:
   - [e.g., Biomarker status: Positive vs Negative]
   - [e.g., Disease stage: Early vs Advanced]
   - [e.g., Prior treatment: Yes vs No]
6. [Additional pre-specified subgroups relevant to intervention and indication]

**Analysis Method:**

**Interaction Tests:**
- Test for subgroup × treatment interaction in regression model
- Model: Outcome = Treatment + Subgroup + Treatment×Subgroup + [Covariates]
- P-value for the interaction term measures the evidence that the treatment effect differs between subgroups; a non-significant result does not establish consistency
- Significance level: P < 0.10 considered suggestive of interaction (more lenient than 0.05 due to low power)
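
For a two-level subgroup, the interaction test can be approximated from the subgroup estimates. This sketch swaps the regression model for a Wald test on the difference in log HRs (or log ORs), assuming independent subgroups and CIs symmetric on the log scale. The function name and estimates are hypothetical.

```python
from math import log, sqrt
from statistics import NormalDist

Z = NormalDist()


def interaction_p(group1, group2):
    """Each group is (ratio estimate, lower 95% limit, upper 95% limit)."""
    width = 2 * Z.inv_cdf(0.975)
    # Recover each log-scale standard error from the CI width
    se1, se2 = (log(upper / lower) / width for _, lower, upper in (group1, group2))
    z = log(group1[0] / group2[0]) / sqrt(se1 ** 2 + se2 ** 2)
    return 2 * (1 - Z.cdf(abs(z)))


# Made-up HRs for age <65 and age >=65
p = interaction_p((0.60, 0.40, 0.90), (0.95, 0.65, 1.39))
print(f"{p:.3f}")  # 0.105
```

One subgroup's CI excludes 1 and the other's does not, yet the interaction does not reach P < 0.10.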

**Forest Plots:**
- Treatment effect estimate (mean difference, OR, or HR) with 95% CI for each subgroup
- Overall treatment effect for comparison
- Visual assessment of consistency

**Interpretation:**
- Subgroup analyses are exploratory and hypothesis-generating
- Not adjusted for multiplicity (multiple subgroups tested)
- Interpret with caution: Risk of false positives
- Consistency assessment: Determine if treatment effect is generally consistent across subgroups
- If interaction p < 0.10: Describe difference and note exploratory nature

**Reporting:**
- Subgroup analyses reported in exploratory analyses section
- Clearly labeled as exploratory
- Limitations acknowledged

**9.4.8 Tabulation of Individual Participant Data** (20 lines):

**All individual participant data will be listed in appendices as participant-level records, separate from the summary tables.**

**Listings Include:**
1. Demographics: Individual participant demographics (ID, age, sex, race, ethnicity, study arm)
2. Adverse Event Listings:
   - All AEs: Every AE for every participant (ID, AE term, start/stop date, severity, relationship, outcome)
   - SAEs: Separate listing for serious AEs
   - AEs Leading to Discontinuation: Separate listing
   - Deaths: Separate listing with narratives
3. Concomitant Medications: All medications taken during study (ID, medication name, dose, route, start/stop date, indication)
4. Laboratory Data: All lab values at all time points (ID, parameter, value, unit, date, normal range, CTCAE grade)
5. Efficacy Endpoints: Individual endpoint values at all time points (ID, endpoint, value, date)
6. Protocol Deviations: All deviations (ID, deviation description, date, impact)

**Sorting:** Listings sorted by treatment group, then subject ID, then visit or date

**Purpose:**
- Support summary tables and analyses
- Available for regulatory inspection
- Enable identification of individual participant patterns

**9.4.9 Exploratory Analyses** (40 lines):

**Purpose:** Generate hypotheses for future studies; not powered or adjusted for multiplicity

**Exploratory Analyses Include:**

1. **Exploratory Endpoints** (from Section 4):
   - [List specific exploratory endpoints]
   - Descriptive statistics and treatment comparisons
   - No formal hypothesis testing

2. **Correlation Analyses:**
   - Correlation between biomarkers and efficacy endpoints
   - Example: "Assess correlation between [biomarker X] levels and primary endpoint response"
   - Methods: Pearson or Spearman correlation, scatter plots

3. **Post-Hoc Subgroup Analyses:**
   - Subgroups not pre-specified in Section 10.4.7
   - Generated based on emerging data patterns
   - Clearly labeled as post-hoc

4. **Responder Analyses:**
   - Define responder criteria: [e.g., "Participants achieving ≥50% improvement in primary endpoint"]
   - Proportion of responders in each treatment arm
   - Characteristics of responders vs non-responders

5. **Dose-Response Analyses (if multiple dose levels):**
   - Assess relationship between dose and efficacy
   - Assess relationship between dose and safety

6. **Longitudinal Analyses:**
   - Trajectory of endpoints over time
   - Mixed models for repeated measures
   - Growth curve analyses

**Methods:**
- Descriptive statistics predominant
- Exploratory modeling
- Graphical displays

**Multiplicity:**
- No adjustment for multiplicity
- Purely hypothesis-generating

**Interpretation:**
- Results interpreted with caution
- Acknowledge exploratory nature and risk of false positives
- Use to inform future research questions

**9.4.10 Missing Data Handling** (30 lines):

**Primary Approach** (choose based on endpoint/design):

**MMRM (Mixed Model for Repeated Measures):** For continuous endpoints with multiple timepoints; uses all observed data without explicit imputation; MAR assumption
**Multiple Imputation:** MICE or similar; 20-50 imputations; combined via Rubin's rules; MAR assumption
**LOCF:** Generally NOT recommended unless field standard; assumes no change after dropout
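
A minimal sketch of Rubin's rules for pooling results after multiple imputation, using the original large-sample degrees of freedom (small trials may prefer the Barnard-Rubin adjustment). The function name is hypothetical, and five made-up imputations stand in for the 20-50 recommended.

```python
from math import inf, sqrt
from statistics import mean, variance


def rubin_pool(estimates, std_errors):
    """Returns (pooled estimate, pooled SE, degrees of freedom)."""
    m = len(estimates)
    within = mean(se ** 2 for se in std_errors)
    between = variance(estimates)  # sample variance across imputations
    inflation = (1 + 1 / m) * between
    df = (m - 1) * (1 + within / inflation) ** 2 if inflation > 0 else inf
    return mean(estimates), sqrt(within + inflation), df


estimate, se, df = rubin_pool([2.0, 2.4, 2.2, 2.6, 1.8], [0.5] * 5)
print(f"{estimate:.2f} {se:.3f} {df:.0f}")  # 2.20 0.608 38
```

The pooled SE exceeds the per-imputation SE of 0.5 because it carries the uncertainty from the missing values, which single imputation methods such as LOCF omit.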

**Rationale:** [Justify method based on expected patterns and literature]

**Sensitivity Analyses:**

1. **Complete Case:** Observed outcomes only (MCAR assumption)
2. **Worst-Case:** Intervention = worst, Control = best (conservative)
3. **Best-Case:** Intervention = best, Control = worst (optimistic)
4. **Tipping Point:** Identify assumptions that would change conclusions
5. **Pattern-Mixture:** Model outcomes by missingness pattern (if potentially informative)
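
For a binary endpoint, a tipping point analysis can enumerate every combination of outcomes among missing participants; the worst-case and best-case analyses are corners of that grid. A sketch assuming a pooled two-proportion z-test, with hypothetical names and counts.

```python
from math import sqrt
from statistics import NormalDist


def tipping_boundary(resp_t, miss_t, n_t, resp_c, miss_c, n_c, alpha=0.05):
    """For each count of responders among missing controls, return the fewest
    responders among missing treated that keeps the result significant in
    favor of treatment (None if no count does)."""
    critical = NormalDist().inv_cdf(1 - alpha / 2)

    def z(x_t, x_c):
        pooled = (x_t + x_c) / (n_t + n_c)
        se = sqrt(pooled * (1 - pooled) * (1 / n_t + 1 / n_c))
        return (x_t / n_t - x_c / n_c) / se

    return {
        add_c: next((add_t for add_t in range(miss_t + 1)
                     if z(resp_t + add_t, resp_c + add_c) > critical), None)
        for add_c in range(miss_c + 1)
    }


# Made-up trial, 100 per arm: 60 treated responders (10 missing), 45 control (8 missing)
boundary = tipping_boundary(60, 10, 100, 45, 8, 100)
print(boundary[0], boundary[2], boundary[8])  # 0 1 7
```

The clinical question is then whether the combinations that overturn the result are plausible.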

**Missing Covariates:** Complete case (if few) OR multiple imputation

**Dropouts:** Compare time to discontinuation (KM, log-rank), tabulate reasons, assess if differential dropout suggests informative missingness

**Reporting:** Describe patterns, report n (%) missing, reasons by arm, sensitivity results, impact on conclusions

---

### Section 10: SUPPORTING DOCUMENTATION AND OPERATIONAL CONSIDERATIONS (400 lines)

#### 10.1 Informed Consent Process (50 lines):

**Documents:** ICF for adults; assent for minors (if <18 years); optional consents (future specimen/data use, genetic research)

**Procedures:**
- **Who:** PI or qualified trained designee
- **When:** Before study-specific procedures; adequate time to review
- **Language:** Participant's native language; 8th grade reading level; avoid jargon
- **Process:** Verbal explanation, written ICF, time to review (≥24 hrs if possible), questions answered, emphasize voluntary participation and withdrawal rights

**Key Elements (21 CFR 50.25):** Research purpose, duration, procedures, experimental nature, risks/discomforts, benefits, alternatives, confidentiality, compensation (if applicable), voluntary participation, withdrawal rights, contact information

**Documentation:** Signed/dated by participant (or LAR) and person obtaining consent; original in study records, copy to participant, documented in medical record

**Re-Consent:** If protocol amended with new risks, re-consent required; amended ICF submitted to IRB; currently enrolled and new participants sign updated form

**Compliance:** 21 CFR Part 50, ICH-GCP E6(R2), IRB requirements, HIPAA Authorization (US studies)

#### 10.2 Study Discontinuation and Closure (50 lines):

**Circumstances for Early Study Termination:**
1. Unacceptable safety profile: SAE rate or severity exceeds acceptable risk
2. Futility: Interim analysis demonstrates low probability of achieving study objectives
3. External data: New data from other studies renders study obsolete or unethical
4. Regulatory authority decision: FDA or other regulatory body requests study termination
5. Sponsor decision: Business, financial, or strategic reasons
6. Inadequate enrollment: Unable to enroll sufficient participants within reasonable timeframe

**Procedures Upon Early Termination:**

**Notification:**
- Notify FDA (for IND/IDE studies): Within required timeframe per regulations
- Notify IRB: Immediately, with reason for termination
- Notify participants: Letter sent to all enrolled participants explaining termination
- Notify investigators: All sites notified
- Update ClinicalTrials.gov: Update study status to "Terminated" with reason

**Safety Follow-Up:**
- Enrolled participants: Continue safety follow-up per protocol or abbreviated schedule
- Ongoing AE monitoring: AEs followed to resolution or stabilization
- Final safety assessment: Encourage participants to complete final safety visit

**Data Collection:**
- Collect all data up to termination point
- Complete data entry for available data
- Perform final database lock

**Analysis and Reporting:**
- Analyze all available data
- Final study report prepared
- Report submitted to FDA and IRB
- Results posted on ClinicalTrials.gov (per 42 CFR Part 11 if applicable)

**Study Closure (Planned Completion):**
- Last participant completes last visit
- All data collected and entered
- All queries resolved
- Database locked
- Statistical analysis performed
- Final study report prepared
- Close-out visits at all sites
- Study records archived

#### 10.3 Confidentiality and Privacy (40 lines):

**HIPAA Compliance (if US study):**
- Participants sign HIPAA Authorization for use and disclosure of Protected Health Information (PHI)
- Authorization covers: Use of PHI for research, disclosure to sponsor, disclosure to regulatory authorities, disclosure for safety reporting
- Authorization specifies: Types of PHI to be used, who may use/disclose PHI, purpose, expiration (or statement that no expiration), right to revoke

**Data Protection:**
- Deidentified data: Participants assigned unique subject identification numbers (e.g., "001-001")
- No personal identifiers in study database: No names, addresses, dates of birth (only age), medical record numbers
- Secure data storage: Electronic data stored on password-protected, encrypted servers
- Physical records: Kept in locked filing cabinets in secure area
- Limited access: Only authorized study personnel have access to identifiable data
- Site master log: Links subject ID to identifiable information; kept separately in locked location

**Data Transfer:**
- Data transmitted to sponsor via secure encrypted transmission
- No PHI included in routine data transmissions
- Identifiable data (e.g., for SAE reporting) sent via secure methods

**GDPR Compliance (if EU participants or sites):**
- Data processing per General Data Protection Regulation (GDPR) requirements
- Data Processing Agreement between sponsor and sites
- Participant rights: Access to data, rectification, erasure (right to be forgotten; limited where trial data must be retained by law), data portability, restriction of processing
- Legal basis for processing: Participant consent, legal obligations (regulatory requirements)
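- Data retention: Specify retention period (per ICH-GCP E6(R2): minimum 2 years after last marketing approval or formal discontinuation of development; longer where regulations require, e.g., 25 years for the trial master file under EU Regulation 536/2014)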
- Data Protection Officer: Appointed if required

**Confidentiality Breach:**
- Report to sponsor, IRB, and participants (if identifiable)
- Mitigation measures implemented
- Report to relevant authorities (OCR for HIPAA, supervisory authority for GDPR)

#### 10.4 Future Use of Stored Specimens and Data (30 lines):

**Optional Consent for Future Research:**
- Separate section in ICF or separate consent form
- Participants may consent to study but decline future use
- Voluntary: No impact on study participation if declined

**Future Research Uses:**
- Biospecimens (blood, tissue, other samples) may be stored for future research
- Types of future research: Unspecified at this time; may include genetic/genomic research, biomarker discovery, other exploratory research
- Identifiability: Specimens coded or deidentified
- Sharing: Specimens may be shared with other researchers (academic, commercial)
- Commercial use: Potential for commercial use; no financial benefit to participant
- Results: Future research results not returned to participants (unless clinically actionable and IRB approved)

**Storage:**
- Duration: Specify (e.g., "Specimens stored for up to 15 years" or "indefinitely")
- Location: Biorepository or sponsor facility
- Destruction: Participant may request specimen destruction at any time

**Re-Contact:**
- Participant may be re-contacted for additional studies if consented
- Contact information kept separately from specimens

**Withdrawal:**
- Participant may withdraw consent for future use at any time
- Specimens destroyed upon request
- Data already generated from specimens may be retained

#### 10.5 Key Roles and Study Governance (40 lines):

**Sponsor:** Overall oversight; regulatory submissions (IND/IDE, safety/annual reports, amendments); funding; monitoring/QA; data management (eCRF, database); safety reporting; study supplies; site support; closeout (final report, results posting, archiving)

**Principal Investigator (PI):** Conduct study per protocol; regulatory compliance (21 CFR 50, 56, 312/812, ICH-GCP); IRB submissions/approvals; informed consent; participant safety/AE management; SAE reporting (sponsor within 24 hrs, IRB per timeline); data accuracy; staff supervision/training; study supplies accountability; available for FDA inspections; protocol deviation reporting

**Medical Monitor (if applicable):** Safety oversight; SAE review/causality; dosing decisions; stopping rule evaluation (if no DSMB); protocol questions; emergency unblinding authority; safety report assistance

**Biostatistician:** Write SAP; review/validate sample size; generate randomization schedule; perform analyses; interim analyses (if planned); prepare statistical sections; support regulatory submissions

**Steering Committee (if applicable):** Protocol design/amendments; study oversight; publication/authorship decisions; members: PI, sponsor, KOLs, biostatistician

**DSMB:** See Section 10.6

#### 10.6 Safety Oversight (50 lines):

**For DEVICES (21 CFR 812):**

**IDE Classification:**
- **Significant Risk (SR):** Implants, life-support, or substantial diagnostic/therapeutic importance → Full IDE (FDA+IRB approval, investigational labeling, annual FDA reports, safety reports)
- **Non-Significant Risk (NSR):** Doesn't meet SR criteria → Abbreviated IDE (IRB approval only, FDA may audit)

**Approval Process:**
- SR: IDE to FDA (30-day review) → IRB approval → Study begins
- NSR: IRB approval with NSR determination → Study begins

**Device Classification:** Class III (usually SR, requires PMA); Class II (SR or NSR); Class I (usually exempt unless SR)

**Predicate Safety (510(k) pathway):** Leverage predicate device safety data, justify similar profile

---

**For DRUGS (21 CFR 312):**

**IND Requirements:**
- Phase [2 or 3]; IND submission to FDA (30-day review, may proceed if no hold)
- IRB approval, informed consent (21 CFR 50)
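- Safety reporting (21 CFR 312.32, calendar days): 15-day (serious and unexpected suspected adverse reactions), 7-day (unexpected fatal or life-threatening suspected adverse reactions)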
- Annual reports: Safety, progress, amendments, IB updates
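
A minimal sketch of the expedited reporting logic for a single case, assuming the 7-day clock starts at the sponsor's initial receipt and the 15-day clock starts when the sponsor determines the case is reportable. It omits other reportable findings (e.g., aggregate analyses) and weekend or holiday handling. Names and dates are hypothetical.

```python
from datetime import date, timedelta


def ind_deadlines(received, determined, serious, unexpected,
                  suspected_reaction, fatal_or_life_threatening):
    """Hypothetical helper: expedited IND safety report due dates (calendar days)."""
    if not (serious and unexpected and suspected_reaction):
        return {}  # not expedited on single-case criteria
    due = {"15-day report": determined + timedelta(days=15)}
    if fatal_or_life_threatening:
        due["7-day notification"] = received + timedelta(days=7)
    return due


due = ind_deadlines(date(2025, 3, 3), date(2025, 3, 4), serious=True, unexpected=True,
                    suspected_reaction=True, fatal_or_life_threatening=True)
print(due["7-day notification"], due["15-day report"])  # 2025-03-10 2025-03-19
```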

---

**For ALL STUDIES:**

**DSMB/SMC:**

**When Required:** High-risk (mortality/morbidity endpoints), serious toxicities, vulnerable populations, blinded trials with interim analyses, large multi-site, NIH-funded (risk-based)

**When Not Required:** Low-risk, short duration, small studies with internal monitoring

**DSMB Structure:** 3-7 independent experts (clinical, biostatistician, ethicist); operates under formal charter

**Meetings:** [Quarterly/semi-annually/annually]; closed sessions (unblinded data), open sessions (blinded data)

**Responsibilities:** Review unblinded safety/efficacy, assess benefit-risk, evaluate stopping rules, recommend continue/modify/terminate

**If No DSMB:** Internal monitoring by medical monitor/sponsor; periodic safety review; IRB reviews at continuing review

**Stopping Rules:**
- **Safety:** Excess SAEs ([threshold-fold increase]), specific Grade 4 toxicities (>[X]%), deaths exceed threshold
- **Futility:** Conditional power <20% (Section 10.4.6)
- **Efficacy:** Crosses pre-specified boundary (Section 10.4.6)

#### 10.7 Clinical Monitoring (40 lines):

**Monitoring Plan:**
- Monitoring approach: On-site monitoring and/or central monitoring
- Risk-based approach: Monitoring intensity based on risk level per FDA guidance "Oversight of Clinical Investigations — A Risk-Based Approach to Monitoring"

**Monitoring Frequency:**
- Site initiation visit: Before first participant enrolled
- Periodic monitoring visits: Frequency based on risk and enrollment rate
  - High-risk: Monthly or quarterly
  - Moderate-risk: Quarterly or semi-annually
  - Low-risk: Semi-annually or annually
- Close-out visit: After last participant completes study

**Monitoring Activities:**
- Regulatory document review: IRB approval, ICFs, CV of PI, training documentation, delegation log
- Informed consent verification: Review process, verify signed consents for sample of participants
- Source data verification (SDV): Compare eCRF data to source documents for accuracy
  - 100% SDV for key data points (primary endpoint, SAEs, eligibility, informed consent)
  - Targeted SDV for other data points (sample of participants)
- Inclusion/exclusion criteria verification: Confirm eligibility for sample of participants
- AE reporting verification: Confirm SAEs reported to sponsor and IRB within required timeframes
- Study intervention accountability: Verify drug/device accountability records
- Protocol compliance: Identify protocol deviations
- Data quality: Review data completeness and quality

**Monitoring Reports:**
- Monitor prepares monitoring visit report after each visit
- Report submitted to sponsor
- Site receives findings and responds to any issues
- Follow-up on corrective actions

**Central Monitoring:**
- Remote data review: Real-time review of eCRF data for quality, consistency, and patterns
- Statistical methods: Detect outliers, unusual patterns, potential fraud
- Risk-based: Focus on key data points

#### 10.8 Quality Assurance and Quality Control (40 lines):

**Quality Assurance (QA) Procedures:**

**Standard Operating Procedures (SOPs):**
- Sponsor SOPs: Cover all aspects of study conduct (monitoring, data management, safety reporting, etc.)
- Site SOPs: Cover site-specific procedures (informed consent, AE reporting, lab processing, etc.)
- Training on SOPs required

**Training:**
- Investigator meeting: All investigators and coordinators attend site initiation meeting
- Protocol training: Detailed training on protocol procedures, eligibility, endpoints, safety
- eCRF training: Training on electronic data capture system
- GCP training: ICH-GCP training required for all study staff
- Device/intervention training: Training on intervention administration (especially for devices)

**Audits:**
- Sponsor audits: Periodic audits of sites by sponsor QA department
- Regulatory inspections: FDA inspections (for cause or routine)
- Audit preparedness: Sites maintain inspection-ready study files

**Quality Control (QC) Procedures:**

**Data Quality:**
- Edit checks: Automated range checks, consistency checks, logic checks in eCRF
- Query management: System generates queries for out-of-range or inconsistent data
- Query resolution: Site responds to queries, provides corrections or explanations
- Data review: Regular data review meetings
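
A minimal sketch of the three edit-check types, each producing a query rather than changing the data. Field names, limits, and rules are hypothetical; real checks are configured in the EDC system.

```python
from datetime import date


def edit_checks(record):
    """Return query messages for one hypothetical eCRF record."""
    queries = []
    # Range check (assumed plausibility limits)
    if not 60 <= record["sbp_mmhg"] <= 250:
        queries.append("SBP out of range; confirm value and unit")
    # Consistency check between related fields
    if record["ae_end"] is not None and record["ae_end"] < record["ae_start"]:
        queries.append("AE end date precedes start date")
    # Logic check: a fatal outcome meets the definition of serious
    if record["ae_outcome"] == "Fatal" and not record["ae_serious"]:
        queries.append("Fatal AE not marked serious")
    return queries


queries = edit_checks({
    "sbp_mmhg": 128,
    "ae_start": date(2025, 5, 10),
    "ae_end": date(2025, 5, 8),
    "ae_outcome": "Fatal",
    "ae_serious": False,
})
print(queries)  # ['AE end date precedes start date', 'Fatal AE not marked serious']
```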

**Protocol Compliance:**
- Protocol deviation tracking: All deviations documented and tracked
- Corrective and preventive actions (CAPA): Implement CAPA for recurring deviations

**Quality Metrics:**
- Define quality metrics: Query rates, deviation rates, enrollment rates, monitoring findings
- Track metrics over time
- Review at study team meetings

**Oversight:**
- Sponsor quality management
- Regular study team meetings to review quality

#### 10.9 Data Handling and Record Keeping (60 lines):

**Data Collection and Management:**

**Electronic Data Capture (EDC):**
- eCRF system: [Specify system name, e.g., "Medidata Rave", "REDCap", or state "TBD"]
- Web-based access: Sites access eCRF via secure web browser
- User access: Role-based access control; unique usernames and passwords
- Training: Sites trained on eCRF before use

**CRF Completion:**
- Timeliness: Data entered within [X] days of visit (e.g., 3-5 business days)
- Accuracy: Data transcribed from source documents accurately
- Completeness: All required fields completed
- Queries: Respond to data queries within [X] days (e.g., 5 business days)

**Query Resolution:**
- System generates automated queries for missing or inconsistent data
- Monitor generates manual queries during monitoring visits
- Site response: Site corrects the data or provides an explanation
- Query closure: Monitor or data manager closes query after review
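
The query workflow can be viewed as a small state machine in which each transition is limited to certain roles. The state, action, and role names are hypothetical, and the `reopen` transition is an added assumption for answers that do not resolve the issue.

```python
# Assumption: names are hypothetical; EDC systems use their own status labels.
# (current state, action) -> (next state, roles allowed to perform the action)
TRANSITIONS = {
    ("open", "respond"): ("answered", {"site"}),
    ("answered", "close"): ("closed", {"monitor", "data_manager"}),
    ("answered", "reopen"): ("open", {"monitor", "data_manager"}),
}


def advance(state: str, action: str, role: str) -> str:
    """Apply one action to a query and return its new state."""
    if (state, action) not in TRANSITIONS:
        raise ValueError(f"cannot {action} a query that is {state}")
    next_state, allowed_roles = TRANSITIONS[(state, action)]
    if role not in allowed_roles:
        raise PermissionError(f"{role} may not {action} a query")
    return next_state


state = advance("open", "respond", "site")
state = advance(state, "close", "monitor")
print(state)  # closed
```

Restricting `close` to the monitor or data manager keeps a site from closing its own query without review.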

**Data Quality Checks:**
- Real-time edit checks during data entry
- Batch edit checks run periodically
- Medical review: Medical monitor reviews safety data
- Statistical review: Biostatistician reviews data for patterns and outliers

**Data Management:**
- Database design: Sponsor data management team designs database
- Database testing: User acceptance testing before go-live
- Data cleaning: Iterative process that continues until the database is clean
- Database lock: Database locked for analysis after all queries are resolved and monitoring is complete

**Source Documentation:**

**Definition of Source Documents:**
- Original records of clinical findings, observations, or activities
- Examples: Medical records, progress notes, lab reports, imaging reports, ECG printouts, device interrogation reports, study-specific worksheets

**Source Data Verification (SDV):**
- Monitor compares eCRF data to source documents
- Verify accuracy, completeness, and consistency
- 100% SDV for key data points; targeted SDV for others
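
A sketch of this split: key fields are always verified and a subset of the rest is selected. Random sampling stands in here for targeted selection, which in practice would follow the monitoring plan's risk criteria. The field names and both functions are hypothetical.

```python
import math
import random

# Assumption: the key-field list is hypothetical; the monitoring plan defines it.
KEY_FIELDS = {"consent_date", "eligibility_met", "primary_endpoint"}


def select_sdv_fields(fields: list[str], fraction: float, seed: int) -> list[str]:
    """All key fields plus a reproducible random sample of the other fields."""
    key = [f for f in fields if f in KEY_FIELDS]
    other = [f for f in fields if f not in KEY_FIELDS]
    sample_size = math.ceil(fraction * len(other))
    return key + random.Random(seed).sample(other, sample_size)


def find_discrepancies(ecrf: dict, source: dict, fields: list[str]) -> dict:
    """Map each mismatched field to its (eCRF value, source value) pair."""
    return {
        f: (ecrf.get(f), source.get(f))
        for f in fields
        if ecrf.get(f) != source.get(f)
    }


ecrf = {"consent_date": "2025-03-01", "primary_endpoint": 12, "height": 170, "weight": 68}
source = {"consent_date": "2025-03-01", "primary_endpoint": 21, "height": 170, "weight": 68}
selected = select_sdv_fields(list(ecrf), fraction=0.5, seed=1)
print(find_discrepancies(ecrf, source, selected))  # {'primary_endpoint': (12, 21)}
```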

**Source Document Requirements:**
- Contemporaneous: Recorded at the time of the event
- Original: First recording of information
- Accurate and complete
- Legible
- Attributable: Signed and dated by person performing/recording procedure
- Traceable to participant: Subject ID included

**Data Security:**

**Electronic Systems:**
- Secure servers: Data stored on secure, password-protected servers
- Encryption: Data encrypted during storage and transmission
- Access controls: Role-based access; unique user IDs
- Audit trails: 21 CFR Part 11 compliant; system logs all data entries, modifications, deletions with user ID and timestamp
- Backups: Regular automated backups; disaster recovery plan
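
The audit-trail requirement amounts to logging who changed what and when, without overwriting earlier entries. A minimal in-memory sketch with hypothetical class names; it shows the shape of the log only and would not by itself meet 21 CFR Part 11.

```python
from dataclasses import dataclass
from datetime import datetime, timezone


@dataclass(frozen=True)  # entries cannot be edited after creation
class AuditEntry:
    user_id: str
    timestamp: datetime
    field_name: str
    action: str
    old_value: object
    new_value: object


class AuditedRecord:
    """Hypothetical record that logs every create, modify, and delete."""

    def __init__(self):
        self._data = {}
        self._trail = []

    def _log(self, user_id, field_name, action, old, new):
        now = datetime.now(timezone.utc)  # UTC avoids cross-site ambiguity
        self._trail.append(AuditEntry(user_id, now, field_name, action, old, new))

    def set(self, user_id, field_name, value):
        action = "modify" if field_name in self._data else "create"
        self._log(user_id, field_name, action, self._data.get(field_name), value)
        self._data[field_name] = value

    def delete(self, user_id, field_name):
        # The deleted value is kept in the trail as old_value.
        self._log(user_id, field_name, "delete", self._data.pop(field_name), None)

    @property
    def trail(self):
        return tuple(self._trail)  # callers receive an immutable copy


record = AuditedRecord()
record.set("crc01", "weight_kg", 68)
record.set("crc01", "weight_kg", 86)
record.delete("dm02", "weight_kg")
print([e.action for e in record.trail])  # ['create', 'modify', 'delete']
```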

**Physical Records:**
- Locked storage: Source documents and regulatory documents stored in locked cabinets
- Restricted access: Only authorized site personnel have access

**Study Records Retention:**

**Duration:**
- Per ICH-GCP: Minimum 2 years after last approval of marketing application or longer per local regulations
- Per FDA (devices, 21 CFR 812.140): 2 years after investigation terminated or concluded
- Per FDA (drugs, 21 CFR 312.62): 2 years after marketing application approved or 2 years after IND closed
- Sponsor specifies exact retention period (typically 15-25 years)
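
When several retention rules apply, the longest one governs. A minimal sketch, assuming the 2-year period runs from the latest applicable trigger date and the sponsor period runs from study close; the function names and dates are hypothetical.

```python
from datetime import date


def add_years(d: date, years: int) -> date:
    try:
        return d.replace(year=d.year + years)
    except ValueError:
        # Feb 29 in a non-leap year: roll forward so records are kept longer.
        return date(d.year + years, 3, 1)


def earliest_destruction_date(
    trigger_dates: list[date], study_close: date, sponsor_years: int
) -> date:
    """Latest of the regulatory minimum and the sponsor-specified period."""
    regulatory = add_years(max(trigger_dates), 2)
    # Assumption: the sponsor period is counted from study close.
    sponsor = add_years(study_close, sponsor_years)
    return max(regulatory, sponsor)


close = date(2026, 6, 30)
approval = date(2029, 1, 15)
print(earliest_destruction_date([close, approval], close, 15))  # 2041-06-30
```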

**What to Retain:**
- Regulatory documents: Protocol, amendments, ICF versions, IRB approvals, FDA correspondence
- Source documents: Medical records, lab reports, imaging
- CRFs: Electronic or paper CRFs
- Monitoring reports
- Safety reports
- Final study report

**Archiving:**
- After study closure, records archived per sponsor procedures
- Sites notified when records may be destroyed

#### 10.10 Protocol Deviations (30 lines):

**Definition:**
- Protocol deviation: Any departure from protocol procedures, inclusion/exclusion criteria, or good clinical practice

**Classification:**

**Major Deviation:**
- Affects participant safety, rights, or welfare
- Affects data integrity or study results
- Examples: Enrollment of ineligible participant, administration of wrong dose, failure to obtain informed consent, failure to report SAE

**Minor Deviation:**
- Does not affect safety, rights, or data integrity
- Examples: Visit conducted outside window (if clinically acceptable), minor documentation error

**Reporting:**
- To sponsor: All deviations reported to sponsor
  - Major deviations: Immediately (within 24 hours)
  - Minor deviations: Routine reporting (with data transmission)
- To IRB: Major deviations reported per IRB requirements (typically within 5-10 days)
- Documentation: Deviation log maintained at site
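
The classification and reporting rules can be combined into a short sketch. It assumes the reporting clocks start when the site becomes aware of the deviation and that the IRB window is in calendar days; the function names and the `irb_days` parameter are hypothetical.

```python
from datetime import datetime, timedelta


def classify(affects_participant: bool, affects_data: bool) -> str:
    """Major if safety/rights/welfare or data integrity is affected."""
    return "major" if affects_participant or affects_data else "minor"


def reporting_deadlines(category: str, aware_at: datetime, irb_days: int = 5) -> dict:
    if category == "minor":
        # Minor deviations go out with routine data transmission.
        return {"sponsor": None, "irb": None}
    # Assumption: clocks start at site awareness; irb_days comes from IRB policy.
    return {
        "sponsor": aware_at + timedelta(hours=24),
        "irb": aware_at + timedelta(days=irb_days),
    }


aware = datetime(2025, 12, 3, 14, 0)
deadlines = reporting_deadlines(classify(True, False), aware)
print(deadlines["sponsor"])  # 2025-12-04 14:00:00
```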

**Management:**
- Root cause analysis: Investigate cause of deviation
- Corrective action: Implement corrective action to prevent recurrence
- Preventive action: Identify and address potential deviations before they occur
- Monitor trends: Track deviation rates; identify systemic issues

**Impact on Analysis:**
- Per-protocol population: Major deviations may exclude participant from PP population (see Section 10.3)

#### 10.11 Publication and Data Sharing Policy (40 lines):

**Authorship:**
- Per International Committee of Medical Journal Editors (ICMJE) criteria:
  1. Substantial contributions to conception/design, data acquisition/analysis/interpretation
  2. Drafting or revising manuscript critically for intellectual content
  3. Final approval of version to be published
  4. Agreement to be accountable for all aspects
- Investigators and key contributors eligible for authorship
- Sponsor representatives may be co-authors if they meet ICMJE criteria

**Publication Timeline:**
- Primary manuscript: Target within 12 months of study completion
- Presentations: Results presented at scientific meetings (oral or poster)
- Secondary manuscripts: Exploratory analyses, subgroup analyses

**Review and Approval:**
- Sponsor review: Sponsor reviews manuscript to ensure accuracy and protect confidential information
- Review period: [X] days (e.g., 30-60 days)
- Sponsor may request delays for patent filing or confidentiality

**Authorship Disputes:**
- Resolved by steering committee or PI

**Data Sharing:**
- Individual Participant Data (IPD): Deidentified IPD may be available upon reasonable request after publication
- Who can access: Qualified researchers
- What data: Deidentified data at participant level
- When: After publication of primary manuscript (typically 6-12 months after publication)
- How: Data use agreement required; request submitted to sponsor
- Why: For meta-analyses, secondary analyses (must specify research question)
- Embargo period: [X] months after publication before data shared

**ClinicalTrials.gov:**
- Results posted per 42 CFR Part 11 (if applicable): Within 1 year of primary completion date
- Includes: Participant flow, baseline characteristics, primary and secondary outcome measures, adverse events

#### 10.12 Conflict of Interest Policy (30 lines):

**Financial Disclosure:**
- Per 21 CFR Part 54 (Financial Disclosure by Clinical Investigators)
- All investigators and sub-investigators disclose financial interests

**Disclosable Financial Interests:**
1. Compensation to investigator where any payment is tied to study outcome
2. Proprietary interest in the product (patent, trademark, copyright, licensing)
3. Equity interest in sponsor (exceeding $50,000)
4. Significant payments of other sorts (exceeding $25,000 annually for services not directly related to study)
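
The four categories can be screened mechanically, as in this sketch. It takes dollar amounts that are already totaled, with payments of other sorts as an annual total. The `Disclosure` fields and function name are hypothetical.

```python
from dataclasses import dataclass


@dataclass
class Disclosure:
    """Hypothetical summary of one investigator's disclosure form."""
    outcome_tied_compensation: bool = False
    proprietary_interest: bool = False
    equity_usd: float = 0.0
    other_payments_usd: float = 0.0  # annual total for services not directly related to study


def disclosable_interests(d: Disclosure) -> list[str]:
    flags = []
    if d.outcome_tied_compensation:
        flags.append("outcome-tied compensation")
    if d.proprietary_interest:
        flags.append("proprietary interest")
    # Thresholds are strict: an amount exactly at the limit is not flagged.
    if d.equity_usd > 50_000:
        flags.append("equity interest")
    if d.other_payments_usd > 25_000:
        flags.append("significant payments of other sorts")
    return flags


form = Disclosure(equity_usd=60_000, other_payments_usd=25_000)
print(disclosable_interests(form))  # ['equity interest']
```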

**Disclosure Process:**
- Investigators complete financial disclosure form annually and at study completion
- Submit to sponsor
- Sponsor maintains disclosure records
- Sponsor submits to FDA with marketing application

**Conflict Management:**
- Sponsor reviews disclosures
- If a potential conflict of interest (COI) is identified: Assess whether it could affect data integrity
- Mitigation strategies:
  - Increased monitoring
  - Independent data verification
  - Exclude investigator from study
  - Disclose COI to IRB and in publications
- IRB may review and approve or require additional mitigation

#### 10.13 Additional Considerations (20-40 lines):

**Study-Specific Operational Details:**
- [Include any study-specific operational considerations not covered elsewhere]
- [Example: Special equipment requirements, special laboratory procedures, biospecimen handling, imaging core lab procedures, centralized assessments]

**Emergency Procedures (if applicable):**
- Emergency contact information for study team (24/7)
- Emergency unblinding procedures (reference Section 7.4)
- Management of medical emergencies related to intervention (reference Section 7.2 or 9.3)

**Special Equipment or Facility Requirements:**
- [Specify if study requires special equipment, facilities, certifications]
- [Example: "Sites must have capability for 24-hour monitoring for first infusion"]

#### 10.14 Abbreviations (30 lines):

**Generate comprehensive abbreviation list in alphabetical order.**

Include all abbreviations used in protocol.

**Format:** Abbreviation | Full Term

**Example abbreviations (generate complete list specific to protocol):**
- AE: Adverse Event
- ALT: Alanine Aminotransferase
- ANC: Absolute Neutrophil Count
- ANCOVA: Analysis of Covariance
- AST: Aspartate Aminotransferase
- BP: Blood Pressure
- CFR: Code of Federal Regulations
- CI: Confidence Interval
- CrCl: Creatinine Clearance
- CRF: Case Report Form
- CT: Computed Tomography
- CTCAE: Common Terminology Criteria for Adverse Events
- DSMB: Data Safety Monitoring Board
- ECG: Electrocardiogram
- eCRF: Electronic Case Report Form
- EDC: Electronic Data Capture
- FDA: Food and Drug Administration
- GCP: Good Clinical Practice
- HIPAA: Health Insurance Portability and Accountability Act
- HR: Hazard Ratio
- ICF: Informed Consent Form
- ICH: International Council for Harmonisation
- IDE: Investigational Device Exemption
- IFU: Instructions for Use
- IND: Investigational New Drug
- IRB: Institutional Review Board
- ITT: Intent-to-Treat
- IV: Intravenous
- LVEF: Left Ventricular Ejection Fraction
- MedDRA: Medical Dictionary for Regulatory Activities
- MMRM: Mixed Model for Repeated Measures
- MRI: Magnetic Resonance Imaging
- OR: Odds Ratio
- PD: Pharmacodynamics
- PI: Principal Investigator
- PK: Pharmacokinetics
- PMA: Premarket Approval
- PP: Per-Protocol
- PRO: Patient-Reported Outcome
- QTc: Corrected QT Interval
- RCT: Randomized Controlled Trial
- SAE: Serious Adverse Event
- SD: Standard Deviation
- SoA: Schedule of Activities
- SOC: System Organ Class
- SOP: Standard Operating Procedure
- SUSAR: Suspected Unexpected Serious Adverse Reaction
- ULN: Upper Limit of Normal
- WOCBP: Women of Childbearing Potential

[Generate complete list specific to this protocol]
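
Ordering and completeness of the list can be checked with a small script. This sketch sorts case-insensitively (so mixed-case entries such as `eCRF` land in the right place) and uses a rough heuristic, assumed here, that any word with two or more capitals is a candidate abbreviation. Both function names are hypothetical.

```python
import re


def format_list(abbreviations: dict[str, str]) -> list[str]:
    """Return markdown bullets sorted without regard to case."""
    return [f"- {k}: {abbreviations[k]}" for k in sorted(abbreviations, key=str.lower)]


def undefined_terms(text: str, defined: set[str]) -> set[str]:
    """Candidate abbreviations in `text` that are missing from `defined`."""
    missing = set()
    for word in re.findall(r"[A-Za-z]+", text):
        # Assumption: two or more capitals marks a candidate abbreviation.
        if sum(c.isupper() for c in word) < 2 or word in defined:
            continue
        # Accept simple plurals such as "SAEs" when "SAE" is defined.
        if word.endswith("s") and word[:-1] in defined:
            continue
        missing.add(word)
    return missing


terms = {"SOC": "System Organ Class", "SoA": "Schedule of Activities",
         "SAE": "Serious Adverse Event"}
print(undefined_terms("SAEs are entered in the eCRF per the SoA.", set(terms)))  # {'eCRF'}
```

All-caps headings will also be flagged, so the output needs a manual pass.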

---

### Section 11: REFERENCES (60-150 lines)

**Generate 30-60 references organized by category using Step 1 research data.**

#### A. FDA Guidance Documents (5-10 from Step 1):
FDA. [Title]. [Date]. Available at: [URL]
[List guidance documents from Step 1 relevant to indication/intervention]

#### B. Similar Clinical Trials (10-20 from Step 1):
[Authors]. [Title]. [Journal]. [Year];[Vol]:[Pages]. ClinicalTrials.gov Identifier: NCT[number].
[List similar trials from Step 1 that informed protocol design]

#### C. Device-Specific References (IF device - 5-10):
- FDA. [Predicate Device] 510(k) Summary. K[number]. [Date]. Available at: https://www.accessdata.fda.gov/...
- FDA. De Novo Classification Order for [Device]. DEN[number]. [Date]. Available at: https://www.accessdata.fda.gov/...
- FDA. [Device] Classification. Product Code: [ABC]. Available at: https://www.accessdata.fda.gov/scripts/cdrh/cfdocs/cfPCD/classification.cfm
- FDA. Class II Special Controls Guidance: [Device Type]. [Date]. Available at: https://www.fda.gov/...

#### D. Background Literature (10-20):
[Standard citation format - AMA or Vancouver style]
[Key publications on disease, intervention mechanism, prior studies]

#### E. Intervention Documentation (2-5):
- [Manufacturer]. [Drug/Device Name] Investigator's Brochure/IFU. Version [X]. [Date]. [Mark TBD if needed]
- [Manufacturer]. [Device Name] Technical Specifications. [Date]. [Mark TBD if applicable]

#### F. Regulatory References (5-10):
1. FDA. 21 CFR Part 50: Protection of Human Subjects. Available at: https://www.accessdata.fda.gov/scripts/cdrh/cfdocs/cfcfr/CFRSearch.cfm?CFRPart=50
2. FDA. 21 CFR Part 56: Institutional Review Boards. Available at: https://www.accessdata.fda.gov/scripts/cdrh/cfdocs/cfcfr/CFRSearch.cfm?CFRPart=56
3. FDA. 21 CFR Part 312 (Drugs) OR 21 CFR Part 812 (Devices). Available at: https://www.accessdata.fda.gov/scripts/cdrh/cfdocs/cfcfr/...
4. ICH E6(R2): Guideline for Good Clinical Practice. Nov 2016. Available at: https://database.ich.org/sites/default/files/E6_R2_Addendum.pdf
5. WMA Declaration of Helsinki: Ethical Principles for Medical Research Involving Human Subjects. 2013. Available at: https://www.wma.net/policies-post/...
[Additional FDA/EMA guidance relevant to intervention/indication]

---

### Step 5: Create Operations File

Create `waypoints/04_protocol_operations.md` with Sections 8-11 only.

**Procedure:**
1. Generate Section 8 content
2. Generate Section 9 content (using sample size calculation results)
3. Generate Section 10 content
4. Generate Section 11 content
5. Write all sections to new file `waypoints/04_protocol_operations.md`
6. Confirm file creation successful
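
Items 5 and 6 can be sketched as a write followed by a read-back check. The function name and the `sections` mapping (section number to generated markdown) are assumptions; only the output filename comes from this document.

```python
from pathlib import Path

REQUIRED_SECTIONS = (8, 9, 10, 11)


def write_operations_file(sections: dict[int, str], waypoints: Path) -> int:
    """Hypothetical helper: write Sections 8-11 and return the line count."""
    missing = [n for n in REQUIRED_SECTIONS if not sections.get(n, "").strip()]
    if missing:
        raise ValueError(f"missing sections: {missing}")
    body = "\n\n".join(sections[n].strip() for n in REQUIRED_SECTIONS) + "\n"
    path = waypoints / "04_protocol_operations.md"
    path.write_text(body, encoding="utf-8")
    # Read the file back to confirm it holds what was written.
    if path.read_text(encoding="utf-8") != body:
        raise OSError(f"verification failed for {path}")
    return len(body.splitlines())
```

The returned count can fill the `[lines]` placeholder in the summary output.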

**Note:** The final concatenation of all sections is performed in Step 5 of the overall protocol workflow, not in this file-creation step.

### Step 6: Update Protocol Metadata

Update `waypoints/02_protocol_metadata.json`:
- Set `step_4_status` to "completed"
- Add sections 9, 10, 11, 12 to `sections_completed` array
- Update `protocol_status` to "sections_complete" (final concatenation pending)
- Add `waypoint_files` object tracking all protocol section files
- Update notes

**Example:**
```json
{
  "intervention_id": "[from metadata]",
  "intervention_name": "[from metadata]",
  "protocol_version": "1.0 Draft",
  "protocol_date": "[current date]",
  "study_design": "[from Phase 1]",
  "enrollment_target": "[from sample size calculation: adjusted_n_total]",
  "primary_endpoint": "[from Section 4]",
  "duration_months": "[from Phase 1 or generated]",
  "regulatory_pathway": "[IDE or IND]",
  "protocol_status": "sections_complete",
  "waypoint_files": {
    "foundation": "02_protocol_foundation.md",
    "intervention": "03_protocol_intervention.md",
    "operations": "04_protocol_operations.md"
  },
  "step_2_status": "completed",
  "step_3_status": "completed",
  "step_4_status": "completed",
  "sections_completed": [1, 2, 3, 4, 5, 6, 7, 8, 9, 10, 11, 12],
  "sections_pending": [],
  "sample_size_calculated": true,
  "sample_size_n_per_arm": "[from calculation]",
  "sample_size_n_total": "[from calculation]",
  "notes": [
    "DRAFT for planning purposes",
    "All sections (1-12) generated",
    "Final concatenation pending in Step 5",
    "Sample size calculation completed",
    "Requires biostatistician review",
    "Requires clinical expert review",
    "Requires IRB approval",
    "Requires FDA feedback"
  ]
}
```
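
One way to apply the update without losing fields written by earlier steps is a read-modify-write, sketched here. It adds sections 9, 10, 11, 12 to `sections_completed` (as listed above) and leaves `notes` to be edited separately; the function name and parameters are hypothetical.

```python
import json
from pathlib import Path


def mark_step_4_complete(path: Path, n_per_arm: int, n_total: int) -> dict:
    """Hypothetical helper: update the protocol metadata file in place."""
    meta = json.loads(path.read_text(encoding="utf-8"))
    # Set union keeps the update safe to re-run without duplicate entries.
    done = sorted(set(meta.get("sections_completed", [])) | {9, 10, 11, 12})
    meta.update(
        step_4_status="completed",
        protocol_status="sections_complete",
        sections_completed=done,
        sections_pending=[s for s in meta.get("sections_pending", []) if s not in done],
        waypoint_files={
            "foundation": "02_protocol_foundation.md",
            "intervention": "03_protocol_intervention.md",
            "operations": "04_protocol_operations.md",
        },
        sample_size_calculated=True,
        sample_size_n_per_arm=n_per_arm,
        sample_size_n_total=n_total,
    )
    # Write to a temp file, then swap it in, so a crash cannot truncate the original.
    tmp = path.with_suffix(".tmp")
    tmp.write_text(json.dumps(meta, indent=2), encoding="utf-8")
    tmp.replace(path)
    return meta
```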

### Step 7: Update Intervention Metadata

Update `waypoints/intervention_metadata.json`:
- Add "04-protocol-operations" to `completed_steps` array
- Set `protocol_status` to "sections_complete"
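
Because this step may be re-run, the append should not create duplicates. A minimal sketch with a hypothetical function name, assuming `completed_steps` may be absent from the file:

```python
import json
from pathlib import Path


def update_intervention_metadata(path: Path) -> dict:
    """Hypothetical helper: record this step in the intervention metadata."""
    meta = json.loads(path.read_text(encoding="utf-8"))
    steps = meta.setdefault("completed_steps", [])  # create the list if absent
    if "04-protocol-operations" not in steps:
        steps.append("04-protocol-operations")
    meta["protocol_status"] = "sections_complete"
    path.write_text(json.dumps(meta, indent=2), encoding="utf-8")
    return meta
```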

### Step 8: Display Summary

Display concise summary with:
- Intervention name, protocol version, date
- Step 4 completion status
- ALL Sections generated: 1-12
- Operations file created with size
- Sample size calculation results
- DRAFT disclaimer
- Next steps: Proceed to Step 5 for final protocol concatenation

**Example output:**
```
✅ Step 4: Operations and Statistics - COMPLETED
✅ ALL PROTOCOL SECTIONS GENERATED

Intervention: [Name]
Protocol: Version 1.0 Draft (2025-12-03)

📊 Sample Size Calculation:
  • Primary Endpoint: [Endpoint name]
  • Sample Size Per Arm: [n_per_arm]
  • Total Enrollment Target: [adjusted_n_total]
  • Power: [power]%, Alpha: [alpha]

Protocol Status: All 12 Sections Generated
  ✓ Section 1: Statement of Compliance
  ✓ Section 2: Protocol Summary
  ✓ Section 3: Introduction
  ✓ Section 4: Objectives and Endpoints
  ✓ Section 5: Study Design
  ✓ Section 6: Study Population
  ✓ Section 7: Study Intervention
  ✓ Section 8: Discontinuation
  ✓ Section 9: Study Assessments (with AE/SAE reporting)
  ✓ Section 10: Statistical Considerations (with sample size)
  ✓ Section 10: Supporting Documentation and Operations
  ✓ Section 11: References

Files Created/Updated:
  • waypoints/04_protocol_operations.md (NEW: Sections 8-11, ~[lines] lines)
  • waypoints/02_protocol_foundation.md (Sections 1-5)
  • waypoints/03_protocol_intervention.md (Sections 6-7)
  • waypoints/02_protocol_metadata.json (UPDATED)
  • waypoints/02_sample_size_calculation.json (CREATED)
  • waypoints/intervention_metadata.json (UPDATED)

⚠️  DRAFT STATUS: This protocol is preliminary and requires:
  • Biostatistician review and validation of sample size
  • Clinical expert review of all content
  • IRB approval before implementation
  • FDA Pre-Submission or IND/IDE feedback
  • Legal/compliance review

Next Steps:
  1. Proceed to Step 5 to concatenate all sections into final protocol
  2. Review complete protocol after Step 5
  3. Validate sample size calculation with biostatistician
  4. Submit to FDA for Pre-Submission meeting (if applicable)
  5. Submit to IRB for approval
```

## Output Files

**Created:**
- `waypoints/04_protocol_operations.md` (Sections 8-11)
- `waypoints/02_sample_size_calculation.json` (sample size calculation results)

**Updated:**
- `waypoints/02_protocol_metadata.json` (step 4 marked complete, waypoint_files added)
- `waypoints/intervention_metadata.json` (step 4 marked complete)

**Existing (from prior phases):**
- `waypoints/02_protocol_foundation.md` (Sections 1-6 from Step 2)
- `waypoints/03_protocol_intervention.md` (Sections 7-8 from Step 3)

**To be created in Step 5:**
- `waypoints/protocol_complete.md` (Final concatenated protocol with all 12 sections)

## Error Handling

**If Step 3 not completed:**
```
Error: Step 3 must be completed first.
Current status: step_3_status = [status]

Please complete Step 3 to generate intervention details (Sections 7-8) before proceeding to Phase 4.
```

**If protocol section files missing:**
```
Error: Required protocol section files not found.
Expected:
  - waypoints/02_protocol_foundation.md (Phase 2 output)
  - waypoints/03_protocol_intervention.md (Phase 3 output)

Please ensure Phases 2 and 3 are completed before proceeding to Phase 4.
```

**If sample size calculation fails:**
```
Warning: Sample size calculation could not be performed.
Error: [error message]

Falling back to pattern-based approach using similar trials from Phase 1.
⚠️  IMPORTANT: Sample size requires biostatistician review and validation.

Proceeding with protocol generation using enrollment target from similar trials.
```
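
The first two error cases are blocking and can be detected before any content is generated. A minimal sketch, assuming a missing metadata file is treated as "Step 3 not completed"; the function name and message wording are hypothetical.

```python
import json
from pathlib import Path

REQUIRED_FILES = ("02_protocol_foundation.md", "03_protocol_intervention.md")


def check_prerequisites(waypoints: Path) -> list[str]:
    """Hypothetical helper: return blocking errors (empty list means proceed)."""
    errors = []
    meta_path = waypoints / "02_protocol_metadata.json"
    status = None  # assumption: no metadata file means Step 3 has not run
    if meta_path.is_file():
        status = json.loads(meta_path.read_text(encoding="utf-8")).get("step_3_status")
    if status != "completed":
        errors.append(f"Step 3 not completed (step_3_status = {status})")
    for name in REQUIRED_FILES:
        if not (waypoints / name).is_file():
            errors.append(f"missing file: {name}")
    return errors
```

Collecting every error at once lets the user fix all missing inputs in a single pass.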

## Quality Checks

Before finalizing, verify:
- [ ] Sample size calculation completed successfully (or fallback with disclaimer)
- [ ] Section 8 generated with ALL 9 AE/SAE subsections (8.3.1-8.3.9)
- [ ] Section 9 generated with ALL 10 statistical subsections (9.4.1-9.4.10)
- [ ] Sample size section uses actual values from calculation JSON file
- [ ] Section 10 includes all operational subsections
- [ ] Section 11 includes 30-60 references organized by category
- [ ] Content appended successfully to existing protocol draft
- [ ] Protocol metadata updated correctly
- [ ] Intervention metadata updated correctly
- [ ] COMPLETE protocol now contains all 11 sections
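
The two subsection-count items can be partly automated. This sketch assumes each subsection is a markdown heading that begins with its number (for example `#### 8.3.1 ...`); it confirms that headings exist, not that their content is adequate. The function name is hypothetical.

```python
import re

EXPECTED = [f"8.3.{i}" for i in range(1, 10)] + [f"9.4.{i}" for i in range(1, 11)]


def missing_subsections(markdown: str) -> list[str]:
    """Return expected subsection numbers that have no matching heading."""
    missing = []
    for number in EXPECTED:
        # Assumption: heading style is "#... <number>".
        # The trailing \b stops "9.4.1" from matching the heading "9.4.10".
        pattern = rf"^#+\s*{re.escape(number)}\b"
        if not re.search(pattern, markdown, flags=re.MULTILINE):
            missing.append(number)
    return missing


draft = "\n".join(f"#### {n} Title" for n in EXPECTED if n != "9.4.1")
print(missing_subsections(draft))  # ['9.4.1']
```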

## Notes

- **Sample size calculation is interactive**: it requires user input
- Output stays within token limits by covering Sections 8-11 only
- **This step generates the final sections**: all 11 sections now exist but are not yet concatenated
- User must proceed to workflow Step 5 for final protocol concatenation
