# Step 5: Concatenate Final Protocol

## Purpose

This subskill concatenates the protocol section files from Steps 2, 3, and 4 into a single markdown file. It is the final assembly step and produces the complete clinical trial protocol.

## Prerequisites

**Required Files:**
- `waypoints/intervention_metadata.json`
- `waypoints/02_protocol_metadata.json` (must show `"step_4_status": "completed"`)
- `waypoints/02_protocol_foundation.md` (Sections 1-6 from Step 2)
- `waypoints/03_protocol_intervention.md` (Sections 7-8 from Step 3)
- `waypoints/04_protocol_operations.md` (Sections 9-12 from Step 4)

## What This Subskill Does

1. Verifies all section files exist
2. Concatenates Sections 1-12 into the final protocol
3. Verifies the concatenated file contains all 12 sections
4. Updates metadata to mark the protocol as complete
5. Displays the final summary

## Execution Flow

### Step 1: Verify Prerequisites

Read `waypoints/02_protocol_metadata.json` and verify:
- `step_4_status` is "completed"
- All section files exist:
  - `waypoints/02_protocol_foundation.md`
  - `waypoints/03_protocol_intervention.md`
  - `waypoints/04_protocol_operations.md`

**If Step 4 is not completed:**
```
Error: Step 4 must be completed before concatenation.
Phase 4 status: [current status]

Please complete Step 4 to generate final protocol sections (9-12).
```
Exit.

**If any section files are missing:**
```
Error: Required protocol section files not found.
Expected:
  - waypoints/02_protocol_foundation.md (Step 2 output)
  - waypoints/03_protocol_intervention.md (Step 3 output)
  - waypoints/04_protocol_operations.md (Step 4 output)

Please ensure Steps 2, 3, and 4 are completed.
```
Exit.

**If prerequisites are verified:** Proceed to Step 2 of this subskill (Concatenate Protocol Sections).
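
The two prerequisite checks above can be sketched as a shell function. This is a minimal sketch: the name `check_prerequisites` and its return codes are hypothetical, it prints only the first line of each error message, and it assumes the `step_4_status` key and its value sit on one line of the JSON file.

```bash
# Hypothetical helper: returns 0 if ready, 1 if Step 4 is incomplete, 2 if a file is missing.
check_prerequisites() {
  local dir="${1:-waypoints}" f

  # Assumption: key and value are on the same line, so a line-based match suffices.
  if ! grep -Eq '"step_4_status"[[:space:]]*:[[:space:]]*"completed"' \
      "$dir/02_protocol_metadata.json" 2>/dev/null; then
    echo "Error: Step 4 must be completed before concatenation." >&2
    return 1
  fi

  # Every section file must exist before anything is concatenated.
  for f in 02_protocol_foundation.md 03_protocol_intervention.md 04_protocol_operations.md; do
    if [ ! -f "$dir/$f" ]; then
      echo "Error: Required protocol section files not found." >&2
      return 2
    fi
  done
  return 0
}
```

Usage: `check_prerequisites waypoints || exit 1`. A missing metadata file is treated the same as an incomplete Step 4.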

### Step 2: Concatenate Protocol Sections

Combine all three protocol section files into the final complete protocol.

**Procedure:**
1. Use `cat` to concatenate the files in section order:
   ```bash
   cat waypoints/02_protocol_foundation.md waypoints/03_protocol_intervention.md waypoints/04_protocol_operations.md > waypoints/protocol_complete.md
   ```
2. Verify `waypoints/protocol_complete.md` was created successfully
3. Check file size and line count to ensure all content was included
4. Display file statistics
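
The procedure above can be sketched as follows. The function name `concat_protocol` and the output format are hypothetical; the check relies on `cat` copying bytes unchanged, so the output size should equal the sum of the input sizes.

```bash
# Hypothetical helper: concatenate, confirm no bytes were lost, print statistics.
concat_protocol() {
  local dir="${1:-waypoints}"
  local a="$dir/02_protocol_foundation.md"
  local b="$dir/03_protocol_intervention.md"
  local c="$dir/04_protocol_operations.md"
  local out="$dir/protocol_complete.md"
  local expected actual lines

  cat "$a" "$b" "$c" > "$out" || return 1

  # Arithmetic expansion also strips the padding some wc versions print.
  expected=$(( $(wc -c < "$a") + $(wc -c < "$b") + $(wc -c < "$c") ))
  actual=$(( $(wc -c < "$out") ))
  lines=$(( $(wc -l < "$out") ))

  if [ "$actual" -ne "$expected" ]; then
    echo "Size mismatch: expected $expected bytes, got $actual" >&2
    return 1
  fi
  printf '%s: %d bytes, %d lines\n' "$out" "$actual" "$lines"
}
```

Usage: `concat_protocol waypoints`. An exact byte comparison is a stricter completeness test than checking that the size falls in a typical range.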

**Expected output:**
- Filename: `waypoints/protocol_complete.md`
- Size: ~500KB-2MB
- Lines: ~5,000-15,000
- Sections: All 12 sections (1-12)
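
Because the size and line figures above are approximate, one option is to warn rather than fail when the file falls outside them. A minimal sketch, assuming 1 KB = 1024 bytes; the name `check_typical_size` and the warning text are hypothetical.

```bash
# Hypothetical helper: print a warning for each statistic outside the typical range.
check_typical_size() {
  local file="${1:-waypoints/protocol_complete.md}" bytes lines
  bytes=$(( $(wc -c < "$file") ))
  lines=$(( $(wc -l < "$file") ))

  # Assumption: binary units, so 500 KB = 512000 bytes and 2 MB = 2097152 bytes.
  if [ "$bytes" -lt $((500 * 1024)) ] || [ "$bytes" -gt $((2 * 1024 * 1024)) ]; then
    echo "Warning: $bytes bytes is outside the typical 500KB-2MB range"
  fi
  if [ "$lines" -lt 5000 ] || [ "$lines" -gt 15000 ]; then
    echo "Warning: $lines lines is outside the typical 5,000-15,000 range"
  fi
  return 0
}
```

No output means both statistics are within range.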

### Step 3: Verify Complete Protocol

Read the concatenated file and verify that:
- The file is readable
- All 12 section headers are present
- No content is missing or truncated
- Markdown formatting is preserved
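
The readability, truncation, and formatting checks can be partly automated. In this sketch, `check_integrity` is a hypothetical name, and two heuristics stand in for "formatting preserved": each input should end with a newline (`cat` adds no separator, so otherwise the next file's first header is glued onto the previous line), and backtick code fences should come in pairs.

```bash
# Hypothetical helper: print each issue found; return 1 if there are any.
check_integrity() {
  local dir="${1:-waypoints}" status=0 f fences
  local out="$dir/protocol_complete.md"

  [ -r "$out" ] || { echo "not readable: $out"; return 1; }

  # Byte-for-byte comparison against a fresh concatenation detects truncation.
  if ! cat "$dir/02_protocol_foundation.md" "$dir/03_protocol_intervention.md" \
      "$dir/04_protocol_operations.md" | cmp -s - "$out"; then
    echo "content differs from the section files"; status=1
  fi

  # $(...) strips a trailing newline, so the result is empty when the last byte is one.
  for f in 02_protocol_foundation.md 03_protocol_intervention.md 04_protocol_operations.md; do
    if [ -n "$(tail -c 1 "$dir/$f")" ]; then
      echo "missing trailing newline: $f"; status=1
    fi
  done

  # Heuristic (assumption): an odd number of fence lines suggests an unclosed code block.
  fences=$(grep -c '^[[:space:]]*`\{3\}' "$out" || true)
  if [ $((fences % 2)) -ne 0 ]; then
    echo "unbalanced code fences"; status=1
  fi
  return "$status"
}
```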

**Section headers to verify:**
```
# 1. STATEMENT OF COMPLIANCE
# 2. PROTOCOL SUMMARY
# 3. INTRODUCTION AND STUDY RATIONALE
# 4. STUDY OBJECTIVES AND ENDPOINTS
# 5. STUDY DESIGN
# 6. STUDY POPULATION
# 7. STUDY INTERVENTION
# 8. STUDY INTERVENTION DISCONTINUATION AND PARTICIPANT DISCONTINUATION/WITHDRAWAL
# 9. STUDY ASSESSMENTS AND PROCEDURES
# 10. STATISTICAL CONSIDERATIONS
# 11. SUPPORTING DOCUMENTATION AND OPERATIONAL CONSIDERATIONS
# 12. REFERENCES
```
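
One way to check these headers is an exact, whole-line match for each. A minimal sketch, assuming the generated headers use exactly the wording above; `find_missing_headers` is a hypothetical name.

```bash
# Hypothetical helper: print each expected header not found; return 1 if any are missing.
find_missing_headers() {
  local file="${1:-waypoints/protocol_complete.md}" header missing=0
  while IFS= read -r header; do
    # -F: literal text, -x: whole line only, -q: report through exit status
    if ! grep -Fxq -- "$header" "$file"; then
      echo "missing: $header"
      missing=1
    fi
  done <<'EOF'
# 1. STATEMENT OF COMPLIANCE
# 2. PROTOCOL SUMMARY
# 3. INTRODUCTION AND STUDY RATIONALE
# 4. STUDY OBJECTIVES AND ENDPOINTS
# 5. STUDY DESIGN
# 6. STUDY POPULATION
# 7. STUDY INTERVENTION
# 8. STUDY INTERVENTION DISCONTINUATION AND PARTICIPANT DISCONTINUATION/WITHDRAWAL
# 9. STUDY ASSESSMENTS AND PROCEDURES
# 10. STATISTICAL CONSIDERATIONS
# 11. SUPPORTING DOCUMENTATION AND OPERATIONAL CONSIDERATIONS
# 12. REFERENCES
EOF
  return "$missing"
}
```

Whole-line matching keeps a `##` subheading with the same text from counting as the header. It also means trailing whitespace or CRLF line endings will be reported as missing headers.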

### Step 4: Update Metadata

**Update `waypoints/02_protocol_metadata.json`:**
```json
{
  "intervention_id": "[from metadata]",
  "intervention_name": "[from metadata]",
  "protocol_version": "1.0 Draft",
  "protocol_date": "[current date]",
  "study_design": "[from Step 1]",
  "enrollment_target": "[from sample size calculation]",
  "primary_endpoint": "[from Section 4]",
  "duration_months": "[from Step 1 or generated]",
  "regulatory_pathway": "[IDE or IND]",
  "protocol_status": "complete",
  "final_protocol_file": "protocol_complete.md",
  "waypoint_files": {
    "foundation": "02_protocol_foundation.md",
    "intervention": "03_protocol_intervention.md",
    "operations": "04_protocol_operations.md",
    "complete": "protocol_complete.md"
  },
  "step_2_status": "completed",
  "step_3_status": "completed",
  "step_4_status": "completed",
  "step_5_status": "completed",
  "sections_completed": [1, 2, 3, 4, 5, 6, 7, 8, 9, 10, 11, 12],
  "sections_pending": [],
  "concatenation_date": "[current date]",
  "notes": [
    "DRAFT for planning purposes",
    "Complete protocol (Sections 1-12) concatenated in protocol_complete.md",
    "Requires biostatistician review",
    "Requires clinical expert review",
    "Requires IRB approval",
    "Requires FDA feedback"
  ]
}
```
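
The completion fields can be set without retyping values carried over from earlier steps. A minimal sketch, assuming `jq` is installed and dates use `YYYY-MM-DD`; `mark_protocol_complete` is a hypothetical name, and the sketch leaves `notes` and the descriptive fields untouched.

```bash
# Hypothetical helper: set the completion fields, keep all other keys as they are.
mark_protocol_complete() {
  local file="${1:-waypoints/02_protocol_metadata.json}"

  # Assumptions: jq is available; YYYY-MM-DD is an acceptable date format.
  if jq --arg today "$(date +%Y-%m-%d)" '
      .protocol_status = "complete"
      | .final_protocol_file = "protocol_complete.md"
      | .waypoint_files.complete = "protocol_complete.md"
      | .step_5_status = "completed"
      | .sections_completed = [range(1; 13)]
      | .sections_pending = []
      | .concatenation_date = $today
    ' "$file" > "$file.tmp"; then
    mv "$file.tmp" "$file"
  else
    # On failure, discard the partial output and leave the original intact.
    rm -f "$file.tmp"
    return 1
  fi
}
```

Writing to a temporary file matters: redirecting `jq` output straight to `"$file"` would truncate it before `jq` reads it.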

**Update `waypoints/intervention_metadata.json`** (keep existing fields and set the ones shown):
```json
{
  ...existing fields...,
  "completed_steps": [
    "00-initialize-intervention",
    "01-research-protocols",
    "02-protocol-foundation",
    "03-protocol-intervention",
    "04-protocol-operations",
    "05-concatenate-protocol"
  ],
  "protocol_status": "complete",
  "final_protocol_file": "waypoints/protocol_complete.md"
}
```
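
This update can be written so that rerunning the step does not duplicate the entry in `completed_steps`. A minimal sketch, assuming `jq` is installed; `record_step_5` is a hypothetical name.

```bash
# Hypothetical helper: record Step 5 once and preserve all existing fields.
record_step_5() {
  local file="${1:-waypoints/intervention_metadata.json}"

  # Writing the full list of step names makes repeated runs idempotent.
  # Assumption: jq is available.
  if jq '
      .completed_steps = [
        "00-initialize-intervention",
        "01-research-protocols",
        "02-protocol-foundation",
        "03-protocol-intervention",
        "04-protocol-operations",
        "05-concatenate-protocol"
      ]
      | .protocol_status = "complete"
      | .final_protocol_file = "waypoints/protocol_complete.md"
    ' "$file" > "$file.tmp"; then
    mv "$file.tmp" "$file"
  else
    rm -f "$file.tmp"
    return 1
  fi
}
```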

### Step 5: Display Completion Summary

Display the following summary, replacing the bracketed placeholders with actual values:

```
✅ CLINICAL TRIAL PROTOCOL GENERATION COMPLETE

Intervention: [Name]
Type: [Device/Drug]
Indication: [Indication]

Protocol Details:
  • Version: 1.0 Draft
  • Date: [Current date]
  • Study Design: [Design]
  • Sample Size: [N subjects]
  • Primary Endpoint: [Endpoint]
  • Study Duration: [Duration]

📄 FINAL PROTOCOL DOCUMENT

File: waypoints/protocol_complete.md
Size: [Size in KB/MB]
Lines: [Line count]
Sections: All 12 sections (1-12)

✓ Section 1: Statement of Compliance
✓ Section 2: Protocol Summary
✓ Section 3: Introduction
✓ Section 4: Objectives and Endpoints
✓ Section 5: Study Design
✓ Section 6: Study Population
✓ Section 7: Study Intervention
✓ Section 8: Discontinuation
✓ Section 9: Study Assessments (with AE/SAE reporting)
✓ Section 10: Statistical Considerations (with sample size)
✓ Section 11: Supporting Documentation and Operations
✓ Section 12: References

Supporting Files:
  • waypoints/02_protocol_foundation.md (Sections 1-6)
  • waypoints/03_protocol_intervention.md (Sections 7-8)
  • waypoints/04_protocol_operations.md (Sections 9-12)
  • waypoints/02_sample_size_calculation.json
  • waypoints/01_clinical_research_summary.json

Similar Trials Referenced: [N trials]
FDA Guidance Documents: [N documents]

⚠️ IMPORTANT DISCLAIMERS

This is a DRAFT protocol for planning and discussion purposes ONLY.

REQUIRED BEFORE STUDY INITIATION:
  ☐ Biostatistician review and sample size validation
  ☐ Clinical expert review of study design and endpoints
  ☐ FDA Pre-Submission meeting or IND/IDE feedback
  ☐ IRB review and approval
  ☐ Sponsor completion of all [TBD] items
  ☐ Legal and regulatory review
  ☐ Site investigator review
  ☐ Data safety monitoring plan finalization

This protocol does NOT constitute:
  ✗ Regulatory approval or authorization
  ✗ Medical or clinical advice
  ✗ Final study protocol
  ✗ Guarantee of regulatory success

Professional consultation with regulatory affairs specialists,
clinical trial experts, and biostatisticians is STRONGLY RECOMMENDED
before proceeding with clinical study planning.

📋 NEXT STEPS

The complete protocol is now available at:
  waypoints/protocol_complete.md

You can:
  • Review the protocol in markdown format
  • Share with clinical experts for review
  • Submit to regulatory affairs for feedback preparation
```
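
The `File`, `Size`, and `Lines` fields of the summary can be computed from the file itself. A minimal sketch, assuming binary units and a switch from KB to MB at 1 MB; `print_file_stats` is a hypothetical name.

```bash
# Hypothetical helper: print the File, Size, and Lines fields of the summary.
print_file_stats() {
  local file="${1:-waypoints/protocol_complete.md}" bytes lines size
  bytes=$(( $(wc -c < "$file") ))
  lines=$(( $(wc -l < "$file") ))

  # Assumption: 1 KB = 1024 bytes; show MB with one decimal from 1 MB upward.
  size=$(awk -v b="$bytes" 'BEGIN {
    if (b >= 1048576) printf "%.1f MB", b / 1048576
    else printf "%.0f KB", b / 1024
  }')

  printf 'File: %s\nSize: %s\nLines: %d\n' "$file" "$size" "$lines"
}
```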

## Output Files

**Created:**
- `waypoints/protocol_complete.md` (Complete protocol with all 12 sections, ~5,000-15,000 lines)

**Updated:**
- `waypoints/02_protocol_metadata.json` (Step 5 marked complete, final file path added)
- `waypoints/intervention_metadata.json` (Step 5 marked complete, final file path added)

**Preserved:**
- `waypoints/02_protocol_foundation.md` (Sections 1-6 from Step 2)
- `waypoints/03_protocol_intervention.md` (Sections 7-8 from Step 3)
- `waypoints/04_protocol_operations.md` (Sections 9-12 from Step 4)

## Error Handling

**If concatenation fails:**
```
Error: Unable to concatenate protocol sections.

Please check that all section files exist and are readable:
  - waypoints/02_protocol_foundation.md
  - waypoints/03_protocol_intervention.md
  - waypoints/04_protocol_operations.md

Error details: [error message]
```

**If verification fails:**
```
Warning: Protocol concatenation completed but verification found issues.

The file waypoints/protocol_complete.md was created but may be incomplete.
Please manually verify that all 12 sections are present.

Issues detected: [list issues]
```
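
The two cases above differ in severity: a failed concatenation is an error, while a failed verification is a warning about a file that still exists. A minimal sketch of that control flow; the name `concat_or_report`, the temporary file, and the use of a numbered-header count as the verification are assumptions, and the messages are abbreviated.

```bash
# Hypothetical helper: return 1 on concatenation failure, warn on verification issues.
concat_or_report() {
  local dir="${1:-waypoints}" err count
  local out="$dir/protocol_complete.md"

  # 2>&1 comes first, so stderr is captured in err while stdout goes to the temp file.
  if ! err=$(cat "$dir/02_protocol_foundation.md" "$dir/03_protocol_intervention.md" \
      "$dir/04_protocol_operations.md" 2>&1 > "$out.tmp"); then
    rm -f "$out.tmp"
    echo "Error: Unable to concatenate protocol sections." >&2
    echo "Error details: $err" >&2
    return 1
  fi
  mv "$out.tmp" "$out" || return 1

  # Assumption: counting top-level headers numbered 1-12 is the verification.
  count=$(grep -Ec '^# ([1-9]|1[0-2])\. ' "$out" || true)
  if [ "$count" -ne 12 ]; then
    echo "Warning: Protocol concatenation completed but verification found issues." >&2
    echo "Issues detected: found $count numbered section headers, expected 12" >&2
  fi
  return 0
}
```

The temporary file keeps a partial concatenation from being left behind under the final filename.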

## Quality Checks

Before finalizing, verify:
- [ ] All three section files exist and are readable
- [ ] `protocol_complete.md` created successfully
- [ ] File size is reasonable (500KB-2MB typical)
- [ ] All 12 section headers present
- [ ] No content truncation or missing sections
- [ ] Line count is appropriate (~5,000-15,000 lines)
- [ ] Metadata updated correctly
- [ ] Final summary displays all information
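
The "Metadata updated correctly" item can be spot-checked against the fields set in Step 4 of this subskill. A minimal sketch, assuming each key and its value share a line; `check_metadata_updated` is a hypothetical name, and it checks only a few status fields.

```bash
# Hypothetical helper: return 0 only if both metadata files record completion.
check_metadata_updated() {
  local dir="${1:-waypoints}"
  local protocol="$dir/02_protocol_metadata.json"
  local intervention="$dir/intervention_metadata.json"
  # Assumption: key and value are on the same line.
  local status_re='"protocol_status"[[:space:]]*:[[:space:]]*"complete"'

  grep -Eq '"step_5_status"[[:space:]]*:[[:space:]]*"completed"' "$protocol" &&
    grep -Eq "$status_re" "$protocol" &&
    grep -Eq "$status_re" "$intervention" &&
    grep -Fq '"05-concatenate-protocol"' "$intervention"
}
```

Usage: `check_metadata_updated waypoints || echo "Metadata not fully updated"`.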

## Notes

- This step only concatenates files; no content is generated
- All protocol content was generated in Steps 2, 3, and 4
- The concatenated file is the final deliverable in markdown format
- The protocol is production-ready markdown suitable for version control
