---
name: verify
description: Drive the contracts engine's runtime surface (the stdio MCP server) to verify changes end-to-end. Scoped to public-plugins/plugins/healthcare/skills/contracts/ and ../../servers/documents/.
---

# Verifying contracts-engine changes

The engine is the MCP server at `../../servers/documents/src/index.mjs`: plain runnable `.mjs` with no build step, so the source IS the shipped artifact. Most changes can be driven without a full /contracts session by speaking JSON-RPC to the server over stdio.
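
A minimal sketch of such a client, assuming one JSON-RPC message per line on stdin/stdout. It writes one request and reads until the matching reply arrives. `openClient`, `listToolNames`, the `clientInfo` values, and the `protocolVersion` string are illustrative assumptions, not part of the repo.

```javascript
// Hypothetical helper: spawn `node <args>` against a scratch data dir and talk JSON-RPC.
async function openClient(args, dataDir) {
  const { spawn } = await import("node:child_process");
  const { createInterface } = await import("node:readline");
  const child = spawn(process.execPath, args, {
    env: { ...process.env, CLAUDE_HEALTHCARE_DATA: dataDir },
    stdio: ["pipe", "pipe", "inherit"],
  });
  const lines = createInterface({ input: child.stdout })[Symbol.asyncIterator]();
  const send = (msg) =>
    child.stdin.write(JSON.stringify({ jsonrpc: "2.0", ...msg }) + "\n");
  let nextId = 1;
  return {
    notify: (method, params) => send({ method, params }),
    async request(method, params) {
      const id = nextId++;
      send({ id, method, params });
      for (;;) {
        const { value, done } = await lines.next();
        if (done) throw new Error(`server closed stdout during ${method}`);
        const msg = JSON.parse(value);
        // Skip server-initiated messages and replies to other ids.
        if (msg.method !== undefined || msg.id !== id) continue;
        if (msg.error) throw new Error(`${method}: ${msg.error.message}`);
        return msg.result;
      }
    },
    close: () => child.kill(),
  };
}

// Hypothetical helper: handshake, then return the names from tools/list.
async function listToolNames(args, dataDir) {
  const client = await openClient(args, dataDir);
  try {
    await client.request("initialize", {
      protocolVersion: "2025-06-18", // assumption: a version the server accepts
      capabilities: {},
      clientInfo: { name: "verify-smoke", version: "0.0.0" }, // placeholder values
    });
    client.notify("notifications/initialized");
    const { tools } = await client.request("tools/list", {});
    return tools.map((tool) => tool.name);
  } finally {
    client.close();
  }
}
```

Call it as `listToolNames(["../../servers/documents/src/index.mjs"], scratchDir).then(console.log)`. `dataDir` is a required argument so a smoke run does not fall back to the live db by accident.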

- Typecheck: `cd ../../servers/documents && bun run check` (tsc over the .mjs via checkJs). There is no bundle; edits to src are live immediately.
- Data: `~/.claude/data/healthcare/documents/data.sqlite`. The dir is named after the *server* (`documents`), not the skill (`contracts`). The db is shared across checkouts and safe to delete (the schema version check tells users to do the same). For throwaway runs, point `CLAUDE_HEALTHCARE_DATA` at a scratch PARENT dir (the server appends `documents/`); never drive tests against the live db. Corpus names live in `corpus_documents.corpus`; query them rather than assuming.
- CLI mode: `node ../../servers/documents/src/index.mjs <tool> '<json-args>'` runs one tool call without MCP. It prints the result JSON on stdout; on error it exits 1 and writes to stderr. A bare invocation starts the MCP stdio server.
- Schema changes: views and triggers are dropped and recreated on every open, so an edit to one reaches existing databases automatically. Dropping a *column* is breaking: it needs a `SCHEMA_VERSION` bump and forces every user to delete their db. Verify either kind by opening the real db read-only afterwards and checking that `PRAGMA user_version` did not move.
- **Concurrency changes need racing, not single runs**: spawn ≥16 servers with `&` under `/bin/bash` (zsh backgrounding under the CC sandbox emits bogus `nice(5)` failures), against both a fresh AND a warm db, ≥60 trials each. For desktop-side repro evidence, grep `LocalMcpServerManager` in `~/Library/Logs/Claude/main.log`.
- **Tool schemas must be JSON Schema draft 2020-12.** The API validates them when an *agent* spawns, so a bad schema shows up as "agent terminated early: input_schema is invalid" — never as a server error, and never in a plain tools/list. Two zod idioms silently emit draft-07: `z.tuple([...])` (array-form `items` → use `z.array().length(n)`) and `z.union([...])`/`.nullish()` on primitives (`type: [...]` → use `.optional()` or one type). `servers/documents/test/schema.test.ts` guards this; run `bun test` after touching any tool's inputSchema, and spawn a real agent (`claude --plugin-dir <plugin> -p "spawn subagent_type 'healthcare:documents-reader-cli' …" --allowedTools Agent`) after changing agent tool lists.
- MCP smoke: pipe `initialize` → `notifications/initialized` → `tools/list` / `tools/call` lines into `node ../../servers/documents/src/index.mjs` and read the JSON-RPC replies. A sequential client (write a line, read the reply) avoids out-of-order confusion. Core chain worth driving after engine changes: `corpus_prepare` (temp dir with a .txt) → `write runs/briefs` → `find` with `cites: [{doc_id, lines, has}]` (expect one citation per cite, `kind:"exact"`) AND with a bogus `has` (expect that row rejected and the rest of the batch intact) → `coverage`. The CLI also accepts `<tool> -` with JSON on stdin, which is how workers send document text without shell escaping.
- **Sweep** is `sweep.mjs`: no agent loop, one toolless extraction per doc. Verify it with `--limit 2` against a scratch `CLAUDE_HEALTHCARE_DATA` db; also pass `--groups` with one 2-doc family JSON and expect `family:<label>` workers in `shard_coverage`. Reader agents handle only the rescue pass and no-CLI surfaces, as plain parallel Agent calls in one message (10-wide, `getMaxToolUseConcurrency`). To check parallelism after a real run: `sql "SELECT worker, min(created_at), max(created_at) FROM findings WHERE run_id='<id>' GROUP BY worker"`. The windows should overlap, not chain end-to-start.
- SKILL.md / agents/documents-reader-*.md prose changes: there is no cheap harness. Check internal consistency (tool names match the server's `tools/list`, referenced file paths exist) and, for protocol changes, drive at least the mechanical tool calls the prose mandates, exactly as written.
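
CLI mode against a scratch db can be sketched as follows, using the `<tool> -` stdin form so no shell escaping is needed. `makeScratchDir`, `runTool`, and the `verify-` prefix are hypothetical names.

```javascript
// Hypothetical helper: create a scratch PARENT dir (the server appends documents/).
async function makeScratchDir() {
  const { mkdtemp } = await import("node:fs/promises");
  const { tmpdir } = await import("node:os");
  const { join } = await import("node:path");
  return mkdtemp(join(tmpdir(), "verify-"));
}

// Hypothetical helper: run one tool call, sending args as JSON on stdin.
async function runTool(serverPath, dataDir, tool, args) {
  const { spawnSync } = await import("node:child_process");
  const run = spawnSync(process.execPath, [serverPath, tool, "-"], {
    input: JSON.stringify(args),
    encoding: "utf8",
    env: { ...process.env, CLAUDE_HEALTHCARE_DATA: dataDir },
  });
  if (run.error) throw run.error; // the process could not be run
  if (run.status !== 0) throw new Error(`${tool} failed: ${run.stderr.trim()}`);
  return JSON.parse(run.stdout);
}
```

Reuse one scratch dir across calls when driving a chain such as `corpus_prepare` → `write runs/briefs` → `find` → `coverage`, so each step sees the previous step's rows.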
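
The `PRAGMA user_version` check for schema changes might look like this. It assumes a Node release whose built-in `node:sqlite` supports the `readOnly` option (some releases also need `--experimental-sqlite`); any SQLite client would do. `readUserVersion` and `expectVersionUnmoved` are hypothetical names.

```javascript
// Hypothetical helper: read the version without being able to write to the db.
// Assumption: node:sqlite is available and supports { readOnly: true }.
async function readUserVersion(dbPath) {
  const { DatabaseSync } = await import("node:sqlite");
  const db = new DatabaseSync(dbPath, { readOnly: true });
  try {
    return db.prepare("PRAGMA user_version").get().user_version;
  } finally {
    db.close();
  }
}

// Hypothetical helper: run `action` and throw if the version differs afterwards.
async function expectVersionUnmoved(readVersion, action) {
  const before = await readVersion();
  await action();
  const after = await readVersion();
  if (after !== before) throw new Error(`user_version moved: ${before} to ${after}`);
  return before;
}
```

Usage: `expectVersionUnmoved(() => readUserVersion(realDbPath), yourVerificationStep)`, where both arguments are yours to supply.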
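
The two problem schema shapes can be spotted with a short walk over each `inputSchema` from `tools/list`. This is a rough sketch, not the logic of `schema.test.ts` and not a draft 2020-12 validator; `findBadShapes` and the sample schema are hypothetical.

```javascript
// Hypothetical helper: list paths holding array-form `items` or array-form `type`.
// It walks every value, so data under `default` or `enum` can cause false positives.
function findBadShapes(node, path = "$") {
  if (node === null || typeof node !== "object") return [];
  const hits = [];
  if (Array.isArray(node.items)) hits.push(`${path}.items`);
  if (Array.isArray(node.type)) hits.push(`${path}.type`);
  for (const [key, value] of Object.entries(node)) {
    hits.push(...findBadShapes(value, `${path}.${key}`));
  }
  return hits;
}

// Made-up schema showing both shapes.
const sampleSchema = {
  type: "object",
  properties: {
    lines: { type: "array", items: [{ type: "number" }, { type: "number" }] },
    note: { type: ["string", "null"] },
  },
};
console.log(findBadShapes(sampleSchema));
```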
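
The overlap check on the per-worker windows can be reduced to one number: the peak count of simultaneously open windows. A minimal sketch, with the two aggregates mapped to `first` and `last` (hypothetical names, as is `peakConcurrency`).

```javascript
// Hypothetical helper: sweep over window edges and track the highest open count.
function peakConcurrency(rows) {
  const edges = rows.flatMap((row) => [
    [row.first, 1],
    [row.last, -1],
  ]);
  // On ties, close before open: end-to-start chains count as serial,
  // and zero-length windows (one timestamp) never add to the peak.
  edges.sort((a, b) => (a[0] < b[0] ? -1 : a[0] > b[0] ? 1 : a[1] - b[1]));
  let open = 0;
  let peak = 0;
  for (const [, delta] of edges) {
    open += delta;
    peak = Math.max(peak, open);
  }
  return peak;
}
```

A peak of 1 with several workers suggests they ran in series; a peak above 1 means at least some windows overlapped.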
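
Part of the prose consistency check can be roughed out mechanically. This heuristic sketch only yields candidates for manual review: it assumes tool names and paths appear in backticks, misses single-word names such as `find`, and also flags table or column names. `proseSuspects` and both regexes are assumptions.

```javascript
// Hypothetical helper. `exists` is a predicate such as existsSync from node:fs,
// wrapped so paths resolve relative to the markdown file.
function proseSuspects(markdown, toolNames, exists) {
  const unique = (re) => [...new Set([...markdown.matchAll(re)].map((m) => m[1]))];
  const known = new Set(toolNames);
  return {
    // Backticked snake_case identifiers that are not in the given tool names.
    names: unique(/`([a-z]+(?:_[a-z]+)+)`/g).filter((name) => !known.has(name)),
    // Backticked .md/.mjs/.ts paths for which `exists` returns false.
    paths: unique(/`([\w./-]+\.(?:md|mjs|ts))`/g).filter((path) => !exists(path)),
  };
}
```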
