# Contract Reasoning

> See **Security** below before running on real contracts.

Answers questions across a corpus of contract documents with verified citations. You ask in plain English ("which of these contracts let the buyer terminate for convenience, and on what notice?"), and the session you're talking to turns that into a research brief, shows you a plan, and waits for your go. It then reads every contract through tool-less extraction passes that run in parallel (reader agents rescue whatever those passes can't finish), files cited findings into a local SQLite database, and composes the answer in chat from those findings. Every claim carries a quote that was verified against the source document when it was recorded.

The engine is a **local MCP server that ships with the plugin** (`servers/documents/src/index.mjs`). It runs on your machine, owns the database and document extraction, and makes no network calls of its own. All reads and writes flow through its typed tools. (One caveat up front: liteparse's OCR downloads a tesseract language file on first use; see Prerequisites.)

**Run this locally, not in a remote container.** Document parsing is heavy, deliberately local work, and its cache lives on disk. Remote environments (Claude Cowork's cloud sessions, containerized runners) work against both halves of that: their filesystems are wiped between sessions, so every session re-parses the whole corpus from scratch, and their small CPU allocations make OCR of scanned documents take hours instead of minutes. On your own machine the corpus parses once, is cached by content, and every later question starts instantly.
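A minimal sketch of what "cached by content" buys you. The hash key and the cache directory are the sketch's own, and `extract` is a hypothetical stand-in for the expensive parse/OCR step.

```bash
cache_dir=$(mktemp -d)   # stand-in for the on-disk parse cache

# This sketch keys its cache on a hash of the file's bytes. Linux ships sha256sum, macOS ships shasum.
hash_file() {
  if command -v sha256sum >/dev/null 2>&1; then sha256sum "$1"; else shasum -a 256 "$1"; fi | cut -d' ' -f1
}

extract() { cat "$1"; }   # hypothetical stand-in for parsing/OCR

# Parse only when no cache entry exists for these exact bytes.
parse_cached() {
  entry="$cache_dir/$(hash_file "$1").txt"
  if [ -f "$entry" ]; then echo hit; else extract "$1" > "$entry"; echo miss; fi
}

work=$(mktemp -d)
echo 'Net 30 payment terms.' > "$work/a.txt"
cp "$work/a.txt" "$work/renamed.txt"

first=$(parse_cached "$work/a.txt")
second=$(parse_cached "$work/renamed.txt")
echo "$first $second"   # miss hit
```

In this sketch a renamed copy still hits the cache, while a wiped `cache_dir` turns every lookup back into a miss, which is what an ephemeral filesystem does on each session.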

## Prerequisites

- **Node.js ≥ 22.13** on your PATH (the server checks at startup and says so plainly if it's missing or too old). The server runs with no install at all; installing liteparse (below) is only needed for scans and Office formats.
- **[liteparse](https://www.npmjs.com/package/@llamaindex/liteparse)**, installed with `cd <plugin>/servers/documents && npm install`. **Required for scanned PDFs and for any DOCX/XLSX/PPTX file.** It is the only extractor here that can OCR: on a scanned page `pdftotext -layout` returns nothing (measured: 0 characters), so without liteparse that contract is filed as unreadable and drops out of every answer. A corpus of text-layer PDFs works without it. The server looks for it at `$LITEPARSE_PATH`, in its own `node_modules`, or as `lit` on PATH, and reports which one it found in `extractor`.

  (The server's `.npmrc` pins the public npm registry, so the install behaves the same whether or not your global npm config points somewhere else.)

  **OCR is not offline.** The first OCR run downloads a tesseract language file (`eng.traineddata`, ~15 MB) and caches it (`~/Library/Application Support/tesseract-rs/tessdata/` on macOS). On an airgapped host, pre-stage that file and set `TESSDATA_PREFIX`, or extraction of scans will fail with no obvious cause. Text-layer extraction (`lit parse --no-ocr`) needs no network.
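These prerequisites can be checked before the first run. A rough sketch with hypothetical helper names:

```bash
# Succeeds when a version string such as "v22.14.0" is at least 22.13.
node_ok() {
  v=${1#v}
  major=${v%%.*}
  rest=${v#*.}
  minor=${rest%%.*}
  [ "$major" -gt 22 ] || { [ "$major" -eq 22 ] && [ "$minor" -ge 13 ]; }
}

# Prints a liteparse location; $1 is <plugin>/servers/documents.
# Checks the three places listed above.
find_lit() {
  if [ -n "${LITEPARSE_PATH:-}" ]; then
    echo "$LITEPARSE_PATH"
  elif [ -x "$1/node_modules/.bin/lit" ]; then
    echo "$1/node_modules/.bin/lit"
  else
    command -v lit
  fi
}

# Airgapped hosts only: pre-stage eng.traineddata and set TESSDATA_PREFIX.
tessdata_ok() {
  [ -n "${TESSDATA_PREFIX:-}" ]
}
```

For example, `node_ok "$(node --version)" || echo "upgrade Node"`. The server's own startup check and its `extractor` report remain the source of truth.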

## Quick start

**In Claude Code**, install the healthcare plugin:

```
/plugin marketplace add anthropics/healthcare
/plugin install healthcare@healthcare   # plugin-name @ marketplace-name
```

(If you received a tarball or repo path from us, point at that folder instead: `/plugin marketplace add /absolute/path/to/folder-containing-.claude-plugin`.)

**In your terminal**, set up a corpus in whatever project directory you want to work from:

```bash
mkdir -p corpora/mycontracts
cp your-contracts/* corpora/mycontracts/   # .pdf, .docx, .xlsx, .pptx, .txt, .md, .html
```
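Optionally, check whether any of those PDFs will need OCR (and therefore liteparse). A minimal sketch, assuming `pdftotext` is installed; `needs_ocr` is a hypothetical helper, not part of the plugin:

```bash
# Prints each PDF in $1 whose text layer has no non-whitespace characters.
needs_ocr() {
  for pdf in "$1"/*.pdf; do
    [ -f "$pdf" ] || continue   # skip the literal glob when nothing matches
    chars=$(pdftotext -layout "$pdf" - | tr -d '[:space:]' | wc -c)
    if [ "$chars" -eq 0 ]; then echo "$pdf"; fi
  done
}

needs_ocr corpora/mycontracts
```

This only flags fully scanned files; a text-layer PDF with a few scanned pages appended passes the check.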

**Back in Claude Code**, started from that same directory:

```
/contracts which of these have an evergreen renewal clause?
```

The skill ingests your contracts on first use, then shows you a plan (how it interpreted the question, what it will read) and waits for your go. That is the only pause. After you confirm, the reading happens silently and the answer arrives in chat: judgment calls first, then the answer with a quote behind every claim. It then asks for your feedback on the answer, which goes, de-identified, into an observations log you can share with us.

## What's local

This is **single-user, local-only** today:

- State (db, observations log) lives at `~/.claude/data/healthcare/documents/`. It is machine-global, so learned knowledge carries across projects and persists across plugin upgrades. Override the parent dir with `$CLAUDE_HEALTHCARE_DATA` (the server appends `/documents`). The server creates and writes this directory itself, so no sandbox allowlisting is needed.
- If a plugin upgrade changes the schema, the server says so on startup and names the file to delete: `~/.claude/data/healthcare/documents/data.sqlite` (the `parsed/` cache can stay). The corpus re-ingests automatically on the next `/contracts` — there's no migration.
- The contracts must be on the **local filesystem** — the same machine as the server. MCP connectors and other data-access patterns are planned.
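The path rule and the post-upgrade reset can be sketched as follows. The helper names and the `old-db/` folder are hypothetical, and the `-wal`/`-shm` files are SQLite sidecars that exist only if the database runs in WAL mode (not stated here). Stop the server first.

```bash
# The override replaces the parent dir; /documents is always appended.
state_dir() {
  printf '%s/documents\n' "${CLAUDE_HEALTHCARE_DATA:-$HOME/.claude/data/healthcare}"
}

# Moves the database aside (hypothetical old-db/ folder) and leaves parsed/ untouched.
reset_db() {
  dir=$(state_dir)
  mkdir -p "$dir/old-db"
  for f in data.sqlite data.sqlite-wal data.sqlite-shm; do
    if [ -e "$dir/$f" ]; then mv "$dir/$f" "$dir/old-db/"; fi
  done
}

state_dir
```

Moving rather than deleting keeps earlier findings and learned facts on disk, since there is no migration to carry them into the new schema.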

## Choosing an extraction model

The reading passes accept a model override (`--model` on the sweep). We measure every candidate on two adversarial corpora: **paraphrase recall** (what a keyword reader misses: facts written as "carrying charge" instead of "late fee", defined-term indirection, negation traps) and **amendment-chain resolution** (whether the answer avoids asserting a superseded term as current). Every model gets the same rubric, the same corpora, and verified answer keys:

| extraction model | paraphrase recall | chain resolution (family mode) | 500-doc sweep time\* | docs needing rescue | notes |
|---|---|---|---|---|---|
| opus | **100%** | 91% | 389s | **0.2%** | |
| fable | 98% | **93%** | 463s | **0.2%** | |
| sonnet | 84% | 87% | 565s | 9% | reader agents recover the paraphrase gap (96% measured) at ~4× wall-clock |
| haiku | 72% | 88% | 590s | 26% | not recommended: quote rejections trigger retries, and recall misses are invisible to the rescue pass |

\*One machine (18-core laptop), concurrency 32, same 500-document corpus and rubric for every row; the relative shape is the signal, not the absolute seconds. Note the inversion: the "fast" model has the slowest sweep, because weak extraction loses its speed advantage to retry rounds and rescue work.
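To make the percentages concrete, the table's numbers convert to throughput and document counts as below. This assumes the rescue rates were measured on the same 500 documents as the timings.

```bash
# Input columns: model, sweep seconds, percent of docs needing rescue.
# Assumption: the rescue percentage is out of the same 500 documents.
summarize() {
  LC_ALL=C awk -v n=500 '{ printf "%s %.2f docs/s, %.0f rescued\n", $1, n / $2, n * $3 / 100 }'
}

summary=$(printf '%s\n' 'opus 389 0.2' 'fable 463 0.2' 'sonnet 565 9' 'haiku 590 26' | summarize)
echo "$summary"
# opus 1.29 docs/s, 1 rescued
# fable 1.08 docs/s, 1 rescued
# sonnet 0.88 docs/s, 45 rescued
# haiku 0.85 docs/s, 130 rescued
```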

Two lessons the table encodes:

- **Chain resolution is architecture, not model.** Grouping an amendment family into one extraction call lifts every model's chain-resolution rate to ~87–93% and cuts its stale-term trap rate to 0–8%. Per-document reading resolves only 53–64% of chains and asserts a displaced base term in 80–98% of the families that have one (both measured).
- **Paraphrase recall is capability.** Small models read past disguised vocabulary, and no downstream pass can recover what was never extracted.

Default to the strongest model you have for extraction. The citation gate is identical regardless: a quote that isn't in the document is refused, whatever wrote it.
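A toy illustration of why grouping matters, using made-up findings and a "latest effective date wins" rule. That rule is a simplification swapped in for this example; in the sweep, the model resolves supersession by reading the whole family.

```bash
# Hypothetical rows: family|effective date|document|termination notice
findings='vendor-a|2021-01-01|base|30 days
vendor-a|2023-06-01|amendment-1|60 days
vendor-a|2024-02-01|amendment-2|90 days
vendor-b|2022-03-01|base|45 days'

# Per document: every term looks current, including the displaced ones.
per_document=$(printf '%s\n' "$findings" | awk -F'|' '{ print $1 ": " $4 }')

# Per family: order by date and keep the last term (simplifying assumption).
per_family=$(printf '%s\n' "$findings" | sort -t'|' -k1,1 -k2,2 | awk -F'|' '
  NR > 1 && $1 != prev { print prev ": " term }
  { prev = $1; term = $4 }
  END { print prev ": " term }')

echo "$per_family"
# vendor-a: 90 days
# vendor-b: 45 days
```

Read alone, the base contract's "30 days" is a verbatim, citable quote, so a citation check would accept it. Only a reader that sees the amendments can tell it is stale.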

## Security

Contract text is untrusted input. The design limits the blast radius structurally, through what each component is able to call, rather than relying on the model to behave:

- **Paths enter the system in one module** (`servers/documents/src/ingest.mjs`) and only through the two tools that take a directory, `corpus_register` and `corpus_prepare`. Both canonicalize the root (symlinks resolved) and require a real directory. The scan under that root never follows symlinks: every entry is lstat-classified, and anything that isn't a regular file reached through regular directories is reported as excluded, not read. A link named `innocent.txt` in a received folder therefore can't pull another corpus or a credentials file into the database. Every other tool takes names and ids, and internal paths are derived from the corpora table, so text inside a document can't point any tool at a filesystem path.
- **The primary sweep holds no tools at all.** Each document is read by a one-shot extraction session spawned with every tool disabled (`--disallowed-tools "*"`) — it can emit findings and nothing else, and a quote that isn't verbatim in the document is refused at insert. Reader agents run only for the rescue pass and on surfaces without a `claude` CLI.
- **Reader agents get an enumerated tool allowlist, not a wildcard.** They process the untrusted text, so `documents-reader-mcp` is granted exactly five engine tools: `find` and `coverage` (its only writes), plus `doc_search`/`doc_text`/`shard_prompt` for the no-shared-disk path. No `sql`, no `write`, no `drop`, and neither of the two tools that accept a directory. (Until recently this was a `…__*` wildcard that granted all of them; a worker that reads attacker-supplied text should never have held `drop`.) This promise holds only when the plugin's own reader agents spawn, so the sweep instructions now refuse to substitute a general agent if the readers are missing: a substituted agent carries none of these restrictions.
- **A folder can define agents; never run inside one you didn't make.** On current Claude Code, a folder's `.claude/agents/` definitions can claim agent names (including this plugin's), and an agent definition can carry hooks that execute commands. That is a Claude Code-level issue (reported and being addressed there), and no plugin-side setting fully closes it. Until it is closed, never run Claude Code from inside, or `--add-dir`, a folder you received from outside. The documented flow is already the safe one: copy the files, not the folder, into a `corpora/` directory inside your own project (`cp received/*.pdf corpora/deal/`). A recursive folder copy would carry a hidden `.claude/` along; plain files carry no agent definitions, and subfolders aren't scanned for them.
- **The CLI worker is the weaker path, and knowingly so.** `documents-reader-cli` needs a shell to reach the engine, so it gets `Bash(node:*)`. That grant is scoped, so a `curl` or `rm` in a poisoned contract is refused, and the worker has no ToolSearch, so it cannot go find another server. But `node -e` can run anything: the scope raises the cost of an injection without containing it. Prefer the MCP path when you have it, and see the last bullet.
- **The server makes no outbound network connections itself**, and runs without installing anything (liteparse is an exactly-pinned dependency with a committed lockfile, installed only when you need it). Extraction shells out to `lit`/`pdftotext`, which are local — with one exception: liteparse's **OCR** path fetches a ~15 MB tesseract language file (`eng.traineddata`) from a CDN the first time it runs, caching it under `~/Library/Application Support/tesseract-rs/tessdata/` (or the platform equivalent). `--no-ocr` extraction is network-free. Pre-stage that file on an airgapped host; don't assume the extraction step is offline just because the server is.
- **Exact citations verify against `documents.content` at insert time** via schema triggers: a fabricated verbatim quote structurally cannot exist, and citations are immutable after insert. The narrow exception is `judged` citations (non-contiguous evidence like table cells): those are model-attested with a recorded audit reference rather than substring-verified; `citations.kind` records which.
- **Don't run this on a corpus you don't trust.**
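The symlink rule in the first bullet can be approximated with `find`, which by default classifies each entry without following links. This is a sketch of the idea, not the logic in `ingest.mjs`; `scan` and the demo file names other than `innocent.txt` are hypothetical.

```bash
# Runs in a subshell so the cd does not leak. Fails unless $1 is a real directory.
scan() (
  cd -P "$1" || exit 1                                            # resolve the root
  find . -type f | sort | sed 's/^/read /'                        # regular files only
  find . ! -type f ! -type d | sort | sed 's/^/excluded /'        # links, fifos, devices
)

demo=$(mktemp -d)
mkdir "$demo/received" "$demo/elsewhere"
echo secret > "$demo/elsewhere/credentials"
echo terms > "$demo/received/msa.txt"
ln -s "$demo/elsewhere/credentials" "$demo/received/innocent.txt"   # link to a file
ln -s "$demo/elsewhere" "$demo/received/more"                       # link to a directory

result=$(scan "$demo/received")
echo "$result"
# read ./msa.txt
# excluded ./innocent.txt
# excluded ./more
```

A check like this is also useful on a received folder before copying out of it: a plain, non-recursive `cp` follows symlinks, so a link's target would land in the corpus as a regular file.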

## Seeing the full run

The plan and the answer arrive in chat. The answer is composed from verified findings, each fact backed by a quote that was substring-verified at insert (except `judged` citations; see Security). The whole run (findings, citations, judgment calls, learned facts) stays queryable in the database through the `sql` tool; apart from the `parsed/` cache and the observations log, nothing else is written.
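A minimal sketch of what "substring-verified" means, with invented contract text and hypothetical helper names. The engine enforces this in schema triggers, and the normalization it applies for matching (whitespace runs, NBSP, curly-vs-straight quotes, and dashes) is not modeled here.

```bash
# Hypothetical stand-in for documents.content.
content='Either party may terminate on ninety (90) days notice.
Renewal is automatic unless notice is given.'

# Succeeds only if $2 is non-empty and occurs literally inside $1.
# Quoting "$2" in the pattern keeps glob characters such as * literal.
verify_quote() {
  [ -n "$2" ] || return 1
  case "$1" in
    *"$2"*) return 0 ;;
    *) return 1 ;;
  esac
}

check() { if verify_quote "$content" "$1"; then echo accepted; else echo refused; fi; }

check 'ninety (90) days notice'   # accepted
check 'ninety days notice'        # refused: a paraphrase is not verbatim
```

The check proves a quote exists in the document, not that it supports the claim; that part is a judgment call.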

## How it's built

- `SKILL.md`: the whole flow in one file, run by the session the user talks to: bootstrap, plan (with the one confirmation pause), scope, sweep, triage, and the chat answer. **Read or edit this file to understand or change run behavior.**
- `sweep.mjs`: the sweep. It runs one tool-less `claude -p` extraction per document (or per amendment family, via `--groups`, so supersession is resolved where the chain is visible), and its rows are verified through the engine exactly like reader-written ones. Docs it can't finish fall to reader agents via the coverage gap check.
- `../../agents/documents-reader-mcp.md`: the reader agent. It rescues the docs the direct sweep couldn't finish, and does the whole sweep on surfaces with no `claude` CLI. `documents-reader-cli.md` is the same role for the CLI transport (Bash instead of MCP tools, no ToolSearch). Readers are the only subagents in the design, spawned as plain typed Agent calls.
- `../../servers/documents/`: the server source (plain runnable `.mjs`, `node:sqlite`, no build step); `.mcp.json` runs `src/index.mjs` directly. `schema.sql` lives here and defines the tables, views, and triggers; citations verify against `documents.content` at insert time. Bare invocation speaks MCP over stdio; `src/index.mjs <tool> '<json>'` runs one tool call as a CLI, and `<tool> -` reads the JSON from stdin (use a heredoc, so document text needs no shell escaping). `citations.mjs` holds the verification guarantee, `ingest.mjs` the text extraction, and `engine.mjs` the run machinery.
