---
name: doc-extract
description: Extract plain text from a document file (PDF, DOCX, XLSX, PPTX, RTF, or plain text/markdown/HTML). Use when a binary document needs to be turned into text, for example a contract PDF or an EHR DocumentReference attachment. Other skills (fhir) invoke scripts/extract.ts directly; the contracts MCP server bundles its own copy (servers/documents/src/extract.mjs) to stay self-contained, so port fixes to both.
---

# doc-extract

Shared document-to-text extraction. One script, no state: it reads an input file, prints JSON to stdout, and writes nothing to disk. That keeps it PHI-safe (no caches, no temp files); callers own any caching.

## Setup (once)

```bash
cd <this skill dir> && bun install
```

This pulls [liteparse](https://www.npmjs.com/package/@llamaindex/liteparse) (the `lit` bin, used for PDF/DOCX/XLSX/PPTX, OCR included) and [rtf-to-text](https://www.npmjs.com/package/rtf-to-text) (RTF). Without liteparse, PDFs still work via a `pdftotext -layout` fallback if poppler is installed; DOCX, XLSX, and PPTX require liteparse.
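
A minimal sketch of which extractor PDF, DOCX, XLSX, and PPTX files need, handy when a partial install leaves some formats failing. This is not the script's code: `pickMethod`, `Format`, and `Installed` are hypothetical names.

```ts
// Hypothetical types and helper; not exported by scripts/extract.ts.
type Format = "pdf" | "docx" | "xlsx" | "pptx";
type Method = "liteparse" | "pdftotext";

interface Installed {
  liteparse: boolean;
  pdftotext: boolean; // provided by poppler
}

// Returns the extractor expected to handle the format, or null if none is installed.
function pickMethod(format: Format, installed: Installed): Method | null {
  switch (format) {
    case "pdf":
      // PDFs prefer liteparse and fall back to pdftotext.
      if (installed.liteparse) return "liteparse";
      return installed.pdftotext ? "pdftotext" : null;
    default:
      // DOCX, XLSX, and PPTX have no fallback.
      return installed.liteparse ? "liteparse" : null;
  }
}

// A machine with poppler but no `bun install`.
const popplerOnly: Installed = { liteparse: false, pdftotext: true };
console.log(pickMethod("pdf", popplerOnly)); // pdftotext
console.log(pickMethod("docx", popplerOnly)); // null
```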

## Use

```bash
bun <this skill dir>/scripts/extract.ts <input-file> [--content-type <mime>]
```

Output on stdout:

```json
{ "text": "...", "method": "liteparse | pdftotext | rtf-to-text | passthrough", "pages": 12 }
```

- `text` is page-anchored for paged formats: `=== [page N] ===` markers between pages.
- `pages` is the page count, present only when page markers exist.
- `method` is the extractor that actually produced the text (one of the four values shown).
- Format is taken from the file extension; pass `--content-type` (e.g. `application/pdf`) when the file has no useful extension, as with downloaded EHR attachments. Note that liteparse refuses extension-less files, so extension-less PDFs go through the `pdftotext` fallback.
- Errors print `{"error": "..."}` to stderr and exit 1.
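
One way a caller that shells out might handle this contract, as a sketch: build the argument list, then read stdout on success and stderr on failure. `buildArgs`, `parseRun`, and `ExtractResult` are hypothetical names, and treating non-JSON stderr as a raw message is an assumption for failures outside the script (e.g. a missing dependency).

```ts
// Hypothetical caller-side helpers; not exported by scripts/extract.ts.
interface ExtractResult {
  text: string;
  method: "liteparse" | "pdftotext" | "rtf-to-text" | "passthrough";
  pages?: number; // present only when page markers exist
}

// Arguments to pass to `bun`; contentType is for files with no useful extension.
function buildArgs(skillDir: string, file: string, contentType?: string): string[] {
  const args = [`${skillDir}/scripts/extract.ts`, file];
  if (contentType) args.push("--content-type", contentType);
  return args;
}

// Returns the parsed stdout JSON on exit 0; otherwise throws with the stderr message.
function parseRun(exitCode: number, stdout: string, stderr: string): ExtractResult {
  if (exitCode !== 0) {
    let message = stderr.trim();
    try {
      message = JSON.parse(stderr).error ?? message;
    } catch {
      // Assumption: stderr may not be JSON if bun itself failed; keep it raw.
    }
    throw new Error(`doc-extract failed: ${message}`);
  }
  return JSON.parse(stdout) as ExtractResult;
}

// Made-up stdout standing in for a real run.
const result = parseRun(0, '{"text":"hello","method":"passthrough"}', "");
console.log(result.method); // passthrough
```

With `spawnSync("bun", args, { encoding: "utf8" })` from `node:child_process`, pass `status ?? 1`, `stdout`, and `stderr` to `parseRun`.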

## Table caveat

Tables with multiple value columns (option A vs option B, in-tier vs out-of-tier) can come out interleaved line by line in the extracted text: fragments of adjacent cells alternate, and a cell's text can even land mid-sentence inside a neighboring column. Values usually survive, but which column a value belongs to can become ambiguous.

When an answer comes from one column of a multi-column table and the document does not restate the value elsewhere, verify it against the original page before treating it as ground truth. The `=== [page N] ===` anchor in the extracted text tells you which page: pass N to the Read tool's `pages` parameter (e.g. `pages: "37"`) to render just that page to vision instead of the whole document.

## For other skills

If your code is already TypeScript running under bun, import the functions instead of shelling out:

```ts
import { extract, resolveLit } from "../doc-extract/scripts/extract";

const myRoot = "/path/to/your-skill"; // placeholder: your skill's root directory
const lit = resolveLit([myRoot]); // also checks myRoot/node_modules/.bin/lit
const text = extract(lit, "/path/to/file.pdf"); // string | null
```

The contracts skill consumes doc-extract this way; its ingest caching stays on the contracts side.
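
Since callers own caching, one option is an in-memory wrapper that keeps extracted text off disk. This is a sketch, not how the contracts skill caches: `memoizeExtract` is a hypothetical name, and it assumes that files do not change during the process.

```ts
type Extractor = (path: string) => string | null;

// Hypothetical wrapper: caches non-null results in memory only.
function memoizeExtract(extractor: Extractor): (path: string) => string {
  const cache = new Map<string, string>();
  return (path) => {
    // Assumption: the file at `path` does not change while the process runs.
    const hit = cache.get(path);
    if (hit !== undefined) return hit;
    const text = extractor(path);
    // This wrapper throws on a null result rather than caching it.
    if (text === null) throw new Error(`no text extracted from ${path}`);
    cache.set(path, text);
    return text;
  };
}

// Stub extractor that counts calls, standing in for the real one.
let calls = 0;
const getText = memoizeExtract((path) => {
  calls += 1;
  return path.endsWith(".pdf") ? "stub text" : null;
});
getText("a.pdf");
getText("a.pdf");
console.log(calls); // 1
```

To use the real extractor, wrap it as `memoizeExtract((path) => extract(lit, path))`.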
