---
name: fhir-developer-skill
description: >
  FHIR API development guide for building healthcare endpoints. Use when: (1) Creating
  FHIR REST endpoints (Patient, Observation, Encounter, Condition, MedicationRequest),
  (2) Validating FHIR resources and returning proper HTTP status codes and error responses,
  (3) Implementing SMART on FHIR authorization and OAuth scopes, (4) Working with Bundles,
  transactions, batch operations, or search pagination. Covers FHIR R4 resource structures,
  required fields, value sets (status codes, gender, intent), coding systems (LOINC, SNOMED,
  RxNorm, ICD-10), and OperationOutcome error handling.
---

# FHIR Developer Skill

## Quick Reference

### HTTP Status Codes
| Code | When to Use |
|------|-------------|
| `200 OK` | Successful read, update, or search |
| `201 Created` | Successful create (include `Location` header) |
| `204 No Content` | Successful delete |
| `400 Bad Request` | Malformed JSON, wrong resourceType |
| `401 Unauthorized` | Missing, expired, revoked, or malformed token (RFC 6750) |
| `403 Forbidden` | Valid token but insufficient scopes |
| `404 Not Found` | Resource doesn't exist |
| `412 Precondition Failed` | If-Match ETag mismatch (NOT 400!) |
| `422 Unprocessable Entity` | Missing required fields, invalid enum values, business rule violations |
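
The codes that apply to a create request can be chosen by running the checks in order: authentication, authorization, parsing, then validation. A minimal sketch, assuming the token has already been inspected elsewhere; `create_status`, its parameters, and the `find_issues` callback are hypothetical names, not part of any FHIR library.

```python
import json
from typing import Callable

def create_status(token_valid: bool, scope_granted: bool, raw_body: str,
                  expected_type: str, find_issues: Callable[[dict], list]) -> int:
    """Hypothetical helper: pick the status code for a create request."""
    if not token_valid:
        return 401  # Missing, expired, revoked, or malformed token
    if not scope_granted:
        return 403  # Valid token, insufficient scopes
    try:
        body = json.loads(raw_body)
    except json.JSONDecodeError:
        return 400  # Malformed JSON
    if not isinstance(body, dict) or body.get("resourceType") != expected_type:
        return 400  # Not a resource, or the wrong resourceType for this endpoint
    if find_issues(body):
        return 422  # Parsed fine, but failed field or business rule checks
    return 201

# A Patient posted to the Observation endpoint
print(create_status(True, True, '{"resourceType": "Patient"}', "Observation", lambda b: []))  # 400
```

Checking the token first keeps unauthenticated callers from learning anything about validation rules.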

### Required Fields by Resource (FHIR R4)
| Resource | Required Fields | Everything Else |
|----------|-----------------|-----------------|
| Patient | *(none)* | All optional |
| Observation | `status`, `code` | Optional |
| Encounter | `status`, `class` | Optional (including `subject`, `period`) |
| Condition | `subject` | Optional (including `code`, `clinicalStatus`) |
| MedicationRequest | `status`, `intent`, `medication[x]`, `subject` | Optional |
| Medication | *(none)* | All optional |
| Bundle | `type` | Optional |
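
`medication[x]` never appears literally in JSON: in R4 it is sent as either `medicationCodeableConcept` or `medicationReference`. A minimal sketch of a table-driven check that handles this, where `REQUIRED_FIELDS`, `CHOICE_KEYS`, and `missing_required` are hypothetical names:

```python
# Hypothetical lookup mirroring the required-fields table
REQUIRED_FIELDS = {
    "Patient": [],
    "Observation": ["status", "code"],
    "Encounter": ["status", "class"],
    "Condition": ["subject"],
    "MedicationRequest": ["status", "intent", "medication[x]", "subject"],
    "Medication": [],
    "Bundle": ["type"],
}

# JSON property names that can satisfy a choice element
CHOICE_KEYS = {"medication[x]": ("medicationCodeableConcept", "medicationReference")}

def missing_required(resource: dict) -> list[str]:
    """Hypothetical helper: list required fields that are absent or empty."""
    missing = []
    for field in REQUIRED_FIELDS.get(resource["resourceType"], []):
        keys = CHOICE_KEYS.get(field, (field,))
        if not any(resource.get(key) for key in keys):
            missing.append(field)
    return missing

request = {"resourceType": "MedicationRequest", "status": "active",
           "intent": "order", "subject": {"reference": "Patient/123"}}
print(missing_required(request))  # ['medication[x]']
```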

---

## Required vs Optional Fields (CRITICAL)

**Treat a field as required only when its minimum cardinality (the number before `..`) is 1.**

| Cardinality | Required? |
|-------------|-----------|
| `0..1`, `0..*` | NO |
| `1..1`, `1..*` | YES |

**Common mistake**: Making `subject` or `period` required on Encounter. They are 0..1 (optional).
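
Deriving the required list from cardinality strings, rather than hand-picking fields, helps avoid this mistake. A minimal sketch using the Encounter fields named in this guide; `is_required` and `ENCOUNTER_CARDINALITY` are hypothetical names.

```python
def is_required(cardinality: str) -> bool:
    """Hypothetical helper: only the minimum (left of '..') decides requiredness."""
    minimum, _, _ = cardinality.partition("..")
    return int(minimum) >= 1

# Hypothetical subset of Encounter elements, not the full definition
ENCOUNTER_CARDINALITY = {
    "status": "1..1",
    "class": "1..1",
    "subject": "0..1",
    "period": "0..1",
}

required = [name for name, card in ENCOUNTER_CARDINALITY.items() if is_required(card)]
print(required)  # ['status', 'class']
```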

---

## Value Sets (Enum Values)

Invalid enum values must return `422 Unprocessable Entity`.

### Patient.gender
`male | female | other | unknown`

### Observation.status
`registered | preliminary | final | amended | corrected | cancelled | entered-in-error | unknown`

### Encounter.status
`planned | arrived | triaged | in-progress | onleave | finished | cancelled | entered-in-error | unknown`

### Encounter.class (Common Codes)
| Code | Display | Use |
|------|---------|-----|
| `AMB` | ambulatory | Outpatient visits |
| `IMP` | inpatient encounter | Hospital admissions |
| `EMER` | emergency | Emergency department |
| `VR` | virtual | Telehealth |

### Condition.clinicalStatus
`active | recurrence | relapse | inactive | remission | resolved`

### Condition.verificationStatus
`unconfirmed | provisional | differential | confirmed | refuted | entered-in-error`

### MedicationRequest.status
`active | on-hold | cancelled | completed | entered-in-error | stopped | draft | unknown`

### MedicationRequest.intent
`proposal | plan | order | original-order | reflex-order | filler-order | instance-order | option`

### Bundle.type
`document | message | transaction | transaction-response | batch | batch-response | history | searchset | collection`
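
Not every value set is checked the same way. `Patient.gender` is a plain `code` string, while `Condition.clinicalStatus` is a CodeableConcept whose value sits inside `coding`. A minimal sketch covering one of each; `VALUE_SETS` and `invalid_fields` are hypothetical names, and only two of the sets above are included.

```python
CONDITION_CLINICAL = "http://terminology.hl7.org/CodeSystem/condition-clinical"

# Hypothetical lookup: (resourceType, field) -> (system, allowed codes).
# A system of None marks a plain `code` field.
VALUE_SETS = {
    ("Patient", "gender"): (None, ("male", "female", "other", "unknown")),
    ("Condition", "clinicalStatus"): (
        CONDITION_CLINICAL,
        ("active", "recurrence", "relapse", "inactive", "remission", "resolved"),
    ),
}

def invalid_fields(resource: dict) -> list[str]:
    """Hypothetical helper: list present fields whose code is outside the value set."""
    invalid = []
    for (rtype, field), (system, allowed) in VALUE_SETS.items():
        if rtype != resource["resourceType"] or field not in resource:
            continue  # Absent fields are handled by required-field checks
        value = resource[field]
        if system is None:
            ok = value in allowed
        else:
            # At least one coding must match both the system and an allowed code
            codings = value.get("coding", []) if isinstance(value, dict) else []
            ok = any(c.get("system") == system and c.get("code") in allowed for c in codings)
        if not ok:
            invalid.append(f"{rtype}.{field}")
    return invalid

print(invalid_fields({"resourceType": "Patient", "gender": "M"}))  # ['Patient.gender']
```

A non-empty result maps to `422 Unprocessable Entity`.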

---

## Validation Pattern

**Python/FastAPI:**
```python
from fastapi import FastAPI
from fastapi.responses import JSONResponse

app = FastAPI()

def operation_outcome(severity: str, code: str, diagnostics: str):
    return {
        "resourceType": "OperationOutcome",
        "issue": [{"severity": severity, "code": code, "diagnostics": diagnostics}]
    }

VALID_OBS_STATUS = {"registered", "preliminary", "final", "amended",
                    "corrected", "cancelled", "entered-in-error", "unknown"}

@app.post("/Observation", status_code=201)
async def create_observation(data: dict):
    if not data.get("status"):
        return JSONResponse(status_code=422, content=operation_outcome(
            "error", "required", "Observation.status is required"
        ), media_type="application/fhir+json")

    if data["status"] not in VALID_OBS_STATUS:
        return JSONResponse(status_code=422, content=operation_outcome(
            "error", "value", f"Invalid status '{data['status']}'"
        ), media_type="application/fhir+json")
    # ... create resource
```

**TypeScript/Express:**
```typescript
const VALID_OBS_STATUS = new Set(['registered', 'preliminary', 'final', 'amended',
  'corrected', 'cancelled', 'entered-in-error', 'unknown']);

app.post('/Observation', (req, res) => {
  if (!req.body.status) {
    return res.status(422).contentType('application/fhir+json')
      .json(operationOutcome('error', 'required', 'Observation.status is required'));
  }
  if (!VALID_OBS_STATUS.has(req.body.status)) {
    return res.status(422).contentType('application/fhir+json')
      .json(operationOutcome('error', 'value', `Invalid status '${req.body.status}'`));
  }
  // ... create resource
});
```

**Pydantic v2 Models** (use `Literal`, not `const=True`):
```python
from typing import Literal
from pydantic import BaseModel

class Patient(BaseModel):
    resourceType: Literal["Patient"] = "Patient"
    id: str | None = None
    gender: Literal["male", "female", "other", "unknown"] | None = None
```
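
Pydantic reports failures in its own format, so they still need converting to an OperationOutcome. A minimal sketch, assuming error dicts with the `type`, `loc`, and `msg` keys that `ValidationError.errors()` returns; `errors_to_outcome`, the issue-code mapping, and the sample error are hypothetical.

```python
def errors_to_outcome(resource_type: str, errors: list[dict]) -> dict:
    """Hypothetical helper: turn Pydantic v2 error dicts into an OperationOutcome."""
    issues = []
    for err in errors:
        # Build a path such as Patient.name[0].family from the error location
        path = resource_type
        for part in err["loc"]:
            path += f"[{part}]" if isinstance(part, int) else f".{part}"
        issues.append({
            "severity": "error",
            # Assumption: missing fields map to "required", everything else to "value"
            "code": "required" if err["type"] == "missing" else "value",
            "diagnostics": err["msg"],
            "expression": [path],
        })
    return {"resourceType": "OperationOutcome", "issue": issues}

# Hand-written sample with the same keys; real messages come from Pydantic
sample = [{"type": "literal_error", "loc": ("gender",), "msg": "invalid gender"}]
print(errors_to_outcome("Patient", sample)["issue"][0]["expression"])  # ['Patient.gender']
```

FastAPI prefixes request body locations with `"body"`, so drop that first element when converting its `RequestValidationError`.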

---

## Coding Systems (URLs)

| System | URL |
|--------|-----|
| LOINC | `http://loinc.org` |
| SNOMED CT | `http://snomed.info/sct` |
| RxNorm | `http://www.nlm.nih.gov/research/umls/rxnorm` |
| ICD-10 | `http://hl7.org/fhir/sid/icd-10` |
| v3-ActCode | `http://terminology.hl7.org/CodeSystem/v3-ActCode` |
| Observation Category | `http://terminology.hl7.org/CodeSystem/observation-category` |
| Condition Clinical | `http://terminology.hl7.org/CodeSystem/condition-clinical` |
| Condition Ver Status | `http://terminology.hl7.org/CodeSystem/condition-ver-status` |

### Common LOINC Codes (Vital Signs)
| Code | Description |
|------|-------------|
| `8867-4` | Heart rate |
| `8480-6` | Systolic blood pressure |
| `8462-4` | Diastolic blood pressure |
| `8310-5` | Body temperature |
| `2708-6` | Oxygen saturation (SpO2) |
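
A vital sign combines several of these systems in one resource: LOINC for `code`, Observation Category for `category`, and UCUM (`http://unitsofmeasure.org`) for the unit. A minimal sketch for heart rate; `heart_rate_observation`, its parameters, and the sample values are hypothetical.

```python
import json

def heart_rate_observation(patient_id: str, beats_per_minute: int, taken_at: str) -> dict:
    """Hypothetical builder for a heart rate Observation."""
    return {
        "resourceType": "Observation",
        "status": "final",
        "category": [{"coding": [{
            "system": "http://terminology.hl7.org/CodeSystem/observation-category",
            "code": "vital-signs",
        }]}],
        "code": {"coding": [{"system": "http://loinc.org", "code": "8867-4"}],
                 "text": "Heart rate"},
        "subject": {"reference": f"Patient/{patient_id}"},
        "effectiveDateTime": taken_at,
        # `code` holds the UCUM unit; `unit` is the human-readable label
        "valueQuantity": {"value": beats_per_minute, "unit": "beats/minute",
                          "system": "http://unitsofmeasure.org", "code": "/min"},
    }

# Hypothetical sample values
print(json.dumps(heart_rate_observation("123", 72, "2024-01-15T09:30:00Z"), indent=2))
```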

---

## Data Type Patterns

### Coding (direct) vs CodeableConcept (wrapped)

**Coding** - Used by `Encounter.class`:
```json
{"system": "http://terminology.hl7.org/CodeSystem/v3-ActCode", "code": "AMB"}
```

**CodeableConcept** - Used by `Observation.code`, `Condition.code`:
```json
{"coding": [{"system": "http://loinc.org", "code": "8480-6"}], "text": "Systolic BP"}
```

### Reference
```json
{"reference": "Patient/123", "display": "John Smith"}
```

### Identifier
```json
{"system": "http://hospital.example.org/mrn", "value": "12345"}
```

---

## Common Mistakes

| Mistake | Correct Approach |
|---------|------------------|
| Making `subject` or `period` required on Encounter | Both are 0..1 (optional). Only `status` and `class` are required |
| Using CodeableConcept for `Encounter.class` | `class` uses Coding directly: `{"system": "...", "code": "AMB"}` |
| Returning 400 for ETag mismatch | Use `412 Precondition Failed` for If-Match failures |
| Returning 400 for invalid enum values | Use `422 Unprocessable Entity` for validation errors |
| Forgetting Content-Type header | Always set `Content-Type: application/fhir+json` |
| Missing Location header on create | Return `Location: /Patient/{id}` with 201 Created |

---

## Resource Structures

For complete JSON examples of all resources, see **[references/resource-examples.md](references/resource-examples.md)**.

Quick reference for error responses:

```json
{
  "resourceType": "OperationOutcome",
  "issue": [{"severity": "error", "code": "not-found", "diagnostics": "Patient/123 not found"}]
}
```

---

## RESTful Endpoints

```
POST   /[ResourceType]              # Create (returns 201 + Location header)
GET    /[ResourceType]/[id]         # Read
PUT    /[ResourceType]/[id]         # Update
DELETE /[ResourceType]/[id]         # Delete (returns 204)
GET    /[ResourceType]?param=value  # Search (returns Bundle)
GET    /metadata                    # CapabilityStatement
POST   /                            # Bundle transaction/batch
```
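
Search wraps its results in a `searchset` Bundle, and a search with no matches still returns `200 OK` rather than `404`. A minimal sketch without pagination; `searchset`, its parameters, and the base URL are hypothetical.

```python
def searchset(base_url: str, self_url: str, matches: list[dict]) -> dict:
    """Hypothetical helper: wrap all matches in a single-page searchset Bundle."""
    bundle = {
        "resourceType": "Bundle",
        "type": "searchset",
        "total": len(matches),  # Assumption: no paging, so this page holds every match
        "link": [{"relation": "self", "url": self_url}],
    }
    # FHIR JSON does not allow empty arrays, so omit `entry` when nothing matched
    if matches:
        bundle["entry"] = [
            {"fullUrl": f"{base_url}/{r['resourceType']}/{r['id']}",
             "resource": r,
             "search": {"mode": "match"}}
            for r in matches
        ]
    return bundle

BASE = "https://example.org/fhir"  # Hypothetical base URL
result = searchset(BASE, f"{BASE}/Patient?gender=male",
                   [{"resourceType": "Patient", "id": "123", "gender": "male"}])
print(result["entry"][0]["fullUrl"])  # https://example.org/fhir/Patient/123
```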

---

## Conditional Operations

**If-Match** (optimistic locking):
- Client sends: `If-Match: W/"1"`
- Mismatch returns `412 Precondition Failed`

**If-None-Exist** (conditional create):
- Client sends: `If-None-Exist: identifier=http://mrn|12345`
- Match exists: return existing (200)
- No match: create new (201)

---

## Reference Files

For detailed guidance, see:

- **[Resource Examples](references/resource-examples.md)**: Complete JSON structures for Patient, Observation, Encounter, Condition, MedicationRequest, OperationOutcome, CapabilityStatement
- **[SMART on FHIR Authorization](references/smart-auth.md)**: OAuth flows, scope syntax (v1/v2), backend services, scope enforcement
- **[Pagination](references/pagination.md)**: Search result pagination, `_count`/`_offset` parameters, link relations
- **[Bundle Operations](references/bundles.md)**: Transaction vs batch semantics, atomicity, processing order

---

## Implementation Checklist

1. Set `Content-Type: application/fhir+json` on all responses
2. Return `meta.versionId` and `meta.lastUpdated` on resources
3. Return `Location` header on create: `/Patient/{id}`
4. Return `ETag` header: `W/"{versionId}"`
5. Use OperationOutcome for all error responses
6. Validate required fields → 422 for missing
7. Validate enum values → 422 for invalid
8. Return search results as a Bundle with `type: "searchset"`
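
Items 1 to 4 all meet in the create response. A minimal, framework-neutral sketch, assuming UUID ids and a first version of `"1"`; `created_response` is a hypothetical name.

```python
from datetime import datetime, timezone
from uuid import uuid4

def created_response(resource: dict) -> tuple[int, dict, dict]:
    """Hypothetical helper: return (status, headers, body) for a successful create."""
    resource_id = str(uuid4())  # The server assigns the id, ignoring any id in the request
    version = "1"               # Assumption: versions start at "1"
    body = {
        **resource,
        "id": resource_id,
        "meta": {
            **resource.get("meta", {}),
            "versionId": version,
            # lastUpdated is an instant, so it must carry a timezone
            "lastUpdated": datetime.now(timezone.utc).isoformat(timespec="seconds"),
        },
    }
    headers = {
        "Content-Type": "application/fhir+json",
        "Location": f"/{resource['resourceType']}/{resource_id}",
        "ETag": f'W/"{version}"',
    }
    return 201, headers, body

status, headers, body = created_response({"resourceType": "Patient"})
print(status, headers["ETag"])  # 201 W/"1"
```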

---

## Quick Start Script

To scaffold a new FHIR API project with correct Pydantic v2 patterns:

```bash
python scripts/setup_fhir_project.py my_fhir_api
```

This creates a FastAPI project with Pydantic v2 models, OperationOutcome helpers, and Patient CRUD endpoints.
