# FHIR Bundle Operations: Batch vs Transaction

## Table of Contents
- [Key Differences](#key-differences)
- [Transaction Bundle](#transaction-bundle)
- [Batch Bundle](#batch-bundle)
- [Processing Order](#processing-order)

## Key Differences

| Feature | Transaction | Batch |
|---------|-------------|-------|
| Atomicity | **All-or-nothing** | Independent entries |
| Failure handling | Entire bundle fails | Partial success allowed |
| Use case | Related data that must succeed together | Independent operations |
| Response | `transaction-response` Bundle on success; single OperationOutcome on failure | `batch-response` Bundle with per-entry status |

## Transaction Bundle

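All entries succeed together, or all fail. Use it for related data, such as a new Patient and an Observation that references it. An entry that has no server-assigned id yet is identified by a `urn:uuid:` value in `fullUrl`, which other entries can use as a reference.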

**Request:**
```json
{
  "resourceType": "Bundle",
  "type": "transaction",
  "entry": [
    {
      "fullUrl": "urn:uuid:patient-1",
      "resource": {
        "resourceType": "Patient",
        "name": [{"family": "Smith", "given": ["John"]}]
      },
      "request": {
        "method": "POST",
        "url": "Patient"
      }
    },
    {
      "fullUrl": "urn:uuid:observation-1",
      "resource": {
        "resourceType": "Observation",
        "status": "final",
        "code": {"coding": [{"system": "http://loinc.org", "code": "8480-6"}]},
        "subject": {"reference": "urn:uuid:patient-1"}
      },
      "request": {
        "method": "POST",
        "url": "Observation"
      }
    }
  ]
}
```
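
A minimal sketch of building this request in code, generating a fresh UUID for each `fullUrl` and reusing the Patient's value as the Observation's subject. The helpers `post_entry` and `patient_with_observation` are hypothetical names, not part of any FHIR library.

```python
import uuid


def post_entry(resource: dict) -> dict:
    """Hypothetical helper: wrap a resource in a POST entry."""
    return {
        "fullUrl": uuid.uuid4().urn,  # formatted as "urn:uuid:<uuid>"
        "resource": resource,
        "request": {"method": "POST", "url": resource["resourceType"]},
    }


def patient_with_observation(family: str, given: str, loinc_code: str) -> dict:
    """Hypothetical helper: a transaction creating a linked Patient and Observation."""
    patient = post_entry({
        "resourceType": "Patient",
        "name": [{"family": family, "given": [given]}],
    })
    observation = post_entry({
        "resourceType": "Observation",
        "status": "final",
        "code": {"coding": [{"system": "http://loinc.org", "code": loinc_code}]},
        # Point at the Patient entry's placeholder, since it has no id yet.
        "subject": {"reference": patient["fullUrl"]},
    })
    return {
        "resourceType": "Bundle",
        "type": "transaction",
        "entry": [patient, observation],
    }


bundle = patient_with_observation("Smith", "John", "8480-6")
```

POST the serialized Bundle to the server's base URL (not to `/Bundle`, which would store it as a resource) with `Content-Type: application/fhir+json`.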

**Success Response (200 OK):**
```json
{
  "resourceType": "Bundle",
  "type": "transaction-response",
  "entry": [
    {
      "fullUrl": "https://fhir.example.org/Patient/123",
      "response": {
        "status": "201 Created",
        "location": "Patient/123/_history/1",
        "etag": "W/\"1\""
      }
    },
    {
      "fullUrl": "https://fhir.example.org/Observation/456",
      "response": {
        "status": "201 Created",
        "location": "Observation/456/_history/1",
        "etag": "W/\"1\""
      }
    }
  ]
}
```
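
Response entries appear in the same order as the request entries, so a client can pair them by position to learn which id each placeholder received. A minimal sketch, assuming `location` ends in `Type/id` with an optional `/_history/vid` suffix; `assigned_references` and the sample UUID are hypothetical.

```python
def assigned_references(request: dict, response: dict) -> dict:
    """Hypothetical helper: map each request fullUrl to its server reference."""
    if len(request["entry"]) != len(response["entry"]):
        raise ValueError("request and response entry counts differ")
    mapping = {}
    for sent, received in zip(request["entry"], response["entry"]):
        location = received["response"].get("location")
        if location is None or "fullUrl" not in sent:
            continue  # nothing to map for this entry
        # Drop the version suffix, then keep the trailing "Type/id" segments
        # so both relative and absolute locations work.
        unversioned = location.split("/_history/")[0]
        mapping[sent["fullUrl"]] = "/".join(unversioned.split("/")[-2:])
    return mapping


placeholder = "urn:uuid:0c3151bd-1cbf-4d64-b04d-cd9187a4c6e0"  # hypothetical
request = {"entry": [{"fullUrl": placeholder}]}
response = {"entry": [{"response": {"status": "201 Created",
                                    "location": "Patient/123/_history/1"}}]}
ids = assigned_references(request, response)
print(ids[placeholder])  # Patient/123
```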

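**Failure Response (400 Bad Request):** The entire transaction is rolled back and no resource is created. This example shows the result if the Observation had omitted `status`.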
```json
{
  "resourceType": "OperationOutcome",
  "issue": [{
    "severity": "error",
    "code": "required",
    "diagnostics": "Observation.status is required",
    "expression": ["Bundle.entry[1].resource"]
  }]
}
```
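
The all-or-nothing rule can be sketched server-side by staging writes and committing them only after every entry passes. This is a simplified illustration, assuming an in-memory dict as the store, POST-only entries, and a single validation rule; `run_transaction` is a hypothetical name, and reference rewriting is left out.

```python
import uuid


def run_transaction(store: dict, bundle: dict) -> tuple:
    """Hypothetical handler: return (HTTP status, response body)."""
    staged = {}  # writes held back until every entry is valid
    responses = []
    for index, entry in enumerate(bundle["entry"]):
        resource = entry["resource"]
        rtype = resource["resourceType"]
        # Assumed stand-in for full profile validation.
        if rtype == "Observation" and "status" not in resource:
            # Returning here discards `staged`, so the store is unchanged.
            return 400, {
                "resourceType": "OperationOutcome",
                "issue": [{
                    "severity": "error",
                    "code": "required",
                    "diagnostics": "Observation.status is required",
                    "expression": [f"Bundle.entry[{index}].resource"],
                }],
            }
        new_id = str(uuid.uuid4())
        staged[f"{rtype}/{new_id}"] = {**resource, "id": new_id}
        responses.append({"response": {
            "status": "201 Created",
            "location": f"{rtype}/{new_id}/_history/1",
        }})
    store.update(staged)  # commit all writes at once
    return 200, {"resourceType": "Bundle", "type": "transaction-response",
                 "entry": responses}


store = {}
status, body = run_transaction(store, {"entry": [
    {"resource": {"resourceType": "Patient"}},
    {"resource": {"resourceType": "Observation"}},  # missing status
]})
print(status, len(store))  # 400 0
```

A real server would typically get the same guarantee from a database transaction rather than a staging dict.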

## Batch Bundle

Each entry is processed independently, so some entries can succeed while others fail. Entries must not depend on one another.

**Request:**
```json
{
  "resourceType": "Bundle",
  "type": "batch",
  "entry": [
    {
      "request": {"method": "GET", "url": "Patient/123"}
    },
    {
      "request": {"method": "GET", "url": "Patient/999"}
    },
    {
      "resource": {
        "resourceType": "Observation",
        "status": "final",
        "code": {"coding": [{"system": "http://loinc.org", "code": "8480-6"}]}
      },
      "request": {"method": "POST", "url": "Observation"}
    }
  ]
}
```
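
Before sending a batch, a client can check that no entry references another entry's `fullUrl`, since such a link calls for a transaction instead. A minimal sketch that only detects exact matches on `reference` fields; the function names and the sample UUID are hypothetical.

```python
def references(node):
    """Hypothetical helper: yield every string `reference` value in a resource."""
    if isinstance(node, dict):
        for key, value in node.items():
            if key == "reference" and isinstance(value, str):
                yield value
            else:
                yield from references(value)
    elif isinstance(node, list):
        for item in node:
            yield from references(item)


def cross_entry_references(bundle: dict) -> list:
    """Hypothetical check: return (source, target) entry index pairs."""
    entries = bundle["entry"]
    targets = {e["fullUrl"]: i for i, e in enumerate(entries) if "fullUrl" in e}
    return [
        (i, targets[ref])
        for i, entry in enumerate(entries)
        for ref in references(entry.get("resource"))  # GET entries have none
        if ref in targets and targets[ref] != i
    ]


patient_urn = "urn:uuid:0c3151bd-1cbf-4d64-b04d-cd9187a4c6e0"  # hypothetical
linked = {"entry": [
    {"fullUrl": patient_urn, "resource": {"resourceType": "Patient"}},
    {"resource": {"resourceType": "Observation",
                  "subject": {"reference": patient_urn}}},
]}
print(cross_entry_references(linked))  # [(1, 0)]
```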

**Response (200 OK with mixed results):**
```json
{
  "resourceType": "Bundle",
  "type": "batch-response",
  "entry": [
    {
      "resource": {"resourceType": "Patient", "id": "123"},
      "response": {"status": "200 OK"}
    },
    {
      "response": {
        "status": "404 Not Found",
        "outcome": {
          "resourceType": "OperationOutcome",
          "issue": [{"severity": "error", "code": "not-found"}]
        }
      }
    },
    {
      "response": {
        "status": "201 Created",
        "location": "Observation/789/_history/1"
      }
    }
  ]
}
```
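
The outer `200 OK` only says the batch was processed, so the client has to inspect each entry. A minimal sketch that reads the three-digit code at the start of `response.status`; `failed_entries` is a hypothetical name, and treating every code below 400 as success is an assumption.

```python
def failed_entries(batch_response: dict) -> list:
    """Hypothetical helper: return (index, HTTP code, issue codes) per failure."""
    failures = []
    for index, entry in enumerate(batch_response["entry"]):
        response = entry["response"]
        code = int(response["status"][:3])  # "404 Not Found" -> 404
        if code >= 400:  # assumption: 2xx and 3xx count as success
            issues = response.get("outcome", {}).get("issue", [])
            failures.append((index, code, [issue["code"] for issue in issues]))
    return failures


batch_response = {"entry": [
    {"response": {"status": "200 OK"}},
    {"response": {"status": "404 Not Found", "outcome": {
        "resourceType": "OperationOutcome",
        "issue": [{"severity": "error", "code": "not-found"}],
    }}},
    {"response": {"status": "201 Created"}},
]}
print(failed_entries(batch_response))  # [(1, 404, ['not-found'])]
```

The index identifies the matching request entry, so only the failed entries need to be corrected and resent.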

## Processing Order

Transactions are processed in this order (regardless of entry order):
1. DELETE
2. POST
3. PUT/PATCH
4. GET

This allows references to work correctly within a transaction.
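
The ordering can be sketched as a stable sort on the method, with each result written back to its original position so the response Bundle still lines up with the request. `process_in_order` and the `handle` callback are hypothetical stand-ins for a server's real handlers.

```python
# Lower rank runs first; methods that share a step share a rank.
RANK = {"DELETE": 0, "POST": 1, "PUT": 2, "PATCH": 2, "GET": 3, "HEAD": 3}


def process_in_order(entries: list, handle) -> list:
    """Hypothetical dispatcher: run by method rank, respond in request order."""
    # sorted() is stable, so entries with equal rank keep their listed order.
    order = sorted(range(len(entries)),
                   key=lambda i: RANK[entries[i]["request"]["method"]])
    responses = [None] * len(entries)
    for i in order:
        responses[i] = handle(entries[i])
    return responses


executed = []


def handle(entry: dict) -> str:
    """Hypothetical handler: record the call and echo the method."""
    executed.append(entry["request"]["method"])
    return entry["request"]["method"]


entries = [{"request": {"method": m}} for m in ("GET", "PUT", "POST", "DELETE")]
responses = process_in_order(entries, handle)
print(executed)   # ['DELETE', 'POST', 'PUT', 'GET']
print(responses)  # ['GET', 'PUT', 'POST', 'DELETE']
```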
