# FHIR Pagination

Every search endpoint MUST support pagination. Return each page as a `searchset` Bundle with navigation links.

## Table of Contents
- [Search Response Structure](#search-response-structure)
- [Pagination Parameters](#pagination-parameters)
- [Link Relations](#link-relations)
- [Implementation Example](#implementation-example)
- [Additional Search Modifiers](#additional-search-modifiers)

## Search Response Structure

```json
{
  "resourceType": "Bundle",
  "type": "searchset",
  "total": 150,
  "link": [
    {
      "relation": "self",
      "url": "https://fhir.example.org/Patient?name=Smith&_count=10"
    },
    {
      "relation": "next",
      "url": "https://fhir.example.org/Patient?name=Smith&_count=10&_offset=10"
    }
  ],
  "entry": [
    {
      "fullUrl": "https://fhir.example.org/Patient/123",
      "resource": { "resourceType": "Patient", "id": "123" },
      "search": { "mode": "match" }
    }
  ]
}
```
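
A minimal sketch of how a consumer might read a page shaped like the one above. The helper names `link_url` and `matched_resources` are hypothetical, and treating an entry with no `search.mode` as a match is an assumption.

```python
from typing import Any, Dict, List, Optional


def link_url(bundle: Dict[str, Any], relation: str) -> Optional[str]:
    """Hypothetical helper: return the URL for a link relation, or None."""
    for link in bundle.get("link", []):
        if link.get("relation") == relation:
            return link.get("url")
    return None


def matched_resources(bundle: Dict[str, Any]) -> List[Dict[str, Any]]:
    """Hypothetical helper: return resources that matched the search."""
    return [
        entry["resource"]
        for entry in bundle.get("entry", [])
        # Assumption: an entry without search.mode counts as a match.
        if entry.get("search", {}).get("mode", "match") == "match"
    ]
```

`total` counts matches across all pages, not entries on the current page, so the presence of a `next` link is the signal that more results remain.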

## Pagination Parameters

| Parameter | Description | Default |
|-----------|-------------|---------|
| `_count` | Number of results per page | Server-defined (often 10-100) |
| `_offset` | Starting index (0-based) | 0 |
| `_page` | Alternative to offset (1-based page number) | 1 |
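
A server that accepts both `_offset` and `_page` can reduce them to one window, since `offset = (page - 1) * count`. The sketch below is one way to do that; `resolve_window`, the limits of 10 and 100, and letting `_offset` win when both are sent are all assumptions.

```python
from typing import Optional, Tuple

DEFAULT_COUNT = 10  # Assumption: server-defined default page size
MAX_COUNT = 100     # Assumption: server-defined upper bound


def resolve_window(
    count: Optional[int] = None,
    offset: Optional[int] = None,
    page: Optional[int] = None,
) -> Tuple[int, int]:
    """Hypothetical helper: return (count, offset) for the database query."""
    # Clamp the page size to the range 1..MAX_COUNT.
    size = DEFAULT_COUNT if count is None else min(max(count, 1), MAX_COUNT)

    if offset is not None:
        # Assumption: an explicit _offset takes precedence over _page.
        return size, max(offset, 0)
    if page is not None:
        # Convert the 1-based page number to a 0-based offset.
        return size, (max(page, 1) - 1) * size
    return size, 0


print(resolve_window(count=10, page=3))  # (10, 20)
```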

## Link Relations

| Relation | Description |
|----------|-------------|
| `self` | Current page URL |
| `first` | First page |
| `previous` | Previous page (if not on first) |
| `next` | Next page (if more results exist) |
| `last` | Last page |
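
All five relations can be derived from the page size, the current offset, and the total. A minimal sketch, assuming offset-based paging, a known total, and `count >= 1`; `build_links` is a hypothetical name.

```python
from typing import Dict, List
from urllib.parse import urlencode


def build_links(
    base_url: str, params: Dict[str, str], count: int, offset: int, total: int
) -> List[Dict[str, str]]:
    """Hypothetical helper: build Bundle.link entries (assumes count >= 1)."""

    def link(relation: str, at: int) -> Dict[str, str]:
        # Repeat the search parameters and change only the offset.
        query = urlencode({**params, "_count": count, "_offset": at})
        return {"relation": relation, "url": f"{base_url}?{query}"}

    # Offset of the page holding the final match (0 when there are no matches).
    last_offset = max(0, (total - 1) // count * count)

    links = [link("self", offset), link("first", 0)]
    if offset > 0:
        links.append(link("previous", max(0, offset - count)))
    if offset + count < total:
        links.append(link("next", offset + count))
    links.append(link("last", last_offset))
    return links
```

With `total=150` and `count=10`, the `last` link points at `_offset=140`. Computing `last` requires the total, so a server that avoids counting may omit that link.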

## Implementation Example

```python
@app.get("/Patient")
async def search_patients(
    name: str = None,
    _count: int = 10,
    _offset: int = 0
):
    # Query with limit + 1 to detect if there are more results
    results = db.query_patients(name=name, limit=_count + 1, offset=_offset)
    has_more = len(results) > _count
    results = results[:_count]  # Trim to requested count

    base_url = f"{BASE_URL}/Patient"
    params = f"name={name}&_count={_count}" if name else f"_count={_count}"

    links = [
        {"relation": "self", "url": f"{base_url}?{params}&_offset={_offset}"}
    ]

    if _offset > 0:
        prev_offset = max(0, _offset - _count)
        links.append({"relation": "previous", "url": f"{base_url}?{params}&_offset={prev_offset}"})

    if has_more:
        links.append({"relation": "next", "url": f"{base_url}?{params}&_offset={_offset + _count}"})

    return {
        "resourceType": "Bundle",
        "type": "searchset",
        "total": db.count_patients(name=name),
        "link": links,
        "entry": [
            {"fullUrl": f"{base_url}/{p['id']}", "resource": p, "search": {"mode": "match"}}
            for p in results
        ]
    }
```
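
On the client side, a simple approach is to follow each `next` link unchanged rather than rebuild URLs, which works whatever paging scheme the server uses. A minimal sketch; `fetch_json` and `iter_pages` are hypothetical names, and authentication and retries are left out.

```python
import json
from typing import Any, Callable, Dict, Iterator, Optional
from urllib.request import Request, urlopen


def fetch_json(url: str) -> Dict[str, Any]:
    """Hypothetical fetcher (assumes no authentication is required)."""
    request = Request(url, headers={"Accept": "application/fhir+json"})
    with urlopen(request, timeout=30) as response:
        return json.load(response)


def iter_pages(
    first_url: str, fetch: Callable[[str], Dict[str, Any]] = fetch_json
) -> Iterator[Dict[str, Any]]:
    """Hypothetical helper: yield each Bundle until there is no next link."""
    seen = set()
    url: Optional[str] = first_url
    while url is not None:
        # Stop if the server links back to a page that was already fetched.
        if url in seen:
            raise RuntimeError(f"Pagination loop detected at {url}")
        seen.add(url)

        bundle = fetch(url)
        yield bundle

        # Use the server's URL as-is; None ends the loop on the last page.
        url = next(
            (link["url"] for link in bundle.get("link", [])
             if link.get("relation") == "next"),
            None,
        )
```

Passing `fetch` as an argument lets tests substitute an in-memory lookup for the network call.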

## Additional Search Modifiers

| Parameter | Description | Example |
|-----------|-------------|---------|
| `_sort` | Sort by field (prefix `-` for descending) | `_sort=-date,name` |
| `_elements` | Return only specified fields | `_elements=name,birthDate` |
| `_summary` | Return summary view | `_summary=true` |
| `_include` | Include referenced resources | `_include=Observation:patient` |
| `_revinclude` | Include resources that reference this | `_revinclude=Observation:patient` |
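
If a paging link drops these modifiers, later pages come back with a different order or shape. One way to keep them, assuming offset-based paging, is to copy the request URL and replace only `_offset`; `with_offset` is a hypothetical name.

```python
from urllib.parse import parse_qsl, urlencode, urlsplit, urlunsplit


def with_offset(url: str, offset: int) -> str:
    """Hypothetical helper: return url with only _offset changed."""
    parts = urlsplit(url)

    # A list of pairs preserves order and repeated keys such as _include.
    pairs = [
        (key, value)
        for key, value in parse_qsl(parts.query, keep_blank_values=True)
        if key != "_offset"
    ]
    pairs.append(("_offset", str(offset)))

    # Leave ":" and "," unescaped so values like Observation:patient stay readable.
    query = urlencode(pairs, safe=":,")
    return urlunsplit(parts._replace(query=query))
```

Resources added by `_include` or `_revinclude` carry `search.mode` of `include` and do not count toward `_count` or `total`.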
