# FHIR Resource Structure Examples

JSON examples for common FHIR R4 resources. "Required" lists reflect the base specification; profiles such as US Core can require more.

## Table of Contents
- [Patient](#patient)
- [Observation (Vital Signs)](#observation-vital-signs)
- [Encounter](#encounter)
- [Condition](#condition)
- [MedicationRequest](#medicationrequest)
- [Medication](#medication)
- [OperationOutcome](#operationoutcome)
- [CapabilityStatement](#capabilitystatement)

## Patient

No required fields. As with any resource, the JSON form must still include `resourceType`.

```json
{
  "resourceType": "Patient",
  "id": "example",
  "meta": {"versionId": "1", "lastUpdated": "2024-01-15T10:30:00Z"},
  "identifier": [{"system": "http://hospital.example.org/mrn", "value": "12345"}],
  "name": [{"family": "Smith", "given": ["John"]}],
  "gender": "male",
  "birthDate": "1990-05-15"
}
```
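Because every Patient element is optional, client code cannot assume `identifier` or `name` exists. A minimal sketch of defensive access, assuming the resource is already parsed into a dict; `find_identifier` and `display_name` are hypothetical helpers, not part of any FHIR library.

```python
from typing import Optional


def find_identifier(patient: dict, system: str) -> Optional[str]:
    """Hypothetical helper: first identifier value issued under `system`."""
    for identifier in patient.get("identifier", []):
        if identifier.get("system") == system:
            return identifier.get("value")
    return None


def display_name(patient: dict) -> str:
    """Hypothetical helper: 'Given Family' from the first name, or ''."""
    names = patient.get("name", [])
    if not names:
        return ""
    # Assumption: the first entry is the one to show (name.use is ignored).
    parts = names[0].get("given", []) + [names[0].get("family", "")]
    return " ".join(part for part in parts if part)


patient = {
    "resourceType": "Patient",
    "identifier": [{"system": "http://hospital.example.org/mrn", "value": "12345"}],
    "name": [{"family": "Smith", "given": ["John"]}],
}
print(find_identifier(patient, "http://hospital.example.org/mrn"))  # 12345
print(display_name(patient))  # John Smith
```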

## Observation (Vital Signs)

Required: `status`, `code`

**Note**: The Vital Signs profile also requires `category`, `subject`, and `effective[x]`.

```json
{
  "resourceType": "Observation",
  "status": "final",
  "category": [{"coding": [{"system": "http://terminology.hl7.org/CodeSystem/observation-category", "code": "vital-signs"}]}],
  "code": {"coding": [{"system": "http://loinc.org", "code": "8480-6", "display": "Systolic blood pressure"}]},
  "subject": {"reference": "Patient/123"},
  "effectiveDateTime": "2024-01-15T10:30:00Z",
  "valueQuantity": {"value": 120, "unit": "mmHg", "system": "http://unitsofmeasure.org", "code": "mm[Hg]"}
}
```
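In `valueQuantity`, `unit` is display text while `system` plus `code` is the machine-readable unit. A minimal sketch that matches on the coded values, assuming the reading is carried in `valueQuantity` as above rather than in a `component`; `systolic_mmhg` is a hypothetical helper.

```python
from typing import Optional

LOINC = "http://loinc.org"
UCUM = "http://unitsofmeasure.org"


def systolic_mmhg(obs: dict) -> Optional[float]:
    """Hypothetical helper: systolic value in mm[Hg], or None if no match."""
    codings = obs.get("code", {}).get("coding", [])
    if not any(c.get("system") == LOINC and c.get("code") == "8480-6" for c in codings):
        return None
    # Assumption: the value is top-level, not inside Observation.component.
    quantity = obs.get("valueQuantity", {})
    # Compare the UCUM code, not the free-text `unit`.
    if quantity.get("system") != UCUM or quantity.get("code") != "mm[Hg]":
        return None
    return quantity.get("value")


observation = {
    "resourceType": "Observation",
    "status": "final",
    "code": {"coding": [{"system": LOINC, "code": "8480-6"}]},
    "valueQuantity": {"value": 120, "unit": "mmHg", "system": UCUM, "code": "mm[Hg]"},
}
print(systolic_mmhg(observation))  # 120
```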

## Encounter

Required: `status`, `class`

**Note**: In R4, `class` is a single `Coding` (NOT a `CodeableConcept`), so it has no `coding` array. `subject` and `period` are optional (0..1).

```json
{
  "resourceType": "Encounter",
  "status": "in-progress",
  "class": {"system": "http://terminology.hl7.org/CodeSystem/v3-ActCode", "code": "AMB", "display": "ambulatory"},
  "subject": {"reference": "Patient/123"},
  "period": {"start": "2024-01-15T09:00:00Z"}
}
```
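A minimal sketch of a shape check that rejects a `CodeableConcept` sent in `class`, assuming R4 input. `encounter_class_code` is a hypothetical helper and does not replace full validation.

```python
from typing import Optional


def encounter_class_code(encounter: dict) -> Optional[str]:
    """Hypothetical helper: return Encounter.class.code, assuming R4 input."""
    encounter_class = encounter.get("class")
    if not isinstance(encounter_class, dict):
        raise ValueError("Encounter.class must be present as a single object")
    # A `coding` key means a CodeableConcept was sent instead of a Coding.
    if "coding" in encounter_class:
        raise ValueError("Encounter.class must be a Coding, not a CodeableConcept")
    return encounter_class.get("code")


valid = {"resourceType": "Encounter", "status": "in-progress", "class": {"code": "AMB"}}
invalid = {**valid, "class": {"coding": [{"code": "AMB"}]}}

print(encounter_class_code(valid))  # AMB
try:
    encounter_class_code(invalid)
except ValueError as error:
    print(error)
```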

## Condition

Required: `subject`

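**Note**: `code` and `clinicalStatus` are optional (0..1), but invariants restrict `clinicalStatus`; for example, it should be present on problem-list items that are not `entered-in-error`.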

```json
{
  "resourceType": "Condition",
  "clinicalStatus": {"coding": [{"system": "http://terminology.hl7.org/CodeSystem/condition-clinical", "code": "active"}]},
  "verificationStatus": {"coding": [{"system": "http://terminology.hl7.org/CodeSystem/condition-ver-status", "code": "confirmed"}]},
  "code": {"coding": [{"system": "http://snomed.info/sct", "code": "73211009", "display": "Diabetes mellitus"}]},
  "subject": {"reference": "Patient/123"},
  "onsetDateTime": "2020-03-15"
}
```
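A minimal sketch of two R4 invariants on `clinicalStatus`: con-4 (an abated condition must be `inactive`, `resolved`, or `remission`) and con-5 (no `clinicalStatus` when `verificationStatus` is `entered-in-error`). `has_code` and `status_errors` are hypothetical helpers that cover only these two rules.

```python
from typing import List, Optional, Set

CLINICAL = "http://terminology.hl7.org/CodeSystem/condition-clinical"
VERIFICATION = "http://terminology.hl7.org/CodeSystem/condition-ver-status"


def has_code(concept: Optional[dict], system: str, codes: Set[str]) -> bool:
    """Hypothetical helper: True if any coding matches `system` and `codes`."""
    codings = (concept or {}).get("coding", [])
    return any(c.get("system") == system and c.get("code") in codes for c in codings)


def status_errors(condition: dict) -> List[str]:
    """Hypothetical helper: keys of the violated invariants (con-4, con-5 only)."""
    errors = []
    clinical = condition.get("clinicalStatus")
    # abatement[x] serializes as abatementDateTime, abatementAge, and so on.
    abated = any(key.startswith("abatement") for key in condition)
    if abated and not has_code(clinical, CLINICAL, {"inactive", "resolved", "remission"}):
        errors.append("con-4")
    verification = condition.get("verificationStatus")
    if clinical is not None and has_code(verification, VERIFICATION, {"entered-in-error"}):
        errors.append("con-5")
    return errors


condition = {
    "resourceType": "Condition",
    "clinicalStatus": {"coding": [{"system": CLINICAL, "code": "active"}]},
    "subject": {"reference": "Patient/123"},
}
print(status_errors(condition))  # []
print(status_errors({**condition, "abatementDateTime": "2024-01-15"}))  # ['con-4']
```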

## MedicationRequest

Required: `status`, `intent`, `medication[x]`, `subject`

```json
{
  "resourceType": "MedicationRequest",
  "status": "active",
  "intent": "order",
  "medicationCodeableConcept": {
    "coding": [{"system": "http://www.nlm.nih.gov/research/umls/rxnorm", "code": "1049502", "display": "Acetaminophen 325 MG"}]
  },
  "subject": {"reference": "Patient/456"},
  "authoredOn": "2024-01-15",
  "dosageInstruction": [{
    "text": "Take 2 tablets every 6 hours as needed",
    "timing": {"repeat": {"frequency": 4, "period": 1, "periodUnit": "d"}},
    "doseAndRate": [{"doseQuantity": {"value": 2, "unit": "tablet"}}]
  }]
}
```
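`timing.repeat` reads as "`frequency` times per `period` `periodUnit`". A minimal sketch of the resulting average interval; `average_interval_hours` is a hypothetical helper, and the variable-length units `mo` and `a` are left out.

```python
# Assumption: only fixed-length units are supported (no "mo" or "a").
HOURS_PER_UNIT = {"s": 1 / 3600, "min": 1 / 60, "h": 1, "d": 24, "wk": 168}


def average_interval_hours(repeat: dict) -> float:
    """Hypothetical helper: mean hours between doses for a timing.repeat."""
    period_hours = repeat["period"] * HOURS_PER_UNIT[repeat["periodUnit"]]
    # A missing frequency is treated as once per period.
    return period_hours / repeat.get("frequency", 1)


every_six_hours = {"frequency": 1, "period": 6, "periodUnit": "h"}
four_per_day = {"frequency": 4, "period": 1, "periodUnit": "d"}
print(average_interval_hours(every_six_hours))  # 6.0
print(average_interval_hours(four_per_day))  # 6.0
```

Both encodings average 6 hours, but only the first fixes the spacing; four times a day says nothing about the gap between doses.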

Alternative using a reference to a Medication resource:

```json
{
  "resourceType": "MedicationRequest",
  "status": "active",
  "intent": "order",
  "medicationReference": {"reference": "Medication/123"},
  "subject": {"reference": "Patient/456"}
}
```
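`medication[x]` is a required choice element, so exactly one of the two forms must appear. A minimal sketch of that check; `medication_choice` is a hypothetical helper.

```python
from typing import Tuple

CHOICES = ("medicationCodeableConcept", "medicationReference")


def medication_choice(request: dict) -> Tuple[str, dict]:
    """Hypothetical helper: the (key, value) pair used for medication[x]."""
    present = [key for key in CHOICES if key in request]
    # Zero breaks the 1..1 cardinality; two breaks the choice-type rule.
    if len(present) != 1:
        raise ValueError(f"expected exactly one of {CHOICES}, found {present}")
    return present[0], request[present[0]]


request = {
    "resourceType": "MedicationRequest",
    "status": "active",
    "intent": "order",
    "medicationReference": {"reference": "Medication/123"},
    "subject": {"reference": "Patient/456"},
}
key, value = medication_choice(request)
print(key, value["reference"])  # medicationReference Medication/123
```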

## Medication

No required fields.

```json
{
  "resourceType": "Medication",
  "id": "123",
  "code": {
    "coding": [{"system": "http://www.nlm.nih.gov/research/umls/rxnorm", "code": "1049502", "display": "Acetaminophen 325 MG"}]
  },
  "form": {
    "coding": [{"system": "http://snomed.info/sct", "code": "385055001", "display": "Tablet"}]
  }
}
```
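The `id` here is what `Medication/123` in a `medicationReference` points to. A minimal sketch of resolving such a reference, assuming relative `Type/id` references and an in-memory list of resources; `resolve` is a hypothetical helper.

```python
from typing import List, Optional


def resolve(reference: str, resources: List[dict]) -> Optional[dict]:
    """Hypothetical helper: find the resource a 'Type/id' reference names."""
    # Assumption: no absolute URLs, contained (#id) or versioned references.
    resource_type, _, resource_id = reference.partition("/")
    for resource in resources:
        if resource.get("resourceType") == resource_type and resource.get("id") == resource_id:
            return resource
    return None


resources = [{
    "resourceType": "Medication",
    "id": "123",
    "form": {"coding": [{"system": "http://snomed.info/sct", "code": "385055001", "display": "Tablet"}]},
}]
medication = resolve("Medication/123", resources)
if medication is not None:
    print(medication["form"]["coding"][0]["display"])  # Tablet
```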

## OperationOutcome

Used for all error responses.

```json
{
  "resourceType": "OperationOutcome",
  "issue": [{
    "severity": "error",
    "code": "not-found",
    "diagnostics": "Patient/999 not found"
  }]
}
```

**Severity values**: `fatal | error | warning | information`

**Code values** (common subset of the IssueType value set): `invalid | required | value | not-found | conflict | exception | processing | security | business-rule`
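`fatal` and `error` mean the action failed, while `warning` and `information` do not. A minimal sketch of splitting issues on that line; `blocking_issues` is a hypothetical helper, and the warning entry is made up for illustration.

```python
from typing import List

BLOCKING = {"fatal", "error"}


def blocking_issues(outcome: dict) -> List[dict]:
    """Hypothetical helper: issues whose severity signals a failed action."""
    return [issue for issue in outcome["issue"] if issue["severity"] in BLOCKING]


outcome = {
    "resourceType": "OperationOutcome",
    "issue": [
        {"severity": "error", "code": "not-found", "diagnostics": "Patient/999 not found"},
        # Illustrative warning: reported, but does not fail the request.
        {"severity": "warning", "code": "business-rule"},
    ],
}
print([issue["code"] for issue in blocking_issues(outcome)])  # ['not-found']
```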

### Multiple Issues

```json
{
  "resourceType": "OperationOutcome",
  "issue": [
    {"severity": "error", "code": "required", "diagnostics": "Observation.status is required", "expression": ["Observation.status"]},
    {"severity": "error", "code": "required", "diagnostics": "Observation.code is required", "expression": ["Observation.code"]}
  ]
}
```
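A minimal sketch that produces this outcome by reporting every missing required field at once. `REQUIRED` and `missing_fields_outcome` are hypothetical names; the table repeats three of the "Required" lists above and checks presence only.

```python
from typing import Optional

# Hypothetical lookup table; choice elements such as medication[x] are not handled.
REQUIRED = {
    "Observation": ["status", "code"],
    "Encounter": ["status", "class"],
    "Condition": ["subject"],
}


def missing_fields_outcome(resource: dict) -> Optional[dict]:
    """Hypothetical helper: one issue per missing field, or None if complete."""
    resource_type = resource["resourceType"]
    issues = [
        {
            "severity": "error",
            "code": "required",
            "diagnostics": f"{resource_type}.{field} is required",
            "expression": [f"{resource_type}.{field}"],
        }
        for field in REQUIRED.get(resource_type, [])
        if field not in resource
    ]
    # `issue` is 1..*, so an outcome with an empty list would be invalid.
    if not issues:
        return None
    return {"resourceType": "OperationOutcome", "issue": issues}


outcome = missing_fields_outcome({"resourceType": "Observation"})
for issue in outcome["issue"]:
    print(issue["diagnostics"])
# Observation.status is required
# Observation.code is required
```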

## CapabilityStatement

Returned by `/metadata` endpoint.

```json
{
  "resourceType": "CapabilityStatement",
  "status": "active",
  "date": "2024-01-15",
  "kind": "instance",
  "fhirVersion": "4.0.1",
  "format": ["json"],
  "rest": [{
    "mode": "server",
    "security": {
      "service": [{"coding": [{"system": "http://terminology.hl7.org/CodeSystem/restful-security-service", "code": "SMART-on-FHIR"}]}],
      "extension": [{
        "url": "http://fhir-registry.smarthealthit.org/StructureDefinition/oauth-uris",
        "extension": [
          {"url": "authorize", "valueUri": "https://auth.example.org/authorize"},
          {"url": "token", "valueUri": "https://auth.example.org/token"}
        ]
      }]
    },
    "resource": [{
      "type": "Patient",
      "interaction": [{"code": "read"}, {"code": "create"}, {"code": "update"}, {"code": "delete"}, {"code": "search-type"}],
      "searchParam": [
        {"name": "name", "type": "string"},
        {"name": "identifier", "type": "token"},
        {"name": "birthdate", "type": "date"}
      ]
    }]
  }]
}
```
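This resource lists the supported interactions and, in its `oauth-uris` extension, the SMART OAuth endpoints. A minimal sketch, assuming the statement is already fetched and parsed; `supports` and `oauth_endpoints` are hypothetical helpers, and the sample keeps only the fields they read.

```python
from typing import Dict

OAUTH_URIS = "http://fhir-registry.smarthealthit.org/StructureDefinition/oauth-uris"


def supports(statement: dict, resource_type: str, interaction: str) -> bool:
    """Hypothetical helper: True if a server entry lists the interaction."""
    return any(
        entry.get("code") == interaction
        for rest in statement.get("rest", []) if rest.get("mode") == "server"
        for resource in rest.get("resource", []) if resource.get("type") == resource_type
        for entry in resource.get("interaction", [])
    )


def oauth_endpoints(statement: dict) -> Dict[str, str]:
    """Hypothetical helper: map nested extension names to their URIs."""
    return {
        inner["url"]: inner["valueUri"]
        for rest in statement.get("rest", [])
        for outer in rest.get("security", {}).get("extension", [])
        if outer.get("url") == OAUTH_URIS
        for inner in outer.get("extension", [])
    }


# Trimmed sample: not a valid CapabilityStatement on its own.
statement = {"rest": [{
    "mode": "server",
    "security": {"extension": [{"url": OAUTH_URIS, "extension": [
        {"url": "authorize", "valueUri": "https://auth.example.org/authorize"},
        {"url": "token", "valueUri": "https://auth.example.org/token"},
    ]}]},
    "resource": [{"type": "Patient", "interaction": [{"code": "read"}, {"code": "search-type"}]}],
}]}
print(supports(statement, "Patient", "read"))  # True
print(oauth_endpoints(statement)["token"])  # https://auth.example.org/token
```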
