# SMART on FHIR Authorization

SMART on FHIR is the standard authorization framework for FHIR APIs, built on OAuth 2.0.

## Table of Contents
- [Discovery Endpoint](#discovery-endpoint)
- [Scope Syntax](#scope-syntax)
- [Launch Context](#launch-context)
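- [Authorization Flow (EHR Launch)](#authorization-flow-ehr-launch)
- [Backend Services (System-to-System)](#backend-services-system-to-system)
- [Enforcing Scopes](#enforcing-scopes)
- [Common Authorization Errors](#common-authorization-errors)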

## Discovery Endpoint

Servers MUST publish their authorization configuration at a well-known path appended to the FHIR base URL (not necessarily the host root):
```
GET [base]/.well-known/smart-configuration
```

**Response:**
```json
{
  "authorization_endpoint": "https://auth.example.org/authorize",
  "token_endpoint": "https://auth.example.org/token",
  "token_endpoint_auth_methods_supported": ["client_secret_basic", "private_key_jwt"],
  "scopes_supported": ["openid", "fhirUser", "launch", "launch/patient",
                       "patient/*.rs", "user/*.cruds", "offline_access"],
  "capabilities": ["launch-ehr", "launch-standalone", "client-public",
                   "client-confidential-symmetric", "permission-v2", "sso-openid-connect"]
}
```
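
A client can read this document before starting a launch and confirm that the server advertises what the app relies on. A minimal sketch using only the standard library; the function names and the 10-second timeout are assumptions.

```python
import json
from urllib.request import Request, urlopen


def discovery_url(fhir_base: str) -> str:
    """Append the well-known path to the FHIR base URL, keeping any base path."""
    return fhir_base.rstrip("/") + "/.well-known/smart-configuration"


def fetch_smart_config(fhir_base: str) -> dict:
    """Download and parse the discovery document (timeout value is an assumption)."""
    request = Request(discovery_url(fhir_base), headers={"Accept": "application/json"})
    with urlopen(request, timeout=10) as response:
        return json.load(response)


def missing_capabilities(config: dict, required: set) -> set:
    """Return the required capabilities that the server does not advertise."""
    return required - set(config.get("capabilities", []))
```

For example, an EHR-launched public app that requests v2 scopes might check for `{"launch-ehr", "client-public", "permission-v2"}` and stop early if any are missing.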

## Scope Syntax

**SMART v2 (Current Standard):**
```
<context>/<resource>.<permissions>

context: patient | user | system
resource: any FHIR resource type (e.g., Patient, Observation) | * (wildcard)
permissions: one or more of c (create), r (read), u (update), d (delete), s (search),
             written in "cruds" order (e.g., rs, not sr)
```

**Examples:**
| Scope | Meaning |
|-------|---------|
| `patient/Patient.rs` | Read and search Patient for current patient context |
| `patient/Observation.rs` | Read and search Observations for current patient |
| `patient/*.rs` | Read and search all resources for current patient |
| `user/Encounter.cruds` | Full CRUD + search on Encounters the user can access |
| `system/*.rs` | Backend service: read/search all resources |
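
Scopes like these can be generated rather than typed by hand, which keeps the permission letters in `cruds` order. A minimal sketch; `build_scope` is a hypothetical helper, and it does not check that `resource` is a real FHIR resource type.

```python
CONTEXTS = {"patient", "user", "system"}
PERMISSION_ORDER = "cruds"


def build_scope(context: str, resource: str, permissions: str) -> str:
    """Hypothetical helper: build a SMART v2 scope string."""
    if context not in CONTEXTS:
        raise ValueError(f"Unknown context: {context}")
    requested = set(permissions)
    if not requested or not requested <= set(PERMISSION_ORDER):
        raise ValueError(f"Invalid permissions: {permissions!r}")
    # Emit each requested letter once, in canonical c-r-u-d-s order.
    ordered = "".join(p for p in PERMISSION_ORDER if p in requested)
    return f"{context}/{resource}.{ordered}"


print(build_scope("patient", "Observation", "sr"))  # patient/Observation.rs
```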

**SMART v1 (Legacy - still widely used):**
```
<context>/<resource>.<read|write|*>
```
| v1 Scope | Equivalent v2 |
|----------|---------------|
| `patient/Patient.read` | `patient/Patient.rs` |
| `patient/Patient.write` | `patient/Patient.cud` |
| `patient/Patient.*` | `patient/Patient.cruds` |
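
The mapping in this table can be applied mechanically, so a server that accepts both versions can normalize to v2 before enforcing anything. A minimal sketch; `to_v2_scope` is a hypothetical helper.

```python
V1_TO_V2 = {"read": "rs", "write": "cud", "*": "cruds"}
RESOURCE_CONTEXTS = ("patient/", "user/", "system/")


def to_v2_scope(scope: str) -> str:
    """Hypothetical helper: rewrite a v1 resource scope in v2 syntax."""
    prefix, dot, suffix = scope.rpartition(".")
    if dot and prefix.startswith(RESOURCE_CONTEXTS) and suffix in V1_TO_V2:
        return f"{prefix}.{V1_TO_V2[suffix]}"
    # v2 scopes and non-resource scopes (launch, openid, ...) pass through unchanged.
    return scope


print(to_v2_scope("patient/Patient.write"))  # patient/Patient.cud
```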

### Scope Types

| Scope Type | Use Case | Context Required |
|------------|----------|------------------|
| `patient/` | Patient-facing apps | `patient` launch context |
| `user/` | Provider-facing apps | User's access permissions |
| `system/` | Backend services | Pre-configured policy |

## Launch Context

| Scope | Provides | In Token Response |
|-------|----------|-------------------|
| `launch` | EHR launch context | `patient`, `encounter` (when present in the EHR session) |
| `launch/patient` | Standalone patient selection | `patient` |
| `launch/encounter` | Standalone encounter selection | `encounter` |
| `openid fhirUser` | User identity | `id_token` with `fhirUser` claim |
| `offline_access` | Refresh token (persistent) | `refresh_token` |
| `online_access` | Refresh token (session-bound) | `refresh_token` |
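
The server may grant fewer scopes than the app requested, so it helps to compare the initial token response against the scopes it actually granted. A minimal sketch based on this table; `missing_context` is a hypothetical helper, and plain `launch` is left unchecked on the assumption that its context depends on the EHR session.

```python
# Granted scope -> field expected in the initial token response.
EXPECTED_FIELDS = {
    "launch/patient": "patient",
    "launch/encounter": "encounter",
    "openid": "id_token",
    "offline_access": "refresh_token",
    "online_access": "refresh_token",
}


def missing_context(token_response: dict) -> set:
    """Hypothetical helper: list fields implied by the granted scopes but absent."""
    granted = token_response.get("scope", "").split()
    expected = {EXPECTED_FIELDS[s] for s in granted if s in EXPECTED_FIELDS}
    # patient/ scopes are only meaningful with a patient in context.
    if any(s.startswith("patient/") for s in granted):
        expected.add("patient")
    return expected - token_response.keys()
```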

## Authorization Flow (EHR Launch)

```
1. EHR redirects to app with launch parameter:
   GET https://app.example.com/launch?iss=https://fhir.hospital.org&launch=abc123

2. App discovers authorization endpoints:
   GET https://fhir.hospital.org/.well-known/smart-configuration

3. App redirects to authorization:
   GET https://auth.hospital.org/authorize?
     response_type=code&
     client_id=my-app&
     redirect_uri=https://app.example.com/callback&
     scope=launch patient/Patient.rs patient/Observation.rs&
     state=xyz789&
     aud=https://fhir.hospital.org&
     launch=abc123

4. User authenticates & authorizes

5. Authorization server redirects back:
   GET https://app.example.com/callback?code=auth_code_here&state=xyz789

6. App exchanges code for token:
   POST https://auth.hospital.org/token
   Content-Type: application/x-www-form-urlencoded

   grant_type=authorization_code&
   code=auth_code_here&
   redirect_uri=https://app.example.com/callback&
   client_id=my-app

7. Token response includes context:
   {
     "access_token": "eyJ...",
     "token_type": "Bearer",
     "expires_in": 3600,
     "scope": "launch patient/Patient.rs patient/Observation.rs",
     "patient": "123",
     "encounter": "456"
   }
```
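
Steps 3 and 5 can be sketched as follows, including the PKCE (`S256`) parameters that SMART v2 requires. The function names are hypothetical, and storing `state` and `code_verifier` in the user's session between the two steps is left to the app.

```python
import base64
import hashlib
import secrets
from urllib.parse import parse_qs, urlencode, urlparse


def code_challenge(verifier: str) -> str:
    """PKCE S256: base64url(SHA-256(verifier)) without padding."""
    digest = hashlib.sha256(verifier.encode("ascii")).digest()
    return base64.urlsafe_b64encode(digest).rstrip(b"=").decode("ascii")


def start_authorization(authorize_url: str, client_id: str, redirect_uri: str,
                        scope: str, iss: str, launch: str) -> dict:
    """Hypothetical helper for step 3: build the redirect URL and session values."""
    state = secrets.token_urlsafe(16)
    verifier = secrets.token_urlsafe(32)  # 43 characters, the PKCE minimum length
    query = urlencode({
        "response_type": "code",
        "client_id": client_id,
        "redirect_uri": redirect_uri,
        "scope": scope,
        "state": state,
        "aud": iss,  # the FHIR base URL received at launch
        "launch": launch,
        "code_challenge": code_challenge(verifier),
        "code_challenge_method": "S256",
    })
    return {"url": f"{authorize_url}?{query}", "state": state, "code_verifier": verifier}


def read_callback(callback_url: str, expected_state: str) -> str:
    """Hypothetical helper for step 5: verify state, then return the code."""
    params = parse_qs(urlparse(callback_url).query)
    state = params.get("state", [""])[0]
    if not secrets.compare_digest(state.encode(), expected_state.encode()):
        raise ValueError("state mismatch")
    if "error" in params:
        raise ValueError(f"Authorization failed: {params['error'][0]}")
    return params["code"][0]
```

The stored `code_verifier` is then sent with the token request in step 6, which lets the server confirm that the client redeeming the code is the one that started the flow.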

## Backend Services (System-to-System)

For automated systems without user interaction:

```python
import jwt
import time
import requests

# 1. Create signed JWT assertion
now = int(time.time())
claims = {
    "iss": CLIENT_ID,
    "sub": CLIENT_ID,
    "aud": TOKEN_ENDPOINT,
    "exp": now + 300,
    "jti": str(uuid.uuid4())
}
assertion = jwt.encode(claims, PRIVATE_KEY, algorithm="RS384")

# 2. Exchange for access token
response = requests.post(TOKEN_ENDPOINT, data={
    "grant_type": "client_credentials",
    "scope": "system/*.rs",
    "client_assertion_type": "urn:ietf:params:oauth:client-assertion-type:jwt-bearer",
    "client_assertion": assertion
})
token = response.json()["access_token"]

# 3. Use token in FHIR requests
headers = {"Authorization": f"Bearer {token}"}
patients = requests.get(f"{FHIR_BASE}/Patient", headers=headers)
```
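
A long-running service repeats steps 1 and 2 whenever the access token expires. A minimal, single-threaded sketch of reusing a token until shortly before `expires_in` elapses; `TokenCache`, its `fetch_token` callback (which runs steps 1 and 2 and returns the parsed JSON), and the 30-second margin are assumptions.

```python
import time
from typing import Callable, Optional


class TokenCache:
    """Hypothetical helper: reuse an access token until it is about to expire."""

    def __init__(self, fetch_token: Callable[[], dict], margin: float = 30.0,
                 clock: Callable[[], float] = time.monotonic):
        self._fetch_token = fetch_token
        self._margin = margin  # assumed safety margin in seconds
        self._clock = clock
        self._token: Optional[str] = None
        self._expires_at = 0.0

    def get(self) -> str:
        now = self._clock()
        if self._token is None or now >= self._expires_at - self._margin:
            # fetch_token must sign a new assertion (new jti) on every call.
            body = self._fetch_token()
            self._token = body["access_token"]
            self._expires_at = now + body["expires_in"]
        return self._token
```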

## Enforcing Scopes

**Python/FastAPI scope check** (assumes earlier middleware has validated the token and set `request.state.token_scopes`):
```python
from fastapi import Request, HTTPException
import re

def parse_smart_scopes(token_scopes: str) -> dict:
    """Parse SMART scopes into a permissions structure."""
    permissions = {}
    for scope in token_scopes.split():
        match = re.match(r'(patient|user|system)/(\w+|\*)\.([cruds]+|read|write|\*)', scope)
        if match:
            context, resource, perms = match.groups()
            if perms == 'read': perms = 'rs'
            elif perms == 'write': perms = 'cud'
            elif perms == '*': perms = 'cruds'

            if resource not in permissions:
                permissions[resource] = set()
            permissions[resource].update(perms)
    return permissions

async def check_scope(request: Request, resource_type: str, action: str):
    """Verify the token has required scope for the action."""
    token_scopes = request.state.token_scopes
    permissions = parse_smart_scopes(token_scopes)

    action_map = {'create': 'c', 'read': 'r', 'update': 'u', 'delete': 'd', 'search': 's'}
    required = action_map.get(action, action)

    allowed = permissions.get(resource_type, set()) | permissions.get('*', set())

    if required not in allowed:
        raise HTTPException(status_code=403, detail=f"Insufficient scope. Required: {resource_type}.{required}")
```
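
`parse_smart_scopes` discards the context, so `check_scope` alone cannot tell whether a resource belongs to the patient in context. Tokens with `patient/` scopes need a second check. A deliberately simplified sketch: `in_patient_context` is hypothetical, looks only at `subject` and `patient`, and assumes relative references such as `Patient/123`.

```python
def in_patient_context(resource: dict, patient_id: str) -> bool:
    """Hypothetical, simplified patient compartment check."""
    if resource.get("resourceType") == "Patient":
        return resource.get("id") == patient_id
    # Assumption: only these two elements link a resource to the patient,
    # and each holds a single relative reference.
    target = f"Patient/{patient_id}"
    for element in ("subject", "patient"):
        value = resource.get(element)
        if isinstance(value, dict) and value.get("reference") == target:
            return True
    return False


observation = {"resourceType": "Observation", "subject": {"reference": "Patient/123"}}
print(in_patient_context(observation, "123"))  # True
```

A production server would follow the FHIR Patient `CompartmentDefinition`, which lists the linking elements per resource type, and would apply the same restriction to search results.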

## Common Authorization Errors

| Status | Error | When |
|--------|-------|------|
| `401` | `invalid_token` | Token expired, malformed, or revoked |
| `403` | `insufficient_scope` | Valid token but missing required scope |
| `403` | `access_denied` | Resource outside the patient compartment (server-specific; not an RFC 6750 bearer error code) |
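
One way to report these errors is to pair a bearer `WWW-Authenticate` header (RFC 6750) with a FHIR `OperationOutcome` body. A minimal, framework-neutral sketch; `auth_error` is hypothetical, and the choice of issue code (`login` or `forbidden`) for each row is an assumption.

```python
from typing import Optional

# error -> (HTTP status, OperationOutcome issue code); the issue codes are assumed
ERRORS = {
    "invalid_token": (401, "login"),
    "insufficient_scope": (403, "forbidden"),
    "access_denied": (403, "forbidden"),
}
# Of the three, only these are bearer error codes defined by RFC 6750.
BEARER_ERRORS = {"invalid_token", "insufficient_scope"}


def auth_error(error: str, message: str, required_scope: Optional[str] = None) -> tuple:
    """Hypothetical helper: return (status, headers, body) for an auth failure."""
    status, issue_code = ERRORS[error]
    headers = {"Content-Type": "application/fhir+json"}
    if error in BEARER_ERRORS:
        challenge = f'Bearer error="{error}"'
        if required_scope:
            challenge += f', scope="{required_scope}"'
        headers["WWW-Authenticate"] = challenge
    body = {
        "resourceType": "OperationOutcome",
        "issue": [{"severity": "error", "code": issue_code, "diagnostics": message}],
    }
    return status, headers, body
```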
