# LOAD-CLAIMS — map a payer's raw claims into the canonical schema

Follow this guide when `SKILL.md` step 1 finds no claims DB yet, or when the user points at a raw source.
This is a **one-time onboarding per payer**: you author a re-runnable ingest, validate it, and
hand back a `.duckdb` path the sweep reads. The LLM does the mapping; detection stays deterministic.

**Canonical schema** (the contract): `${CLAUDE_PLUGIN_ROOT}/skills/fraud-detection/claims-schema.sql` —
six tables (`claims`, `claim_lines`, `claim_dx`, `members`, `enrollment`, `inpatient_stays`).
Read it first.

## 1. Discover the source

Your posture: **never dead-end.** The user often doesn't know the technical shape of their own
claims data. Every "I don't know" gets a next question that moves toward either (a) a connection
string / file path you can sample, or (b) the name of the person who can give you one. Keep going
until you have ~100 rows in front of you.

**Open with:** *"Where do your adjudicated claims live — a database I can connect to, files you
can drop somewhere, or a system name?"*

| If they say… | Next step |
|---|---|
| "Postgres / Snowflake / SQL Server / BigQuery / Oracle" | Ask for a **read-only connection string** (or `psql`/`sqlcmd` creds). Sample: `duckdb -c "ATTACH '<conn>' AS src; DESCRIBE; SELECT * FROM src.<t> LIMIT 100"`. DuckDB has native scanners for most. |
| "It's in our data warehouse / lake" | Same — that's a SQL endpoint. Ask which (Snowflake/Databricks/Redshift/BigQuery) and for a read role. Parquet on S3/GCS: `duckdb -c "SELECT * FROM read_parquet('s3://…/*.parquet') LIMIT 100"`. |
| "We get 837 files from the clearinghouse" | Ask for one file (any recent 837P/837I). `head -c 50k file.x12` → ISA/GS/ST envelope, 2300 (claim) / 2400 (line) / HI (dx) loops. |
| "We have a FHIR server / Claim resources" | Ask for the base URL + a bearer token (or an ndjson export). `head -n 5 *.ndjson \| jq '.resourceType, .item[0], .diagnosis[0]'`. |
| "CSV / Parquet / extracts" | Ask where they land. `duckdb -c "DESCRIBE SELECT * FROM read_csv_auto('<glob>')"`. |
| A **product name** — "Facets", "QNXT", "HealthEdge/HealthRules", "Epic Tapestry", "Availity", "Plexis" | These all sit on a SQL DB. Ask for a read connection to it and start from the platform's known claim/line tables (e.g. Facets `CMC_CLCL_CLAIM`/`CMC_CDML_CL_LINE`; QNXT `claim`/`claimdetail`). Web-search "<product> data dictionary claims tables" if the user doesn't know the names. |
| "There's an internal API" | Ask for the endpoint + auth and one example request. Write `ingest/<payer>/fetch.js` (paginate → ndjson), then treat as flat file. |
| **"I don't know"** | *"What do your analysts open when they need to look at a claim?"* — that tool's connection is your way in. Still nothing → *"Who on your data/IT side owns the claims warehouse? Can we loop them in?"* You're not blocked; you're routing to the owner. |
| "We can't give you direct access" | Ask for a **one-time extract**: ~6 months of professional + institutional claims with member IDs, as CSV/Parquet to a path you can read. That's enough to build the mapping; production access can follow. |

Once you can see ~100 rows, you have the column names/loops — move to §2.
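
For the internal-API row, a minimal sketch of the paginate → ndjson step in `fetch.js`. The page
shape (`items`, `next`), the `cursor` query parameter, bearer auth, and both function names are
assumptions; swap in whatever the user's example request shows. Global `fetch` needs Node 18+.

```javascript
// fetch.js sketch: page through an API and write one JSON object per line (ndjson).
const fs = require("fs");

// Assumption: each page is { items: [...], next: <cursor or null> } (hypothetical shape).
async function dumpNdjson(getPage, outPath) {
  const fd = fs.openSync(outPath, "w"); // truncate, so a re-run replaces the previous dump
  let count = 0;
  try {
    let cursor = null;
    do {
      const page = await getPage(cursor);
      for (const item of page.items) {
        fs.writeSync(fd, JSON.stringify(item) + "\n");
        count += 1;
      }
      cursor = page.next ?? null;
    } while (cursor !== null); // stop once the API returns no next cursor
  } finally {
    fs.closeSync(fd);
  }
  return count;
}

// Assumption: bearer auth and a `cursor` query parameter (both hypothetical).
function httpPager(endpoint, token) {
  return async (cursor) => {
    const url = new URL(endpoint);
    if (cursor !== null) url.searchParams.set("cursor", cursor);
    const res = await fetch(url, { headers: { Authorization: `Bearer ${token}` } });
    if (!res.ok) throw new Error(`HTTP ${res.status} from ${url.pathname}`);
    return res.json();
  };
}

module.exports = { dumpNdjson, httpPager };
```

Passing the pager in as a function keeps the API-specific part small and lets you try the loop
against canned pages before you have credentials.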

## 2. Propose the mapping

Write `~/.claude/data/healthcare/fraud-detection/ingest/<payer>/mapping.md` (override the parent
`~/.claude/data/healthcare` with `$CLAUDE_HEALTHCARE_DATA`): for **every** canonical column,
the source expression that fills it (or `NULL — not present in source`). Show it to the user and
get sign-off before writing the converter — this is the design review.
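
One way to enforce "every canonical column" is to render `mapping.md` from an object and fail on
any gap. This is a sketch: the two-column table layout, the `renderMapping` helper, and the source
column names are assumptions. Take the real column list
from `claims-schema.sql`.

```javascript
// Marker for a canonical column the source cannot fill.
const ABSENT = "NULL \u2014 not present in source";

// Hypothetical helper. `mapping` holds a source expression, or null for "reviewed, absent".
function renderMapping(canonical, mapping) {
  const unmapped = canonical.filter((col) => !(col in mapping));
  if (unmapped.length > 0) throw new Error("unmapped columns: " + unmapped.join(", "));

  // Escape pipes so SQL concatenation (||) does not split the markdown cell.
  const cell = (expr) => (expr === null ? ABSENT : "`" + expr.replace(/\|/g, "\\|") + "`");
  const rows = canonical.map((col) => "| `" + col + "` | " + cell(mapping[col]) + " |");
  return ["| Canonical column | Source expression |", "|---|---|", ...rows].join("\n");
}

// Source column names below are hypothetical.
const mappingMd = renderMapping(["claims.claim_id", "members.dod"], {
  "claims.claim_id": "plan_cd || clm_no",
  "members.dod": null,
});
console.log(mappingMd);
```

An explicit `null` records a reviewed absence, while a missing key stops the run, so a forgotten
column cannot pass the design review unnoticed.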

## 3. Write the converter

Produce `~/.claude/data/healthcare/fraud-detection/ingest/<payer>/ingest.sql` (or `.js` for X12/FHIR):

- **SQL source** → `INSERT INTO claims SELECT their_col AS claim_id, … FROM src.schema.table`
- **CSV/Parquet** → `CREATE TABLE claims AS SELECT … FROM read_csv('<glob>', …)` (same pattern as `fetch-reference.js`'s ingest specs)
- **X12 837** → `ingest.js` walks loops: 2300→`claims`, 2400 SV1/SV2→`claim_lines`, HI→`claim_dx`
- **FHIR** → `ingest.js` maps `Claim.item[]`→lines, `Claim.diagnosis[]`→dx, `Claim.provider`→billing_npi

Target DB: `~/.claude/data/healthcare/fraud-detection/data-cache/corpus.duckdb`. Apply `claims-schema.sql`
to it first so the tables exist with the right types.

## 4. Schema extension (additive only)

If the source carries a field detectors could use but `claims-schema.sql` lacks (e.g.
`place_of_service`, `taxonomy_code`, `drg`): propose `ALTER TABLE … ADD COLUMN …`, append it to
`claims-schema.sql` with a comment, and note it in `mapping.md`. **Never rename or drop** an
existing column — detectors depend on the names.
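
A rough guard for the additive-only rule, run over the proposed statements before they are
appended. It is a regex allow-list rather than a SQL parser, and it assumes unquoted identifiers
and simple types; `nonAdditive` and the example tables and types are hypothetical.

```javascript
// Allow only: ALTER TABLE <t> ADD COLUMN [IF NOT EXISTS] <col> <TYPE>[(n[, n])]
// Assumption: unquoted identifiers, single-word types, no defaults or constraints.
const ADD_COLUMN =
  /^ALTER\s+TABLE\s+\w+\s+ADD\s+COLUMN\s+(IF\s+NOT\s+EXISTS\s+)?\w+\s+\w+(\s*\([\d,\s]+\))?$/i;

// Hypothetical helper: return every statement that is not a plain ADD COLUMN.
function nonAdditive(sql) {
  return sql
    .replace(/--.*$/gm, "") // strip line comments
    .split(";")
    .map((stmt) => stmt.trim())
    .filter((stmt) => stmt !== "" && !ADD_COLUMN.test(stmt));
}

// Table placement and types here are illustrative.
const rejected = nonAdditive(`
  -- present in the source, missing from the canonical schema
  ALTER TABLE claim_lines ADD COLUMN IF NOT EXISTS place_of_service VARCHAR;
  ALTER TABLE claims RENAME COLUMN billing_npi TO npi;
`);
console.log(rejected); // only the RENAME statement is rejected
```

`IF NOT EXISTS` keeps the `ALTER` safe to apply again when the ingest is re-run.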

> **Medicaid note.** The `lob` argument (not a per-claim column) routes the NCCI detectors
> (D1/D2/D11) to the Medicaid MUE/PTP tables. State-specific Medicaid coverage policy (state plan
> amendments, fee schedules) arrives as a per-customer feed; it is not ingested from a public source.

## Members + enrollment

Two tables carry the beneficiary side of the corpus; both come from the **payer's member master /
834 enrollment feed**, not from claims:

- **`members`** — one row per person (`bene_id` PK). `dob`, `dod`, `sex`, `zip` straight from the
  member master. `dod` drives D3 after-death; the rest are context for adjudication/synthesis.
- **`enrollment`** — the coverage timeline: one row per contiguous coverage span
  (`bene_id`, `plan_id`, `program`, `enrolled_state`, `effective_from`, `effective_to`,
  `term_reason`). `program` is **constant across the payer's own feed** and equals the payer's line
  of business (`medicaid` for a Medicaid MCO, `medicare` for an MA plan). `enrolled_state` is the member's
  state of enrollment from the 834 / member master and routes state-excluded-provider checks (D3)
  and state policy lookup (D4/D19/D20).

**COB / TPL is encoded in `enrollment`, not a separate table.** A second span for the same
`bene_id` whose `[effective_from, effective_to]` overlaps the primary span but carries a
**different `program`** (e.g. a `medicare` span alongside the payer's `medicaid` span) IS the
other-coverage record D21 scans for. Ingest known other-coverage from the payer's COB/TPL file as
additional `enrollment` rows with the other payer's `program`; do not create a `cob` table.
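
To check that COB rows landed in that shape, the overlap rule can be sketched as below. This
illustrates the encoding and is not D21's code; ISO `YYYY-MM-DD` strings, the `otherCoverage`
name, and the sample rows are assumptions.

```javascript
// Assumption: dates are ISO strings (they compare correctly as text).
// Closed intervals overlap when each one starts on or before the other ends.
const overlaps = (a, b) =>
  a.effective_from <= b.effective_to &&
  b.effective_from <= a.effective_to;

// Hypothetical helper: spans with a different program that overlap a primary span.
function otherCoverage(enrollment, primaryProgram) {
  const primaryByBene = new Map();
  for (const span of enrollment) {
    if (span.program !== primaryProgram) continue;
    if (!primaryByBene.has(span.bene_id)) primaryByBene.set(span.bene_id, []);
    primaryByBene.get(span.bene_id).push(span);
  }
  return enrollment.filter(
    (span) =>
      span.program !== primaryProgram &&
      (primaryByBene.get(span.bene_id) ?? []).some((primary) => overlaps(primary, span))
  );
}

// Illustrative rows: B1 has concurrent coverage, B2 moved between programs with no overlap.
const hits = otherCoverage(
  [
    { bene_id: "B1", program: "medicaid", effective_from: "2024-01-01", effective_to: "2024-12-31" },
    { bene_id: "B1", program: "medicare", effective_from: "2024-06-01", effective_to: "2024-12-31" },
    { bene_id: "B2", program: "medicaid", effective_from: "2024-01-01", effective_to: "2024-03-31" },
    { bene_id: "B2", program: "medicare", effective_from: "2024-04-01", effective_to: "2024-12-31" },
  ],
  "medicaid"
);
console.log(hits.map((span) => span.bene_id)); // only B1
```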

## 5. Load + validate

Run the converter, then `~/.claude/data/healthcare/fraud-detection/ingest/<payer>/validate.sql`:

- row counts vs source
- null-rate per required column (`claim_id`, `billing_npi`, `hcpcs`, `dos_from`, `allowed_amount`)
- format checks: `billing_npi ~ '^\d{10}$'`, `hcpcs ~ '^[A-Z0-9]{5}$'`
- referential: every `claim_lines.claim_id` exists in `claims`

Report the counts and any validation failures.
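
For the X12/FHIR paths, the same four checks can also run on the converter's in-memory rows before
the load. This sketch complements `validate.sql` rather than replacing it; the `precheck` name
and the report keys are assumptions.

```javascript
// Required columns, checked in whichever table's rows carry them.
const REQUIRED = ["claim_id", "billing_npi", "hcpcs", "dos_from", "allowed_amount"];

// Count non-null values that fail the pattern; nulls are reported by the null rate instead.
const badFormat = (rows, col, pattern) =>
  rows.filter((row) => row[col] != null && !pattern.test(row[col])).length;

// Hypothetical helper. sourceCounts holds the expected row count per table.
function precheck(tables, sourceCounts) {
  const report = { countDelta: {}, nullRate: {} };
  for (const [name, rows] of Object.entries(tables)) {
    report.countDelta[name] = rows.length - sourceCounts[name]; // negative = rows lost
    for (const col of REQUIRED.filter((c) => rows.some((row) => c in row))) {
      const nulls = rows.filter((row) => row[col] == null).length;
      report.nullRate[`${name}.${col}`] = rows.length > 0 ? nulls / rows.length : 0;
    }
  }
  const allRows = Object.values(tables).flat();
  report.badNpi = badFormat(allRows, "billing_npi", /^\d{10}$/);
  report.badHcpcs = badFormat(allRows, "hcpcs", /^[A-Z0-9]{5}$/);

  // Referential check: lines whose claim_id has no parent claim.
  const claimIds = new Set(tables.claims.map((claim) => claim.claim_id));
  report.orphanLines = tables.claim_lines.filter((line) => !claimIds.has(line.claim_id)).length;
  return report;
}

module.exports = { precheck };
```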

## 6. Hand off

Print the absolute path to `~/.claude/data/healthcare/fraud-detection/data-cache/corpus.duckdb`. The main skill resumes with
`corpusDb=<that path>`. Detectors attach it alongside the public reference tables:

```sql
ATTACH '<dataRoot>/data-cache/reference/<q>/reference.duckdb' AS ref (READ_ONLY);
ATTACH '<dataRoot>/data-cache/corpus.duckdb'                  AS corpus;
```
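
A small sketch that resolves the absolute path to print and fills in those two statements. It
assumes `<dataRoot>` is the `fraud-detection` directory and that the `$CLAUDE_HEALTHCARE_DATA`
override from §2 applies to `data-cache` too; the function names are hypothetical, and `<q>` is
passed through unchanged.

```javascript
const os = require("os");
const path = require("path");

// Assumption: dataRoot = <parent>/fraud-detection, with the parent overridable by env var.
function dataRoot(env = process.env) {
  const parent =
    env.CLAUDE_HEALTHCARE_DATA || path.join(os.homedir(), ".claude", "data", "healthcare");
  return path.resolve(parent, "fraud-detection");
}

const corpusDb = (env) => path.join(dataRoot(env), "data-cache", "corpus.duckdb");

// Quote a path as a SQL string literal by doubling any single quotes.
const sqlLiteral = (text) => "'" + text.replace(/'/g, "''") + "'";

// Hypothetical helper: build both ATTACH statements for reference directory `q`.
function attachSql(q, env) {
  const ref = path.join(dataRoot(env), "data-cache", "reference", q, "reference.duckdb");
  return [
    `ATTACH ${sqlLiteral(ref)} AS ref (READ_ONLY);`,
    `ATTACH ${sqlLiteral(corpusDb(env))} AS corpus;`,
  ].join("\n");
}

console.log(`corpusDb=${corpusDb()}`);
```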
