# Propose new detectors — close the loop

Run this after a sweep to mine patterns the 22 existing detectors (D1-D22) don't cover. It produces TWO kinds of proposal:

- **Deterministic detector**: a `scripts/dNN-*.js` stub, used when the pattern is a SQL join + threshold
  against a citable reference table. It must clear the scrutiny gates, including a false-positive
  sweep, before it's worth reviewing.
- **Adjudicate-time check**: a markdown file in `$CLAUDE_HEALTHCARE_DATA/fraud-detection/checks/`,
  used when the pattern needs judgment but recurs often enough to codify. The adjudicate/synthesize
  prompts read this directory, so checks accumulate per payer without code changes.
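
A minimal sketch of how a prompt builder could pick up that directory, assuming one check per `<slug>.md` file. The helper names (`loadChecks`, `checksToPromptText`) and the prompt layout are hypothetical, not the plugin's actual loader.

```javascript
const fs = require('node:fs');
const path = require('node:path');

// Hypothetical helper: read every <slug>.md under <base>/fraud-detection/checks/.
// `base` stands for the value of $CLAUDE_HEALTHCARE_DATA.
function loadChecks(base) {
  const dir = path.join(base, 'fraud-detection', 'checks');
  if (!fs.existsSync(dir)) return []; // assumption: no directory means no checks yet
  return fs
    .readdirSync(dir)
    .filter((file) => file.endsWith('.md'))
    .sort() // stable order keeps the prompt text reproducible
    .map((file) => ({
      slug: path.basename(file, '.md'),
      text: fs.readFileSync(path.join(dir, file), 'utf8').trim(),
    }));
}

// Hypothetical layout: one heading per check, separated by blank lines.
function checksToPromptText(checks) {
  return checks.map((c) => `### ${c.slug}\n${c.text}`).join('\n\n');
}
```

Because the directory is listed on every call, a newly merged `.md` file takes effect on the next run with no code change.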

## Run

After step 5 of SKILL.md (you have `$FRAUD_OUT_DIR/referrals.final.json`), call the Workflow tool:
- scriptPath: `${CLAUDE_PLUGIN_ROOT}/skills/fraud-detection/workflows/propose-detectors.js`
- args: `{ corpusDb, quarter, lob, pluginRoot, dataRoot, outDir: $FRAUD_OUT_DIR }`

Write the workflow's return value to `$FRAUD_OUT_DIR/proposed-detectors.md` and surface it to the user.
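
A minimal sketch of assembling that call and saving its result. The helper names are hypothetical, and the Workflow tool invocation itself is left out.

```javascript
const fs = require('node:fs');
const path = require('node:path');

// Hypothetical helper: build { scriptPath, args } for the Workflow tool.
function buildWorkflowCall(env, { corpusDb, quarter, lob, pluginRoot, dataRoot }) {
  const outDir = env.FRAUD_OUT_DIR;
  // Step 5 of SKILL.md must have produced this file already.
  if (!fs.existsSync(path.join(outDir, 'referrals.final.json'))) {
    throw new Error('referrals.final.json not found: finish step 5 first');
  }
  return {
    scriptPath: path.join(
      env.CLAUDE_PLUGIN_ROOT, 'skills', 'fraud-detection', 'workflows', 'propose-detectors.js',
    ),
    args: { corpusDb, quarter, lob, pluginRoot, dataRoot, outDir },
  };
}

// Hypothetical helper: write the given text to proposed-detectors.md.
function writeProposals(outDir, text) {
  const target = path.join(outDir, 'proposed-detectors.md');
  fs.writeFileSync(target, text, 'utf8');
  return target;
}
```

Passing `env` as a parameter (for example `process.env`) keeps the helper easy to exercise outside a live session.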

## Scrutiny gates (why most candidates won't make it)

A candidate becomes a **deterministic detector** proposal only if it passes ALL of:
1. **Determinism**: expressible as a SQL predicate over corpus + reference tables (no LLM needed to fire)
2. **Citation**: names a public rule/table the finding traces to (NCCI, CFR, state policy, fee schedule)
3. **False-positive sweep**: the predicate returns zero hits on the corpus's clean claims (≥1 hit → reject)
4. **Non-duplication**: not already covered by D1-D22 (check the `scripts/dNN-*.js` headers)
5. **Reference availability**: the cited table is in `reference.duckdb`, OR `REFERENCE-DATA.md` says where to fetch it
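
Gate 3 can be sketched as a count query plus a zero-tolerance verdict. Every table and column name here (`clean_claims`, `ref_unit_limits`, `proc_code`, `units`, `code`, `max_units`) is a hypothetical stand-in for the real schema, as are the helper names; executing the SQL is left to the caller.

```javascript
// Hypothetical candidate: billed units exceed a reference limit (join + threshold).
// EXISTS counts each claim row once even if several reference rows match.
const examplePredicate = `EXISTS (
  SELECT 1 FROM ref_unit_limits AS r
  WHERE r.code = c.proc_code AND c.units > r.max_units
)`;

// Wrap a predicate in a count over the clean claims (assumed table, aliased as c).
function buildFpSweepSql(predicate) {
  return `SELECT count(*) AS hits FROM clean_claims AS c WHERE (${predicate})`;
}

// A single hit on clean claims rejects the candidate.
// Number() also accepts counts that a driver returns as BigInt or string.
function fpVerdict(hits) {
  return Number(hits) >= 1 ? 'reject' : 'pass';
}

const sweepSql = buildFpSweepSql(examplePredicate);
```

The predicate is spliced into the query as raw text, so a read-only database connection is the safer place to run it.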

Anything that fails gate 1 or 2 but is a real recurring pattern becomes an **adjudicate-time check** instead.
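
The routing across all five gates can be sketched as one function. The function and field names are hypothetical, and it assumes that a candidate qualifying as neither kind of proposal is simply dropped.

```javascript
// Hypothetical candidate shape: booleans for gates 1, 2, 4, 5, a hit count for
// gate 3, and a flag for "real recurring pattern".
function routeCandidate(c) {
  // Gates 1-2: no SQL form or no citation, so it can only become a check.
  if (!c.deterministic || !c.cited) {
    return c.recurring ? 'check' : 'dropped';
  }
  if (c.cleanClaimHits >= 1) return 'dropped'; // gate 3: false-positive sweep
  if (c.coveredByExisting) return 'dropped'; // gate 4: duplicate of D1-D22
  if (!c.referenceAvailable) return 'dropped'; // gate 5 (assumed outcome)
  return 'detector';
}

const route = routeCandidate({
  deterministic: false,
  cited: true,
  recurring: true,
}); // → 'check'
```

Testing gates 1 and 2 first means a candidate with no SQL predicate never reaches the sweep, which would have nothing to run.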

## Output

`$FRAUD_OUT_DIR/proposed-detectors.md` contains:
- Per deterministic proposal: id (next free `dNN`), scheme name, SQL predicate, citation, exposure
  formula, false-positive sweep result, a stub `dNN-*.js` body, and why D1-D22 don't cover it
- Per adjudicate-time check: the pattern, which existing detector it sharpens (D2/D4/D7/D13), and
  the check text to write to `checks/<slug>.md`

A human reviews and merges each proposal. Nothing auto-commits.
