# Fraud, Waste & Abuse Detection

Turn a claims dump into investigator-ready referral packets. 22 deterministic detectors catch
what rule engines catch — NCCI PTP/MUE edits, OIG/state exclusions, impossible days, global-period
unbundling, opt-out billing, TPL — then Claude adjudicates the judgment calls a rule engine can't:
was the modifier-59 pair clinically distinct? Is the utilization outlier explainable by case mix?
Does a secondary diagnosis satisfy the LCD? Every dollar traces to a deterministic source row;
every adjudication cites the policy text it relied on.

> **Not a determination of fraud.** Outputs describe "indicators consistent with [scheme]" and are
> intended for Special Investigations Unit (SIU) review only.
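
To show where the deterministic work ends and the judgment call begins, here is a minimal sketch
of a PTP check, not the shipped detector. The field names, row ids, placeholder codes (no real CPT
values), and the `detectPtp` helper are all assumptions. It considers only modifier 59 and the
X{E,S,P,U} modifiers, not the full set of NCCI-associated modifiers.

```javascript
// Hypothetical PTP rows. Modifier indicator: 0 = no bypass allowed,
// 1 = bypass allowed with an appropriate modifier, 9 = not applicable.
const ptpEdits = [
  { rowId: "ptp-1", col1: "CODE_A", col2: "CODE_B", modifierIndicator: 1 },
  { rowId: "ptp-2", col1: "CODE_A", col2: "CODE_C", modifierIndicator: 0 },
];

// Assumption: only these modifiers count as a bypass in this sketch.
const BYPASS = new Set(["59", "XE", "XS", "XP", "XU"]);

// Hypothetical helper: flag column-2 lines billed with their column-1 partner.
function detectPtp(lines, edits) {
  const findings = [];
  for (const edit of edits) {
    if (edit.modifierIndicator === 9) continue;
    for (const a of lines.filter((l) => l.code === edit.col1)) {
      for (const b of lines.filter((l) => l.code === edit.col2)) {
        // The pair only matters for the same member, provider, and date of service.
        if (a.member !== b.member || a.npi !== b.npi || a.dos !== b.dos) continue;
        const hasBypass = [...a.modifiers, ...b.modifiers].some((m) => BYPASS.has(m));
        findings.push({
          sourceRow: edit.rowId, // the reference row behind the dollars
          lineId: b.lineId,
          exposureCents: b.paidCents,
          // A permitted bypass modifier turns a rule hit into a clinical question.
          needsAdjudication: edit.modifierIndicator === 1 && hasBypass,
        });
      }
    }
  }
  return findings;
}

// Illustrative claim lines for one encounter.
const encounter = { member: "m1", npi: "npi-1", dos: "2026-01-15" };
const claimLines = [
  { ...encounter, lineId: "l1", code: "CODE_A", modifiers: [], paidCents: 20000 },
  { ...encounter, lineId: "l2", code: "CODE_B", modifiers: ["59"], paidCents: 7500 },
  { ...encounter, lineId: "l3", code: "CODE_C", modifiers: ["59"], paidCents: 4000 },
];

console.log(detectPtp(claimLines, ptpEdits));
```

In this sketch `l2` goes on to adjudication because its edit permits a modifier, while `l3` stands
on the rule alone: an indicator of 0 means modifier 59 cannot bypass the edit.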

## What you get

Each run writes a `~/.claude/data/healthcare/fraud-detection/out/run-<timestamp>/` directory with:

- **`index.html`**: a sortable, ranked dashboard of every flagged provider, with dollar exposure,
  scheme mix, finding count, top adjudication outcomes, and links into the packets.
- **Per-provider referral packets** (`packet-<npi>.html` + `.xlsx`): dollar exposure, scheme
  narrative, the exact NCCI/PFS/LEIE/LCD row that triggered each finding, the implicated claim
  lines, the adjudicator's reasoning, and a verbatim policy excerpt (MLN1783722, the NCCI Policy
  Manual, or the governing LCD/state-manual paragraph).
- **Stage snapshots** (`referrals.json`, `adjudicated.json`, `synthesized.json`): the full audit
  trail. The adjudicate stage may **dismiss or downgrade** a finding, but never add one or change
  its dollar amount.

Both **Medicaid and Medicare** are supported: one `lob` (line of business) flag selects the right
NCCI tables, state exclusion lists, and state policy text.

## Quickstart

All fetched data and run output land in `~/.claude/data/healthcare/fraud-detection/`, never under
the plugin install path. Set `$CLAUDE_HEALTHCARE_DATA` to override the parent directory.

```bash
cd skills/fraud-detection                # from the plugin root (plugins/healthcare)
export CLAUDE_HEALTHCARE_DATA="${CLAUDE_HEALTHCARE_DATA:-$HOME/.claude/data/healthcare}"
node scripts/fetch-reference.js 2026q3   # one-time: NCCI/PFS/LEIE/MCD/benchmarks → $CLAUDE_HEALTHCARE_DATA/fraud-detection/data-cache/ (~2GB)
# follow LOAD-CLAIMS.md to populate $CLAUDE_HEALTHCARE_DATA/fraud-detection/data-cache/corpus.duckdb from your claims extract
claude                                   # then: /fraud-detection
```

Watch the per-finding fan-out live with `/workflows`. To run only the deterministic floor (the
detect stage, no model calls), use
`node scripts/screen.js "$CLAUDE_HEALTHCARE_DATA/fraud-detection/data-cache/corpus.duckdb" 2026q3 medicaid`,
which writes `$CLAUDE_HEALTHCARE_DATA/fraud-detection/out/run-*/referrals.json`.
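
If you script against the output, you need to resolve the data directory the same way the shell
snippet does and pick the newest run. A minimal sketch in CommonJS; `dataDir` and `latestReferrals`
are hypothetical helpers, and it assumes file modification time identifies the newest run.

```javascript
const fs = require("node:fs");
const os = require("node:os");
const path = require("node:path");

// Hypothetical helper: like ${CLAUDE_HEALTHCARE_DATA:-...}, unset or empty falls back to the default.
function dataDir(env = process.env) {
  const parent =
    env.CLAUDE_HEALTHCARE_DATA || path.join(os.homedir(), ".claude", "data", "healthcare");
  return path.join(parent, "fraud-detection");
}

// Hypothetical helper: path of the most recently written referrals.json, or null if none exists.
function latestReferrals(env = process.env) {
  const out = path.join(dataDir(env), "out");
  if (!fs.existsSync(out)) return null;
  const files = fs
    .readdirSync(out)
    .filter((name) => name.startsWith("run-"))
    .map((name) => path.join(out, name, "referrals.json"))
    .filter((file) => fs.existsSync(file))
    // Assumption: newest mtime means newest run; the timestamp format is not parsed.
    .sort((a, b) => fs.statSync(b).mtimeMs - fs.statSync(a).mtimeMs);
  return files[0] ?? null;
}

console.log(latestReferrals() ?? "no runs yet");
```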

## How it works

```
corpus.duckdb ──► [1] DETECT  — 22 deterministic detectors (D1–D22), zero model calls,
                                citation gate: every finding carries its source-row id
                       │
                       ▼
                 [2] ADJUDICATE — per-finding LLM judge on the gray-area detectors
                                (D2 unbundling · D4 medical-necessity · D7 outlier · D13 global-period);
                                $-audit: post-adjudication exposure ≤ tier-1 floor, always
                       │
                       ▼
                 [3] SYNTHESIZE — provider narratives + adversarially-verified novel leads
                                (cross-detector patterns, ownership rings, referral loops)
                       │
                       ▼
                 dashboard · referral packets · xlsx
```

Full detector grid, data lineage, and design rationale: [ARCHITECTURE.html](ARCHITECTURE.html).

## Bring your own claims

- **Your claims** → [LOAD-CLAIMS.md](LOAD-CLAIMS.md). Map your 837/encounter feed into six tables
  (`claims`, `claim_lines`, `claim_dx`, `members`, `enrollment`, `inpatient_stays`) per
  [`claims-schema.sql`](claims-schema.sql) and load them into
  `~/.claude/data/healthcare/fraud-detection/data-cache/corpus.duckdb` (or the equivalent path
  under `$CLAUDE_HEALTHCARE_DATA`).
- **Public reference data** → [REFERENCE-DATA.md](REFERENCE-DATA.md). `fetch-reference.js` pulls
  NCCI edits, Physician Fee Schedule (PFS) RVUs, the OIG exclusion list (LEIE), revoked/opt-out
  lists, Medicare Coverage Database (MCD) coverage, Part B/D/DME benchmarks, ownership data, and
  Medicaid policy text for 51 jurisdictions into a versioned `reference.duckdb`. All public, all
  reproducible.

## What it doesn't do

- **Not a real-time edit engine**: it is a retrospective sweep that generates SIU leads, not a
  pre-pay claims editor.
- **Not a determination**: every output is an indicator for human investigation.
- **Not a black box**: if a finding can't cite its NCCI/PFS/LCD/LEIE source row, the citation gate
  drops it before it reaches the model.

## CPT® / data licensing

CPT® codes and descriptions are copyright American Medical Association. CPT is a registered
trademark of the AMA. Use of CPT in this tool requires a valid AMA CPT license; payers
processing claims typically hold one. The NCCI, PFS, and MCD datasets this tool ingests carry
the AMA's standard license notice (see the header of any fetched NCCI file). This tool does
not redistribute CPT content; it reads the files you fetch under your license.
