---
name: fraud-detection
description: Screen a Medicare/Medicaid claims corpus for fraud, waste, and abuse (FWA) and produce ranked, fully cited investigation referrals for an SIU / program-integrity team. Use when asked to run a fraud sweep, screen claims for FWA, find billing anomalies, or generate investigation referrals over a claims dataset.
---

# Fraud Detection — claims screening → cited investigation

Screens a Medicare/Medicaid claims corpus against the public rulebook (NCCI Medically Unlikely
Edits (MUE), the OIG exclusion list (LEIE), CMS enrollment, the Physician Fee Schedule (PFS)) and
produces **ranked, fully cited investigation referrals** for a special investigations unit (SIU).
The skill **orchestrates a three-tier investigation**: a deterministic floor (scripts, no model calls)
detects, the model adjudicates the findings, and the model then writes the narratives. Every dollar
or rule allegation traces back to the floor.

## Output framing
- **"Indicators consistent with [scheme]," not "fraud."** A pattern match doesn't establish intent;
  that is a downstream investigative/legal determination. This is standard SIU language and the
  framing the renderers use.
- **Render for review.** The skill writes packets to `$CLAUDE_HEALTHCARE_DATA/fraud-detection/out/`;
  the payer's SIU workflow decides what to do with them. The model never sends or publishes them
  on its own.

## Inputs
- **The payer's claims** in `corpus.duckdb` (canonical 6-table schema: `claims-schema.sql`). Getting
  this is **step 1** below — without it nothing else matters.
- **Quarter** (the NCCI/PFS rule set to cite against, e.g. `2026q3`).
- **Line of business** (`medicare` / `medicaid`).
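
A malformed input is cheaper to catch before any fetch or sweep starts. A minimal sketch, assuming
the quarter format generalizes from `2026q3` (four digits, lowercase `q`, 1 to 4); `check_brief` is
a hypothetical helper, not a plugin script:

```bash
# Hypothetical helper: sanity-check the three inputs.
# Assumption: quarters look like YYYYqN with N in 1-4 (inferred from 2026q3).
check_brief() {
  corpus="$1"; quarter="$2"; lob="$3"
  [ -f "$corpus" ] || { echo "missing corpus: $corpus" >&2; return 1; }
  case "$quarter" in
    [0-9][0-9][0-9][0-9]q[1-4]) ;;
    *) echo "bad quarter: $quarter" >&2; return 1 ;;
  esac
  case "$lob" in
    medicare|medicaid) ;;
    *) echo "bad line of business: $lob" >&2; return 1 ;;
  esac
  echo "ok"
}

# Demo: an empty placeholder file stands in for a real corpus.
demo="$(mktemp -d)"
: > "$demo/corpus.duckdb"
check_brief "$demo/corpus.duckdb" 2026q3 medicaid   # prints "ok"
```

This only confirms the file exists; it does not compare the tables against `claims-schema.sql`.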

## Data root
All fetched and generated state lives **outside** the plugin install path (which is wiped on upgrade),
at `~/.claude/data/healthcare/fraud-detection/`. Override the parent directory with
`$CLAUDE_HEALTHCARE_DATA` (each skill appends its own name). Below, `data-cache/` and `out/` are
subdirectories of `$CLAUDE_HEALTHCARE_DATA/fraud-detection`. Resolve it at the start of a run, and
repeat the export in any later Bash call that uses it (exports do not persist across calls):
```bash
export CLAUDE_HEALTHCARE_DATA="${CLAUDE_HEALTHCARE_DATA:-$HOME/.claude/data/healthcare}"
```
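
Every location where this skill keeps fetched/generated state hangs off that one variable. A small sketch that derives
them in one place; the paths are the ones used in this file, while `fraud_path` and its keys are
hypothetical names for illustration:

```bash
export CLAUDE_HEALTHCARE_DATA="${CLAUDE_HEALTHCARE_DATA:-$HOME/.claude/data/healthcare}"

# Hypothetical helper: map a short key to a path under the skill's data root.
fraud_path() {
  root="$CLAUDE_HEALTHCARE_DATA/fraud-detection"
  case "$1" in
    corpus)     printf '%s\n' "$root/data-cache/corpus.duckdb" ;;
    reference)  printf '%s\n' "$root/data-cache/reference/$2/reference.duckdb" ;;  # $2 = quarter
    enrichment) printf '%s\n' "$root/data-cache/enrichment" ;;
    out)        printf '%s\n' "$root/out" ;;
    *)          echo "unknown key: $1" >&2; return 1 ;;
  esac
}

fraud_path corpus
fraud_path reference 2026q3
```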

## Steps
1. **Get the payer's claims into `corpus.duckdb`.** Open with: *"Where do your adjudicated claims
   live?"* and follow `${CLAUDE_PLUGIN_ROOT}/skills/fraud-detection/LOAD-CLAIMS.md` — it walks you
   and the user from "I don't know" to a populated `$CLAUDE_HEALTHCARE_DATA/fraud-detection/data-cache/corpus.duckdb`. If they
   already have a `.duckdb` with the canonical tables (schema:
   `${CLAUDE_PLUGIN_ROOT}/skills/fraud-detection/claims-schema.sql`), use it directly.

   Then draft the brief (`corpusDb` path, quarter, line of business) and confirm scope with the user.
2. **Seed the public reference layer (first run / new quarter only).** Detectors cite against
   `$CLAUDE_HEALTHCARE_DATA/fraud-detection/data-cache/reference/<quarter>/reference.duckdb`.
   If that file is missing for the requested quarter, fetch it now. The fetch prints a
   `✓ name (size)` progress line per source as the ~34 sources land:
   ```bash
   # Replace 2026q3 with the requested quarter.
   node "${CLAUDE_PLUGIN_ROOT}/skills/fraud-detection/scripts/fetch-reference.js" 2026q3
   node "${CLAUDE_PLUGIN_ROOT}/skills/fraud-detection/scripts/fetch-enrichment.js"
   ```
   Requires `unzip` and `pdftotext` (poppler) on PATH; both ship with most distros / `brew install
   poppler`. Needs real network egress — if you see "Could not resolve host" for cms.gov / oig.hhs.gov,
   the command sandbox is blocking it; re-run with sandbox disabled. Policy PDFs (NCCI manual, MLN articles) land under `reference/<q>/policy/*.txt`
   for grep; everything keyed lands in `reference.duckdb`. Skip if already present. If a fetch fails
   or a table is missing, see `REFERENCE-DATA.md` for source URLs and recovery.
3. **Create the run directory.** Each invocation lands in its own minute-stamped directory so prior
   runs are preserved side by side (two runs started in the same minute share one directory). Every
   script honors `FRAUD_OUT_DIR`:
   ```bash
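   # Re-resolve the data root: exports from earlier Bash calls do not carry over.
   export CLAUDE_HEALTHCARE_DATA="${CLAUDE_HEALTHCARE_DATA:-$HOME/.claude/data/healthcare}"
   export FRAUD_OUT_DIR="$CLAUDE_HEALTHCARE_DATA/fraud-detection/out/run-$(date +%Y%m%d-%H%M)"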
   mkdir -p "$FRAUD_OUT_DIR"
   echo "$FRAUD_OUT_DIR"
   ```
   Use the printed absolute path verbatim as `outDir` in the next step.
4. **Run the investigation** by calling the **Workflow** tool with:
   - `scriptPath`: `${CLAUDE_PLUGIN_ROOT}/skills/fraud-detection/workflows/investigate.js`
   - `args`: `{ "corpusDb": "<abs path to corpus.duckdb>", "quarter": "2026q3", "lob": "medicaid", "pluginRoot": "${CLAUDE_PLUGIN_ROOT}/skills/fraud-detection", "dataRoot": "<abs $CLAUDE_HEALTHCARE_DATA/fraud-detection>", "outDir": "<abs FRAUD_OUT_DIR from step 3>" }`
     (`quarter` and `lob` shown are examples; use the values from the brief)

   The workflow runs three stages (see "How it works"):
   - **Detect** — runs the deterministic sweep (`scripts/screen.js`, zero model) → `$FRAUD_OUT_DIR/referrals.detect.json`.
   - **Adjudicate** — one agent per judgment-required finding (D2/D4/D7/D13) sets `status` + `adjudication.reason`; mechanical detectors auto-confirm. Adjudicate may dismiss or downgrade, never add.
   - **Synthesize** — one agent per provider writes the investigator narrative, plus novel-lead discovery with adversarial verification.

   Tell the user they can watch the fan-out live with `/workflows`.
5. **Materialize the stage snapshots + render** (required: this is the reviewable deliverable). The
   workflow sandbox has no filesystem, so write its return value to disk and let `apply-stages.js`
   produce the auditable per-stage snapshots. **`FRAUD_OUT_DIR` does not persist across separate Bash
   calls**, so re-export it (to the same absolute path you printed in step 3) at the top of every
   shell block that needs it.

   Use the **Write** tool to save the workflow's return JSON verbatim to
   `$FRAUD_OUT_DIR/workflow-result.json` (it can exceed 50KB, so don't heredoc it through Bash). Then:
   ```bash
   export FRAUD_OUT_DIR="<abs path from step 3>"
   node "${CLAUDE_PLUGIN_ROOT}/skills/fraud-detection/scripts/apply-stages.js"
   ```
   This writes `$FRAUD_OUT_DIR/referrals.adjudicated.json`, `referrals.final.json`, `referrals.json`
   (canonical, = final), and the renderer sidecars (`source-excerpts.json`, `providers.json`).

   Then render the packets FIRST, then the dashboard (the dashboard only links a provider row to its
   packet if that packet file already exists), then the xlsx:
   ```bash
   export FRAUD_OUT_DIR="<abs path from step 3>"
   node "${CLAUDE_PLUGIN_ROOT}/skills/fraud-detection/scripts/render-packet.js" --all
   node "${CLAUDE_PLUGIN_ROOT}/skills/fraud-detection/scripts/render-dashboard.js"
   node "${CLAUDE_PLUGIN_ROOT}/skills/fraud-detection/scripts/render-xlsx.js"
   ```
   → `$FRAUD_OUT_DIR/provider-packet-<npi>.html` ×N, `index.html`, `referrals.xlsx`.
6. **Show the dashboard** so the user can validate it visually.
   - **Claude Code Desktop with the preview tool available**: serve the run directory and open it
     in the side-pane preview — `npx serve "$FRAUD_OUT_DIR"` (the dashboard is `index.html`,
     so the root URL is the dashboard; packet links resolve as siblings).
   - **Otherwise** (terminal CLI, no preview tool): use the OS opener on
     `$FRAUD_OUT_DIR/index.html` — try in order, stop at the first that works:
     ```bash
     f="$FRAUD_OUT_DIR/index.html"
     open "$f" 2>/dev/null \            # macOS
       || xdg-open "$f" 2>/dev/null \   # Linux
       || wslview "$f" 2>/dev/null \    # WSL
       || powershell.exe start "$(wslpath -w "$f")" 2>/dev/null \  # WSL→Windows fallback
       || cmd.exe /c start "" "$f" 2>/dev/null \                   # Windows
       || echo "Could not auto-open; open manually: $f"
     ```
   Skip this entirely in a headless/non-interactive run (eval, CI, Cowork) — just report the path.
   Don't fail the run if opening/serving fails.
7. **Relay** the ranked referrals (NPI, schemes, exposure $, confidence) and total exposure from
   the workflow result, quoting its numbers verbatim. Surface `meta.disclaimer` if it is set. Do
   not add any dollar amount or rule the deterministic floor did not produce. **End the response with the
   run-directory path on its own line** so downstream graders/tools can locate the artifacts:
   ```
   Run directory: <absolute $FRAUD_OUT_DIR>
   ```
8. **Close the loop** (optional) — see `${CLAUDE_PLUGIN_ROOT}/skills/fraud-detection/PROPOSE-DETECTORS.md`
   to mine this run for new detector candidates and payer-specific adjudicate-time checks.
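
The skip-or-fetch decision and tool requirements in step 2 can be checked up front. A minimal
sketch; `reference_status` and `missing_tools` are hypothetical helpers, and treating a zero-byte
`reference.duckdb` as missing is an assumption:

```bash
# Hypothetical helper: $1 = skill data root, $2 = quarter. Prints "skip" or "fetch".
# Assumption: an empty file (e.g. from an interrupted fetch) counts as missing, hence -s.
reference_status() {
  db="$1/data-cache/reference/$2/reference.duckdb"
  if [ -s "$db" ]; then echo "skip"; else echo "fetch"; fi
}

# Hypothetical helper: print each named tool that is not on PATH.
missing_tools() {
  for tool in "$@"; do
    command -v "$tool" >/dev/null 2>&1 || printf '%s\n' "$tool"
  done
}

# Demo against a throwaway data root.
root="$(mktemp -d)"
reference_status "$root" 2026q3   # prints "fetch"
mkdir -p "$root/data-cache/reference/2026q3"
echo placeholder > "$root/data-cache/reference/2026q3/reference.duckdb"
reference_status "$root" 2026q3   # prints "skip"
missing_tools unzip pdftotext     # lists whichever of the two is not installed
```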
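
The `args` object in step 4 expects absolute paths, so one option is to assemble it from resolved
values and refuse anything relative. A sketch assuming POSIX paths with no quotes or backslashes
(nothing is JSON-escaped); `workflow_args` and the demo paths are hypothetical:

```bash
# Hypothetical helper. Argument order: corpusDb quarter lob pluginRoot dataRoot outDir
# Assumption: values contain no double quotes or backslashes, so no JSON escaping is done.
workflow_args() {
  [ "$#" -eq 6 ] || { echo "expected 6 arguments" >&2; return 1; }
  for p in "$1" "$4" "$5" "$6"; do
    case "$p" in
      /*) ;;
      *) echo "not an absolute path: $p" >&2; return 1 ;;
    esac
  done
  printf '{ "corpusDb": "%s", "quarter": "%s", "lob": "%s", "pluginRoot": "%s", "dataRoot": "%s", "outDir": "%s" }\n' "$@"
}

# Demo with placeholder paths.
workflow_args /data/corpus.duckdb 2026q3 medicaid /plugin /data /data/out/run-1
```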
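
Step 5 has two checkable outcomes: the listed artifacts exist, and the packets were rendered before
the dashboard. A rough check, assuming file modification times reflect render order;
`check_run_dir` and the NPI in the demo are hypothetical:

```bash
# File names taken from steps 4 and 5.
expected="workflow-result.json referrals.detect.json referrals.adjudicated.json
referrals.final.json referrals.json source-excerpts.json providers.json index.html referrals.xlsx"

# Hypothetical helper: prints one line per problem, nothing if the run directory looks complete.
check_run_dir() {
  dir="$1"
  for f in $expected; do   # unquoted on purpose: split the list on whitespace
    [ -f "$dir/$f" ] || echo "missing: $f"
  done
  for p in "$dir"/provider-packet-*.html; do
    [ -e "$p" ] || continue   # no packets: the glob stayed literal
    # Assumption: a packet newer than index.html may not be linked from the dashboard.
    if [ -f "$dir/index.html" ] && [ "$p" -nt "$dir/index.html" ]; then
      echo "rendered after dashboard: ${p##*/}"
    fi
  done
}

# Demo: all artifacts present, but one packet is a minute newer than the dashboard.
run="$(mktemp -d)"
for f in $expected; do touch -t 202601010000 "$run/$f"; done
touch -t 202601010001 "$run/provider-packet-0000000001.html"
check_run_dir "$run"   # prints "rendered after dashboard: provider-packet-0000000001.html"
```

If a packet is flagged, re-running `render-dashboard.js` should pick up the missing link.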

## The inviolable line
The model adjudicates, explores, and narrates freely, but **any dollar or rule allegation must trace
to a detect-stage deterministic recompute** (the gate in `scripts/gate.js`). Adjudicate may **dismiss
or downgrade** a finding (with an auditable reason), but it never adds one or changes its dollars.
Synthesize-stage narratives are separate, clearly marked model output and never introduce a number the
floor did not compute.
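
The adjudicate rule amounts to an invariant between two snapshots. A minimal sketch, assuming a
flattened tab-separated view with amounts in integer cents; the columns, status names, and
`check_adjudication` are hypothetical (the real snapshots are JSON):

```bash
# Hypothetical layout: $1 = detect (id, cents); $2 = adjudicated (id, cents, status, reason).
# Prints each violation and exits non-zero if there is any.
check_adjudication() {
  awk -F'\t' '
    FILENAME == ARGV[1] { base[$1] = $2; next }
    !($1 in base)       { print "added: " $1; bad = 1; next }
    $2 != base[$1]      { print "dollars changed: " $1; bad = 1 }
    $3 != "confirmed" && $4 == "" { print "no reason: " $1; bad = 1 }
    END { exit bad + 0 }
  ' "$1" "$2"
}

# Demo with made-up findings.
d="$(mktemp -d)"
printf 'F1\t120000\nF2\t45000\n' > "$d/detect.tsv"
printf 'F1\t120000\tconfirmed\t\nF2\t45000\tdismissed\tdocumented exception\n' > "$d/ok.tsv"
printf 'F1\t150000\tconfirmed\t\nF3\t9000\tconfirmed\t\n' > "$d/bad.tsv"
check_adjudication "$d/detect.tsv" "$d/ok.tsv" && echo "invariant holds"
check_adjudication "$d/detect.tsv" "$d/bad.tsv" || echo "invariant violated"
```

The second call reports `dollars changed: F1` and `added: F3`; the reasoned dismissal in the first
call passes.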

## Enrichment — local cached data (canonical), MCPs for interactive only
The deterministic pipeline reads enrichment from **local cached files** (`scripts/fetch-enrichment.js`
→ `$CLAUDE_HEALTHCARE_DATA/fraud-detection/data-cache/enrichment/`, loaded via `scripts/enrichment.js`),
so a run needs no runtime auth, does not drift as upstream sources change, and is fully reproducible.
The healthcare plugin's bundled MCP servers (CMS Coverage / ICD-10 / NPI Registry) are for
**interactive adjudicate/synthesize exploration** only; the pipeline does not depend on them.
The enrichment sources are:
- **ICD-10-CM** — code validity / description (NLM Clinical Tables)
- **CMS Coverage (LCD/NCD)** — medical-necessity policy index; cached, feeds D4 adjudication
- **NPI Registry** — provider taxonomy/status

## How it works (plugin layout)
- **Entry skill** — this file; orchestrates the workflow, never does the math.
- **Workflow** — `workflows/investigate.js` (Claude Code dynamic Workflow): Detect → Adjudicate → Synthesize.
- **Deterministic sweep** — `scripts/screen.js <corpus.duckdb> <quarter> <lob>` runs all detectors and
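  writes `$FRAUD_OUT_DIR/referrals.json` (in a workflow run the detect-stage snapshot is
  `referrals.detect.json`, and step 5 rewrites `referrals.json` as the final version). Zero model calls.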
- **Detectors** — `scripts/dNN-*.js` (one deterministic module each, sharing the Finding shape).
- **Pipeline** — `scripts/pipeline.js` (run → gate → roll up → rank → `referrals.json`).
- **Citation gate** — `scripts/gate.js` (independently recomputes every cited number; uncited or
  non-reproducing findings are dropped — "citation-or-zero").
- **Reference data** — `scripts/reference-data.js` loads `$CLAUDE_HEALTHCARE_DATA/fraud-detection/data-cache/reference/` (NCCI/MUE, LEIE, PFS,
  enrollment), fetched by `scripts/fetch-reference.js`, versioned by date-of-service quarter.
- **Enrichment** — `scripts/enrichment.js` loads `$CLAUDE_HEALTHCARE_DATA/fraud-detection/data-cache/enrichment/`, fetched by `fetch-enrichment.js`.
- **Stage merge** — `scripts/apply-stages.js` (workflow return → `referrals.adjudicated.json` / `.final.json`).
- **Renderers** — `scripts/render-dashboard.js` (→ `index.html`), `render-packet.js`, `render-xlsx.js` → `$FRAUD_OUT_DIR/`.

Every allegation cites a public rule with a value the gate independently recomputes, or it is dropped.
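
A toy version of that "citation-or-zero" rule for an MUE-style finding, not the logic of
`scripts/gate.js`. It assumes the limit applies per claim line and that exposure is
(billed units − limit) × unit rate; the file layouts, codes, limits, and `gate` function are all
hypothetical:

```bash
# Hypothetical inputs (tab-separated, amounts in cents):
#   $1 reference: code, unit limit
#   $2 claims:    line id, code, billed units, unit rate
#   $3 findings:  finding id, line id, citation, alleged exposure
# Prints only findings that are cited AND whose exposure reproduces from $1 and $2.
gate() {
  awk -F'\t' '
    FILENAME == ARGV[1] { limit[$1] = $2; next }
    FILENAME == ARGV[2] { code[$1] = $2; units[$1] = $3; rate[$1] = $4; next }
    {
      id = $1; line = $2; cite = $3; alleged = $4
      if (cite == "" || !(line in code) || !(code[line] in limit)) next   # uncited or untraceable
      excess = units[line] - limit[code[line]]   # assumption: per-line limit
      if (excess > 0 && excess * rate[line] == alleged) print id "\t" alleged
    }
  ' "$1" "$2" "$3"
}

g="$(mktemp -d)"
printf 'CODE-A\t2\n' > "$g/ref.tsv"
printf 'L1\tCODE-A\t5\t2500\nL2\tCODE-A\t4\t2500\n' > "$g/claims.tsv"
printf 'F1\tL1\tMUE CODE-A\t7500\n' >  "$g/findings.tsv"   # (5 - 2) * 2500 = 7500: kept
printf 'F2\tL2\tMUE CODE-A\t9000\n' >> "$g/findings.tsv"   # recomputes to 5000: dropped
printf 'F3\tL2\t\t5000\n'           >> "$g/findings.tsv"   # right amount, no citation: dropped
gate "$g/ref.tsv" "$g/claims.tsv" "$g/findings.tsv"
```

The check is independent because it reads units, rate, and limit from the claims and reference
files, using the finding's own number only as the value to match.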
