# scripts/ — reference-data layer

## Adding a detector

Drop in a `scripts/dNN-<slug>.js` exporting
`detector = {id, tier, scheme, label, cat, needsJudgment, link?, run(claims, ctx)}`.
`registry.js` auto-discovers it and derives SCHEME/LINKS/NEEDS_JUDGMENT/COVERED_SCHEMES
automatically; `screen.js` writes the roster into the `referrals.index.json` meta for the sandboxed
workflows. The only manual touches are:

- `source-row.js` ROW_SPECS (if the detector has a citable reference-table row)
- the `ARCHITECTURE.html` grid
- the `REFERENCE-DATA.md` table row

## One storage layer, two read paths

Every reference table lives in **`~/.claude/data/healthcare/fraud-detection/data-cache/reference/<q>/reference.duckdb`**
(override the parent `~/.claude/data/healthcare` with `$CLAUDE_HEALTHCARE_DATA`) as a named table,
with provenance (sourceUrl / release / rows / fetchedAt) in the sibling `reference.meta.json`.
The raw source files (CSVs, unzipped TXTs) **stay on disk** alongside the .duckdb and are never
deleted; the one exception is the temporary CSV of a `cms-catalog` source, removed after ingest.
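
A minimal sketch of that path resolution, showing that the env var replaces only the parent
directory and everything below it stays fixed. The helper name `referencePaths` is hypothetical,
and `q` stands for the `<q>` path segment.

```javascript
const os = require("node:os");
const path = require("node:path");

// Hypothetical helper: resolves the database and its provenance file for one <q> segment.
function referencePaths(q, env = process.env) {
  // $CLAUDE_HEALTHCARE_DATA overrides ~/.claude/data/healthcare and nothing below it.
  const parent =
    env.CLAUDE_HEALTHCARE_DATA || path.join(os.homedir(), ".claude", "data", "healthcare");
  const dir = path.join(parent, "fraud-detection", "data-cache", "reference", q);
  return {
    db: path.join(dir, "reference.duckdb"),
    meta: path.join(dir, "reference.meta.json"),
  };
}
```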

- **Detectors / source-row / anything cited** → read DuckDB (`duck.js` `query()`). Exact, indexed,
  one row not a 50 MB grep.
- **Discovery / Synthesize agents** → may grep raw files OR `duckdb … -c "DESCRIBE t; SELECT * LIMIT 5"`.
  Same discoverability, far fewer tokens. Raw files are the audit trail; nothing depends on them.
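
The discovery probe can be sketched as a thin wrapper over the CLI, assuming `duckdb` is on `PATH`.
The helpers `probeArgs` and `probe` are hypothetical, and opening with `-readonly` is an addition
here, not something the scripts are known to do.

```javascript
const { execFileSync } = require("node:child_process");

// Hypothetical helper: argv for a schema-plus-sample probe of one table.
function probeArgs(dbPath, table) {
  const ident = `"${table.replaceAll('"', '""')}"`; // quote the SQL identifier
  // -readonly is an assumption: it keeps a probe from modifying the database.
  return ["-readonly", dbPath, "-c", `DESCRIBE ${ident}; SELECT * FROM ${ident} LIMIT 5`];
}

// Hypothetical helper: runs the probe without a shell and returns the CLI's stdout.
function probe(dbPath, table) {
  return execFileSync("duckdb", probeArgs(dbPath, table), { encoding: "utf8" });
}
```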

## fetch-reference.js: three ingest paths into the same .duckdb, plus a disk-only PDF path

| kind | source shape | how it lands |
|---|---|---|
| `cms-catalog` | data.cms.gov DCAT entry (clean CSV) | resolve URL from data.json → curl → `ingestCsv()` (iconv-fallback) → table. tmp CSV deleted. |
| `csv` / `zip` / `mcd-coverage` with `ingest:` | clean-header CSV after fetch/unzip | `ingestLocalCsv()` → `CREATE TABLE AS SELECT * FROM read_csv(glob, …opts)`. Raw files kept. |
| `zip` with `preprocess:` | fixed-width or otherwise non-CSV | `preprocess(dir)` runs first (e.g. `fixedWidthToCsv()`), writes a clean headered CSV, then `ingest:` reads it normally. |
| `pdf` | prose policy doc (NCCI manual, MLN article) | curl → `pdftotext -layout` → `policy/<name>.txt`. No DuckDB table. |

**What goes in DuckDB vs filesystem-only:** `reference.duckdb` holds the keyed tables detectors join
against (HCPCS, NPI, ICD-10, county, …). Un-keyed prose (policy manuals, MLN PDFs) stays on disk as
`policy/*.{pdf,txt}`; adjudicate prompts cite those files by name, and nothing queries them by key.

`--ingest-only` skips fetch/unzip and re-runs preprocess + ingest over the already-cached files. Use
it when a `read_csv` option or column spec changes.
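
The effect of `--ingest-only` on `csv` / `zip` / `mcd-coverage` sources can be sketched as a step planner. The `plan`
helper and its step labels are hypothetical; check `fetch-reference.js` for the real
behavior.

```javascript
// Hypothetical planner: lists the steps a source would go through, in order.
function plan(source, { ingestOnly = false } = {}) {
  switch (source.kind) {
    case "csv":
    case "zip":
    case "mcd-coverage": {
      const steps = ingestOnly ? [] : ["fetch/unzip"];
      if (source.preprocess) steps.push("preprocess"); // must precede ingest
      if (source.ingest) steps.push("ingestLocalCsv");
      return steps;
    }
    default:
      throw new Error(`kind not covered by this sketch: ${source.kind}`);
  }
}

const aocLike = { kind: "zip", preprocess: () => {}, ingest: { table: "aoc", glob: "aoc.csv" } };
console.log(plan(aocLike, { ingestOnly: true })); // [ 'preprocess', 'ingestLocalCsv' ]
```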

## Per-source quirks (why the `ingest.opts` differ)

| table | quirk | handled by |
|---|---|---|
| `mue` | row 1 is a multi-line **quoted** AMA copyright cell (Latin-1); row 2 is the header with an embedded newline in `"HCPCS/\nCPT Code"` | `opts: {skip:2, encoding:'latin-1', strict_mode:false, columns:{…}}` + `select` to parse `mai` int from `"2 Date of Service Edit: …"` |
| `ptp` | tab-delimited, 6-row banner header; ships as **4 files**, two `.TXT` and two `.txt` | `glob:"*.[tT][xX][tT]"`, `opts:{skip:6, delim:'\t', columns:{…}}`; ingest runs only on f4 (the last file) so all parts are present |
| `pfs` | 10-row title/copyright preamble, 32 positional columns | `opts:{skip:10, all_varchar:true}` + `select` projects the ~10 columns detectors use |
| `aoc` | **fixed-width**, no delimiter | `preprocess: fixedWidthToCsv(…)` → `aoc.csv`, then plain `read_csv` |
| `leie`, `article_x_*`, `lcd*`, `ncd_*` | clean header row 1 | plain `read_csv(header=true)` |
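
A minimal sketch of how an `ingest:{table, glob, opts, select}` spec could become one DuckDB
statement. The helpers `sqlLiteral` / `ingestSql` are hypothetical and the directory, glob and
column names are placeholders, not the body of `ingestLocalCsv()`.

```javascript
// Hypothetical helper: renders a JS value as a DuckDB literal (objects become structs).
function sqlLiteral(v) {
  if (typeof v === "string") return `'${v.replaceAll("'", "''")}'`;
  if (typeof v === "number" || typeof v === "boolean") return String(v);
  const fields = Object.entries(v).map(([k, x]) => `${sqlLiteral(k)}: ${sqlLiteral(x)}`);
  return `{${fields.join(", ")}}`;
}

// Hypothetical helper: `table` and `select` are trusted config and are inlined as-is.
function ingestSql({ table, glob, opts = { header: true }, select = "*" }, dir) {
  const args = [sqlLiteral(`${dir}/${glob}`)];
  for (const [k, v] of Object.entries(opts)) args.push(`${k} = ${sqlLiteral(v)}`);
  return `CREATE TABLE ${table} AS SELECT ${select} FROM read_csv(${args.join(", ")})`;
}

// mue-style spec; the glob and the col_* names are placeholders.
const mueSql = ingestSql(
  {
    table: "mue",
    glob: "*.csv",
    opts: {
      skip: 2,
      encoding: "latin-1",
      strict_mode: false,
      columns: { col_a: "VARCHAR", col_b: "VARCHAR", col_c: "VARCHAR" },
    },
    // Keeps the leading digits of "2 Date of Service Edit: ..." as an integer.
    select: "col_a, col_b, TRY_CAST(regexp_extract(col_c, '^[0-9]+') AS INTEGER) AS mai",
  },
  "/path/to/dir"
);
console.log(mueSql);
```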

If a new source has a clean header, just add `ingest:{table, glob}`. If it's messy, prefer a
`preprocess` that emits a clean CSV over piling on more `read_csv` options: the resulting CSV is
greppable and the ingest stays uniform.
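
A minimal sketch of the core of such a `preprocess` for a fixed-width file. This is not the repo's
`fixedWidthToCsv()`: the function names, the `{name, start, end}` column spec, the offsets and the
sample row are all hypothetical.

```javascript
// Quotes a cell only when it contains a comma, quote or line break.
function csvCell(value) {
  return /[",\r\n]/.test(value) ? `"${value.replaceAll('"', '""')}"` : value;
}

// Hypothetical helper: slices each non-blank line at [start, end) and emits a headered CSV.
// Omitting `end` takes the rest of the line.
function fixedWidthTextToCsv(text, cols) {
  const header = cols.map((c) => csvCell(c.name)).join(",");
  const rows = text
    .split(/\r?\n/)
    .filter((line) => line.trim() !== "")
    .map((line) => cols.map((c) => csvCell(line.slice(c.start, c.end).trim())).join(","));
  return [header, ...rows].join("\n") + "\n";
}

// Hypothetical layout and data, not the real aoc offsets.
const cols = [
  { name: "code_a", start: 0, end: 5 },
  { name: "code_b", start: 6, end: 11 },
  { name: "note", start: 12 },
];
console.log(fixedWidthTextToCsv("AAAA1 BBBB1 x, y\n", cols));
// code_a,code_b,note
// AAAA1,BBBB1,"x, y"
```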

## Identity-keyed tables and the payer overlay

`leie` / `revoked_providers` are identity-keyed (NPI). The payer's own exclusion/credentialing rows
are merged onto `ctx.leie` / `ctx.revoked` at `buildContext()` time from the `*_overlay` tables in
`corpus.duckdb`. **`source-row.js` pulls D3/D10 rows from the overlay-merged ctx Maps, not the
public `reference.duckdb`**, so payer-supplied rows resolve alongside the OIG/CMS lists. Code-keyed
tables (mue/ptp/pfs/aoc/coverage) use real HCPCS/ICD-10 codes and pull straight from DuckDB.
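
A minimal sketch of the overlay merge, showing why a payer-only NPI resolves from the ctx Map but
would miss in the public table. The `mergeOverlay` helper and the sample rows are placeholders, and
no sample NPI is in both lists; `buildContext()` may differ.

```javascript
// Hypothetical helper: builds one NPI-keyed Map from the public list plus the payer overlay.
function mergeOverlay(publicRows, overlayRows) {
  const byNpi = new Map();
  for (const row of publicRows) byNpi.set(row.npi, row);
  for (const row of overlayRows) byNpi.set(row.npi, row);
  return byNpi;
}

// Placeholder NPIs.
const ctx = { leie: mergeOverlay([{ npi: "npi-a" }], [{ npi: "npi-b" }]) };
console.log(ctx.leie.has("npi-b")); // true
```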

## Scale path

Small corpora run in memory: `loadCorpus` returns an array and the detectors iterate over it. At
250K+ claims, the detectors run as DuckDB joins instead: claims stay in-table, each `dNN-*.js` issues
`CREATE TABLE findings_dNN AS SELECT … FROM claims JOIN <ref>`, and adjudicate/synthesize agents
query per NPI on demand instead of receiving the full sweep. The reference tables are already in
place for those joins.
