# State Medicaid policy crawl: loop instructions

Called from `/loop` (self-paced). Each tick: discover ONE state's Medicaid provider-policy index,
scrape its policy-PDF links in Chrome, write `<state>.json`, and flip that state's row in `STATES.md`.

## Per-tick steps

1. **Pick the next state.** Read `STATES.md` and find the first `[ ]` row. If there is none, the
   crawl is done: stop the loop.

2. **Discover the index URL.** Web-search:
   `<state name> Medicaid provider manual policy guidelines billing site:.gov`. The target is the
   state Medicaid agency's provider-manual / policy-guidelines index (NOT a CMS.gov or KFF summary
   page). Common agency/portal names: `eMedNY` (NY), `TMHP` (TX), `Medi-Cal` (CA), `AHCA` (FL),
   `HHSC` (TX), `DMAS` (VA), `MassHealth` (MA), `TennCare` (TN), `AHCCCS` (AZ).

3. **Open it in Chrome and read the page.** Use `mcp__claude-in-chrome__navigate` +
   `get_page_text` (state sites often return 403 to curl). Identify the policy/billing-guideline
   documents by looking for "Provider Manual", "Policy Guidelines", "Billing Guidelines",
   "Coverage Policy", "Clinical Coverage", "Provider Handbook", and per-specialty PDFs.

4. **If the page is a hub** (links to per-specialty sub-pages), follow 2–3 of the most
   detector-relevant ones (Transportation/NEMT, Personal Care/HCBS, Physician, Pharmacy, DME) and
   capture their PDF links. Don't crawl exhaustively; the target is ~10–20 docs per state.

5. **Write `<state>.json`** (lowercase 2-letter code, sibling to `ny.json`) in the same shape as
   `ny.json`: `name`, `kind:"state-policy"`, `state`, `index`, `fetchVia` (`"browser"` if curl
   403s, else `"curl"`), `out:"policy/<st>"` (`<st>` is the same lowercase code), and
   `docs:[{title, detector, url, pp}]`. Fill `url` with the actual PDF href when you find one;
   leave it `null` if reaching the PDF needs a deeper click. Tag `detector` with the D-id(s) the
   doc would inform (D4/D15/D16/D19/D20/D23/D3).

6. **Update `STATES.md`**: flip `[ ]` → `[x]`, fill Index URL + PDF count + a one-line note
   (e.g. "TMHP portal, login-gated for fee schedules but manuals are public").

7. **Commit** `<state>.json` + `STATES.md` with message `state-policy: add <ST> scraper config`.
   Don't push on every tick; push every ~5 states and when the loop stops.
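
Steps 1 and 6 are plain text edits on the checklist. A minimal sketch for the `STATES.md`
markdown table, whose columns are `| | State | Index URL (discovered) | PDFs | Notes |` (the
sample rows and the helpers `nextState` / `markDone` are hypothetical):

```javascript
// Row layout: | [ ] | State | Index URL (discovered) | PDFs | Notes |
const OPEN_ROW = /^\|\s*\[ \]\s*\|\s*([A-Z]{2})\s*\|/;

// Step 1 (hypothetical helper): code of the first unchecked row, or null when the crawl is done.
function nextState(md) {
  for (const line of md.split('\n')) {
    const m = OPEN_ROW.exec(line);
    if (m) return m[1];
  }
  return null;
}

// Step 6 (hypothetical helper): flip the row for `st` and fill its columns.
function markDone(md, st, { index, pdfCount, note }) {
  // Collapse the note to one line and escape pipes so the table stays intact.
  const safeNote = note.replace(/\s+/g, ' ').trim().replace(/\|/g, '\\|');
  return md
    .split('\n')
    .map((line) => {
      const m = OPEN_ROW.exec(line);
      return m && m[1] === st
        ? `| [x] | ${st} | ${index} | ${pdfCount} | ${safeNote} |`
        : line;
    })
    .join('\n');
}

// Placeholder checklist, not real crawl data.
const before = [
  '| [x] | AL | https://example.org/al | 12 | done |',
  '| [ ] | AK | | | |',
  '| [ ] | AZ | | | |',
].join('\n');

const st = nextState(before); // 'AK'
const after = markDone(before, st, { index: 'https://example.org/ak', pdfCount: 0, note: 'login-gated' });
console.log(nextState(after)); // AZ
```

Skipped states (login-gated, maze-like) still need their row flipped; otherwise the next tick picks
the same state again.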
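
The link triage in steps 3 and 4 can be approximated with a keyword filter. A rough sketch, assuming
the page's anchors are already available as `{text, href}` pairs (how they are pulled out of Chrome
is left open; `pickPdfLinks` and the sample URLs are hypothetical):

```javascript
// Keywords taken from steps 3 and 4. Word boundaries keep "dme" from matching "amendment".
const RELEVANT = new RegExp(
  '\\b(provider manual|policy guidelines|billing guidelines|coverage policy|' +
    'clinical coverage|provider handbook|transportation|nemt|personal care|' +
    'hcbs|physician|pharmacy|dme)\\b',
  'i'
);

// Hypothetical helper: keep relevant, de-duplicated PDF links, capped at the ~20-doc target.
function pickPdfLinks(links, pageUrl, max = 20) {
  const seen = new Set();
  const picked = [];
  for (const { text, href } of links) {
    if (picked.length >= max) break;
    let url;
    try {
      url = new URL(href, pageUrl); // resolve relative hrefs against the page
    } catch {
      continue; // unparseable href
    }
    url.hash = ''; // "#page=2" points at the same file
    // Only paths ending in ".pdf" pass; handler-style URLs such as getDocument/<id> are missed.
    if (!/\.pdf$/i.test(url.pathname) || !RELEVANT.test(text) || seen.has(url.href)) continue;
    seen.add(url.href);
    picked.push({ title: text.trim(), url: url.href });
  }
  return picked;
}

// Placeholder anchors, not a real state site.
const picked = pickPdfLinks(
  [
    { text: 'DME Billing Guidelines', href: 'docs/dme.pdf' },
    { text: 'DME Billing Guidelines', href: 'docs/dme.pdf#page=2' },
    { text: 'State Plan Amendment', href: 'spa.pdf' },
    { text: 'Pharmacy', href: '/pharmacy/' },
  ],
  'https://example.org/providers/index.html'
);
console.log(picked.map((d) => d.url)); // only the DME PDF survives
```

A relevant link that is not a PDF (the `Pharmacy` entry here) is a candidate sub-page for step 4, or
a doc with `url: null` in step 5.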
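
A quick shape check before committing can catch a malformed step 5 config. A minimal sketch built
only from the fields listed in that step; `ny.json` remains the reference. `checkConfig` and
the sample values are hypothetical:

```javascript
const DETECTORS = new Set(['D3', 'D4', 'D15', 'D16', 'D19', 'D20', 'D23']);
const REQUIRED = ['name', 'kind', 'state', 'index', 'fetchVia', 'out', 'docs'];

// Hypothetical helper: returns a list of problems (empty means the shape looks right).
function checkConfig(cfg, st) {
  const problems = REQUIRED.filter((k) => !(k in cfg)).map((k) => `missing ${k}`);
  if (cfg.kind !== 'state-policy') problems.push('kind must be "state-policy"');
  if (!['browser', 'curl'].includes(cfg.fetchVia)) problems.push('fetchVia must be browser or curl');
  if (cfg.out !== `policy/${st}`) problems.push(`out must be policy/${st}`);
  if (!Array.isArray(cfg.docs)) return [...problems, 'docs must be an array'];

  cfg.docs.forEach((doc, i) => {
    if (!doc.title) problems.push(`docs[${i}]: missing title`);
    if (!('pp' in doc)) problems.push(`docs[${i}]: missing pp`); // presence only, value unchecked
    if (doc.url !== null && !/^https?:\/\//.test(doc.url)) {
      problems.push(`docs[${i}]: url must be absolute or null`);
    }
    // Pull the D-id(s) out of the tag.
    const ids = String(doc.detector ?? '').match(/D\d+/g) ?? [];
    if (ids.length === 0 || !ids.every((id) => DETECTORS.has(id))) {
      problems.push(`docs[${i}]: bad detector tag`);
    }
  });
  return problems;
}

// Placeholder config; "zz" is not a real state code.
const sample = {
  name: 'Example Medicaid policy',
  kind: 'state-policy',
  state: 'ZZ',
  index: 'https://example.org/manuals',
  fetchVia: 'browser',
  out: 'policy/zz',
  docs: [{ title: 'Provider Manual', detector: 'D4', url: null, pp: null }],
};
console.log(checkConfig(sample, 'zz')); // []
```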

## What NOT to do

- Don't download the PDFs in the loop; that's `fetch-reference.js`'s job once the configs exist.
- Don't try states whose manuals require login/registration; note "login-gated" and move on.
- Don't spend more than 5 min per state; if the site is a maze, capture the index URL + a note and
  move on.

## Output target

51 `<state>.json` configs + a filled `STATES.md`. Then `fetch-reference.js` gets ONE `state-policy`
handler that reads `state-policy/*.json` and fetches each `docs[].url` →
`data-cache/reference/<q>/policy/<state>/<slug>.{pdf,txt}`.
