# State Medicaid policy scrape — checklist

One row per state (plus DC). The loop picks the first `[ ]` row, discovers the state's index URL, scrapes policy-PDF
links in Chrome, writes `<state>.json` (the fetch-reference source entry), and flips the row to `[x]`.
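
One pass of that loop could look like the minimal sketch here, which covers only the checklist
bookkeeping. The function names, the `scrape` callback (standing in for URL discovery and the Chrome
scrape), and the `out_dir` argument are placeholders.

```python
import json
import re
from pathlib import Path
from typing import Callable, Optional

# An unchecked table row at the start of a line; captures the two-letter state code.
PENDING_ROW = re.compile(r"^\| \[ \] \| ([A-Z]{2}) \|", re.MULTILINE)


def next_pending(markdown: str) -> Optional[str]:
    """Return the state code of the first unchecked row, or None if all are done."""
    match = PENDING_ROW.search(markdown)
    return match.group(1) if match else None


def mark_done(markdown: str, state: str) -> str:
    """Check off one state's row and leave every other row unchanged."""
    updated, count = re.subn(
        rf"^\| \[ \] \| {re.escape(state)} \|",
        f"| [x] | {state} |",
        markdown,
        count=1,
        flags=re.MULTILINE,
    )
    if count == 0:
        raise ValueError(f"no pending row for {state}")
    return updated


def run_once(checklist: Path, out_dir: Path, scrape: Callable[[str], dict]) -> Optional[str]:
    """Process the next pending state; return its code, or None when finished."""
    text = checklist.read_text(encoding="utf-8")
    state = next_pending(text)
    if state is None:
        return None
    # Hypothetical callback: discovers the index URL and collects links in Chrome.
    entry = scrape(state)
    target = out_dir / f"{state}.json"
    target.write_text(json.dumps(entry, indent=2), encoding="utf-8")
    # Flip the row only after the JSON is on disk.
    checklist.write_text(mark_done(text, state), encoding="utf-8")
    return state
```

Because the row is flipped last, a scrape that raises leaves the state unchecked, and the next pass retries it.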

| | State | Index URL (discovered) | PDFs | Notes |
|---|---|---|---:|---|
| [x] | NY | https://www.health.ny.gov/guidance/ohip/medicaid/index.htm | ~60 | curl 403s; ~2,500 pp |
| [x] | TX | https://www.tmhp.com/resources/provider-manuals/tmppm | 15 | TMPPM monthly per-chapter PDFs; curl works, no login |
| [x] | CA | https://mcweb.apps.prd.cammis.medi-cal.ca.gov/publications | 16 | Medi-Cal manuals: 26 communities, per-section PDFs at `/file/manual?fn=<slug>.pdf`; curl 403s; pharmacy carved to Medi-Cal Rx |
| [x] | FL | https://ahca.myflorida.com/medicaid/rules/adopted-rules-service-specific-policies.html | 17 | AHCA 59G-4 coverage policies; ~80 per-service PDFs, curl works, no login |
| [x] | OH | https://medicaid.ohio.gov/resources-for-providers/billing | 15 | No single manual: policy = OAC 5160-xx chapters (HTML) + ODM billing-guideline PDFs; `static/*` paths need browser |
| [x] | PA | https://www.pa.gov/agencies/dhs/resources/for-providers/promise/promise-provider-handbooks-guides | 13 | PROMISe handbooks + per-provider-type billing-guide PDFs; index link-list broken on new pa.gov AEM, PDFs found via site: search; curl 200, no login |
| [x] | IL | https://hfs.illinois.gov/medicalproviders/handbooks/chapter200.html | 14 | HFS Chapter-200 per-specialty handbook PDFs (A-200..T-200); curl works, no login; HCBS waivers not on this index |
| [x] | GA | https://www.mmis.georgia.gov/portal/PubAccess.Provider%20Information/Provider%20Manuals/tabId/17/Default.aspx | 17 | GAMMIS DNN portal; ~70 Part II manuals behind category-select + per-row `__doPostBack` download (no static URLs); browser-only |
| [x] | NC | https://medicaid.ncdhhs.gov/providers/program-specific-clinical-coverage-policies | 16 | ~150 numbered Clinical Coverage Policies; direct /download PDFs, curl works, no login |
| [x] | MI | https://www.michigan.gov/mdhhs/doing-business/providers/providers/medicaid/policyforms/medicaid-provider-manual | 1 | MDHHS single monolithic PDF (~23 MB, quarterly); no per-chapter URLs — chapters are internal bookmarks; curl works |
| [x] | NJ | https://www.njmmis.com/documentDownload.aspx?fileType=19C807B2-D8D9-4711-BBEE-2C28B6E81BDF | 15 | NJMMIS Billing Supplements: ASP.NET dropdown postback (28 provider types), PDFs at `?document=<file>.pdf`; curl works. True manuals = N.J.A.C. 10:49+ on LexisNexis (HTML only) |
| [x] | VA | https://vamedicaid.dmas.virginia.gov/manuals/provider-manuals-library | 18 | DMAS MES library — 22 per-service manuals, each Ch I–VI PDFs (Ch I/III shared); curl works, no login; PDF URLs embed revision dates |
| [x] | WA | https://www.hca.wa.gov/billers-providers-partners/prior-authorization-claims-and-billing/provider-billing-guides-and-fee-schedules | 14 | HCA Apple Health billing guides: single accordion index, 176 dated `*-bg-*.pdf` inline; curl 200, no login. NEMT brokered, HCBS/personal-care under DSHS not HCA |
| [x] | AZ | https://www.azahcccs.gov/PlansProviders/RatesAndBilling/FFS/providermanual.html | 14 | AHCCCS FFS Provider Billing Manual — 29 per-chapter PDFs, curl works, no login; no standalone lab chapter; AMPM is the coverage-policy companion |
| [x] | MA | https://www.mass.gov/lists/masshealth-provider-manuals | 18 | MassHealth Provider Manual Series — ~50 type-specific manuals; Subch 4 (130 CMR regs) + Subch 6 (codes) per type; each doc is a PDF+DOCX pair with inconsistent -N suffixes; curl 200, no login |
| [x] | TN | https://www.tn.gov/tenncare/policy-guidelines/policies.html | 17 | TennCare fully managed-care — ~47 short policy PDFs (curl 200); Rules ch.1200-13 on tnsosfiles (S3, 403); 4 legacy TCMIS manuals behind ASP dropdown |
| [x] | IN | https://www.in.gov/medicaid/providers/provider-references/bulletins-banner-pages-and-reference-modules/ihcp-provider-reference-modules/ | 16 | IHCP Provider Reference Modules: ~60 per-topic PDFs at `/files/modules/<slug>.pdf`; curl works, no login |
| [x] | MO | https://mydss.mo.gov/mhd/provider-manuals | 15 | MO HealthNet ~40 program manuals; `/media/pdf/<slug>` wrappers → dated DOCX (most) or PDF; curl 200, no login |
| [x] | MD | https://health.maryland.gov/mmcp/pages/provider-information.aspx | 16 | No manual hub — policy = COMAR 10.09.xx chapters (dsd.maryland.gov→regs.maryland.gov, per-section HTML) + scattered MDH manual/fee-schedule PDFs; curl 200, no login |
| [x] | WI | https://www.forwardhealth.wi.gov/WIPortal/Subsystem/KW/Display.aspx | 13 | ForwardHealth Online Handbook: portal app w/ AMA license click-through (no static index); per-section archival PDFs at `/kw/pdf/<slug>.pdf`; curl 200, no login |
| [x] | CO | https://hcpf.colorado.gov/billing-manuals | 18 | HCPF per-provider-type billing manuals are HTML pages (~40 slugs), not PDFs; curl 403s site-wide — browser-only |
| [x] | MN | https://www.dhs.state.mn.us/main/idcplg?IdcService=GET_DYNAMIC_CONVERSION&RevisionSelectionMethod=LatestReleased&dDocName=ID_000094 | 15 | MHCP Provider Manual — HTML-only (Stellent ?dDocName=), ~55 sections, no PDFs; Radware bot-manager blocks curl → browser |
| [x] | SC | https://www.scdhhs.gov/providers/provider-manual-list | 11 | SCDHHS: 26 per-type manuals, stable PDFs at `provider.scdhhs.gov/internet/pdf/manuals/<slug>/Manual.pdf`; curl works, no login; no NEMT/Lab manual (brokered / inside Physicians) |
| [x] | AL | https://medicaid.alabama.gov/content/Gated/7.6.1G_Provider_Manuals.aspx | 16 | Quarterly per-chapter PDFs (Apr 2026); index .aspx has CPT/CDT click-through but chapter PDFs curl 200 direct; no ambulance/NET billing chapter — used Admin Code 560-X-18 |
| [x] | LA | https://www.lamedicaid.com/provweb1/Providermanuals/ProviderManuals.htm | 15 | lamedicaid.com (Gainwell): ~40 chapters, one full-chapter PDF each at `manuals/<CODE>/<CODE>.pdf`; curl works, no login |
| [x] | KY | https://www.chfs.ky.gov/agencies/dms/provider/Pages/default.aspx | 18 | CHFS DMS hub — per-PT sub-pages → Provider Type Summary PDFs + 907 KAR regs (HTML); curl works, no login |
| [x] | OR | https://www.oregon.gov/oha/HSD/OHP/Pages/Policies.aspx | 14 | OHA HSD: policy = OAR Ch.410 divisions (HTML on secure.sos.state.or.us), no provider manual; curl works w/ UA; lab inside Div 130 Med-Surgical |
| [x] | OK | https://oklahoma.gov/ohca/policies-and-rules/xpolicy/medical-providers-fee-for-service.html | 15 | OHCA OAC 317 Ch.30 xpolicy tree — ~85 per-specialty HTML Parts + Provider Billing Manual PDF; curl 200, no login |
| [x] | CT | https://www.ctdssmap.com/CTPortal/Information/Publications | 17 | ctdssmap DNN portal: 12-chapter manual, Ch7/Ch8 per-provider-type via dropdown postback; PDFs at `Get-Download-File?URI=Manuals/<slug>.pdf`, curl 200, no login |
| [x] | UT | https://medicaid.utah.gov/utah-medicaid-official-publications/?folder=Documents/manuals/pdfs/Medicaid%20Provider%20Manuals/ | 15 | DHHS folder-browser; 27 per-service folders → one dated PDF each on medicaid-documents.dhhs.utah.gov; curl 200, no login; no standalone Lab manual |
| [x] | IA | https://hhs.iowa.gov/about/policy-manuals/medicaid-provider | 14 | Iowa HHS ~50 per-service chapter PDFs at `/media/<id>/download?inline`; curl 200, no login; NEMT brokered (no FFS manual) |
| [x] | NV | https://dhcfp.nv.gov/Resources/AdminSupport/Manuals/MSM/MSMHome/ | 14 | DHCFP MSM: ~45 numbered-chapter PDFs (dated revisions per chapter sub-page); curl 200, no login; dhcfp.nv.gov 301 → nevadamedicaid.nv.gov |
| [x] | AR | https://humanservices.arkansas.gov/divisions-shared-services/medical-services/helpful-information-for-providers/manuals/ | 14 | AR DHS: ~62 provider types; per-program Section II DOCX at `/wp-content/uploads/<SLUG>_II.docx` + shared Section I/III; curl 200, no login; NET brokered |
| [x] | MS | https://medicaid.ms.gov/providers/administrative-code/ | 14 | Admin. Code Title 23 — 39 per-Part PDFs on one flat index (wp-content/uploads, dated filenames); curl 200, no login; entire-code PDF also linked |
| [x] | KS | https://portal.kmap-state-ks.us/PublicPage/Public/ProviderManuals | 15 | KMAP portal: 50 per-service FFS manuals behind Kendo dropdown (ContentID → rev-suffixed PDF); whole site OAM-gated, curl 302 → obrar.cgi; browser-only |
| [x] | NM | https://www.hca.nm.gov/providers/rules-nm-administrative-code/ | 16 | HCA/MAD Program Rules = NMAC 8.3xx per-part PDFs (~75 total) on SRCA rtssaas CDN; curl 200, no login; no standalone Lab rule |
| [x] | NE | https://rules.nebraska.gov/rules?agencyId=37&titleId=226 | 14 | Title 471 NAC on SoS rules portal (React SPA); ~43 per-chapter PDFs via `/api/fileStorage/GetAsByteArray/chapter-pdfs/<blob>`; curl 200 (HEAD 405), no login; no standalone Lab chapter |
| [x] | WV | https://bms.wv.gov/providers/policy-manuals | 16 | BMS ~40 numbered chapters (5xx per-service); per-chapter sub-pages → `/media/<id>/download?inline` PDFs; curl 200, no login; old dhhr.wv.gov/bms paths dead |
| [x] | ID | https://www.idmedicaid.com/Provider%20Guide/Provider%20Handbook.aspx | 15 | Gainwell SharePoint: 23 per-service Provider Guidelines PDFs at `/Provider%20Guidelines/<Name>.pdf`; curl 200, no login; pharmacy carved to PBM (idaho.fhsc.com) |
| [x] | HI | https://medquest.hawaii.gov/en/plans-providers/fee-for-service/provider-manual.html | 14 | Med-QUEST FFS Provider Manual — 21 per-chapter PDFs (PMChp##.pdf) on one flat index; curl 200, no login; mostly managed-care state so FFS manual is residual |
| [x] | NH | https://nhmmis.nh.gov/portals/wps/portal/BillingManuals | 16 | NH MMIS portal — Vol I + 30 Vol II per-type PDFs (WCM ?MOD=AJPERES UUIDs); curl 200, no login; no standalone Physician/DME/Pharmacy manual |
| [x] | ME | https://www.maine.gov/sos/rulemaking/agency-rules/mainecare-benefits-manual | 15 | MaineCare Benefits Manual (10-144 CMR Ch.101) on SOS site — ~55 Ch.II per-service sections, all DOCX (not PDF), revision-stamped filenames; curl 200, no login |
| [x] | MT | https://medicaidprovider.mt.gov/ | 15 | ~36 per-service manuals as HTML at /manuals/<slug> (no PDFs), enumerable via sitemap.xml; curl 200 w/ UA, no login; no standalone Lab manual |
| [x] | RI | https://eohhs.ri.gov/providers-partners/provider-manuals-guidelines/medicaid-provider-manual | 14 | EOHHS Drupal hub — ~28 per-type sub-pages; mixed versioned PDFs + HTML-only (Physician/Pharmacy/HomeHealth); NEMT brokered; curl 200, no login |
| [x] | DE | https://medicaidpublications.dhss.delaware.gov/docs/search/EntryId/36 | 14 | DMAP DNN/DMX repo (Gainwell): 31 per-type Provider Policy Manual PDFs at `?Command=Core_Download&EntryId=<n>`; curl 200, no login; no NEMT manual (managed-care brokered) |
| [x] | SD | https://dss.sd.gov/medicaid/providers/billingmanuals/ | 18 | DSS Billing & Policy Manual — ~100 per-chapter PDFs on one flat index (General/Professional/HCBS/Pharmacy/...); curl 200, no login |
| [x] | ND | https://www.hhs.nd.gov/healthcare/medicaid/provider/manuals-and-guidelines | 17 | ND HHS flat index, ~90 per-chapter PDFs at `/sites/.../medicaid-policies/<slug>.pdf`; DME + Pharmacy on sub-pages; curl 200, no login |
| [x] | AK | https://extranet-sp.dhss.alaska.gov/hcs/medicaidalaska/Provider/Sites/BillingManuals.html | 18 | ~45 per-service billing-manual PDFs at `/Provider/Manuals/<Name>.pdf`; curl 200, no login. manuals.medicaidalaska.com is NXDOMAIN; content moved to DHSS extranet. HCBS/PCS under DSDS, not here |
| [x] | VT | https://dvha.vermont.gov/providers/manuals | 15 | DVHA index ~25 supplement PDFs split vtmedicaid.com (curl 200) + dvha.vermont.gov (Incapsula 403 → browser); no standalone Physician/Lab manual; HCBS waivers under DAIL |
| [x] | WY | https://www.wyomingmedicaid.com/portal/Provider-Manuals-and-Bulletins | 15 | Acentra fiscal-agent portal: 3 claim-type monolithic PDFs (CMS-1500/Institutional/Dental, quarterly-versioned filenames); per-service = `#page=` chapter anchors; curl 200, no login; Pharmacy carved to PBM, HCBS waivers on health.wyo.gov |
| [x] | DC | https://www.dc-medicaid.com/dcwebportal/nonsecure/billingManual | 17 | DHCF: ~15 per-type MMIS billing manuals (`getDocument/<id>`) + DCMR T.29 rulemakings on dhcf.dc.gov; dc-medicaid.com DNS SERVFAIL at crawl; browser-only, doc IDs from cache; NEMT brokered (MTM), no standalone Lab manual |
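
The access remarks in the Notes column (200, 403, the KS redirect to `obrar.cgi`, DNS failures) could be
rechecked with a small probe. This is a rough sketch using the Python standard library in place of curl;
the function names, the labels, the `User-Agent` value, and the timeout are assumptions.

```python
import urllib.error
import urllib.request
from typing import Optional

# Assumption: a generic browser-like UA, since OR and MT are noted as working "w/ UA".
USER_AGENT = "Mozilla/5.0"


def classify(status: Optional[int], final_url: str) -> str:
    """Map a probe result to a hypothetical access label."""
    if status is None:
        return "unreachable"  # no HTTP response, e.g. NXDOMAIN, SERVFAIL, or a timeout
    if "obrar.cgi" in final_url:
        return "browser-only"  # redirected to the OAM gate, as on the KS portal
    if status == 200:
        return "direct"
    if status == 403:
        return "browser-only"
    return "check manually"


def probe(url: str, timeout: float = 15.0) -> str:
    """Fetch `url` with GET, following redirects, and classify the outcome."""
    # GET rather than HEAD: NE answers HEAD with 405 but GET with 200.
    request = urllib.request.Request(url, headers={"User-Agent": USER_AGENT})
    try:
        with urllib.request.urlopen(request, timeout=timeout) as response:
            return classify(response.status, response.geturl())
    except urllib.error.HTTPError as err:
        # For HTTPError, `filename` holds the URL of the request that failed.
        return classify(err.code, err.filename)
    except OSError:
        # URLError (DNS and connection errors) and socket timeouts are OSError subclasses.
        return classify(None, url)
```

The index page and the documents can behave differently (AL gates its index behind a click-through while
chapter PDFs return 200; GA has no static document URLs), so it is worth probing one document URL per
state as well as the index.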
