# ICD-10-CM Coding Skill

Extract billable ICD-10-CM diagnosis codes from clinical notes the way a professional coder builds a claim.

Part of the Claude for Healthcare plugin, whose bundled ICD-10 Codes connector provides the skill's lookup tools out of the box. Further code-system skills (procedure coding, drug/supply coding) and a coding-audit workflow will slot in alongside this skill as they are built.

## What it does

Given a clinical note (visit note, encounter summary, discharge note), the skill produces the diagnosis codes a coder would submit on the claim for that encounter:

1. **Claim selection** — decides which conditions belong on the claim (reason for visit, conditions managed this visit) and which stay off (history mentions, uncertain diagnoses, symptoms already explained by a coded diagnosis).
2. **Documented specificity** — codes exactly what the clinician documented: unspecified when the note doesn't subtype, specific when it does, never inferring complications from labs or imaging alone.
3. **Verified lookup** — every code is confirmed against a current ICD-10-CM source rather than recalled from memory, so post-2022 code-set changes (e.g. F32.A) are handled correctly.
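
The claim-selection rules in step 1 can be pictured as a filter over the conditions a note mentions. This is a minimal sketch, not the skill's implementation: it assumes the note has already been read into structured mentions, and `Mention`, its fields, `select_for_claim`, and the sample encounter are all hypothetical.

```python
from dataclasses import dataclass
from typing import List, Optional


@dataclass(frozen=True)
class Mention:
    """One condition mentioned in the note (hypothetical structure)."""
    text: str
    addressed: bool                     # reason for visit or managed this visit
    uncertain: bool = False             # e.g. "possible", "rule out"
    explained_by: Optional[str] = None  # diagnosis this symptom is attributed to


def select_for_claim(mentions: List[Mention]) -> List[str]:
    """Hypothetical helper: return the conditions that belong on the claim."""
    # History-only mentions and uncertain diagnoses stay off the claim.
    candidates = [m for m in mentions if m.addressed and not m.uncertain]
    names = {m.text for m in candidates}
    # Drop a symptom only if its explaining diagnosis passed the filter above.
    return [m.text for m in candidates if m.explained_by not in names]


# Hypothetical encounter, for illustration only.
note = [
    Mention("acute pharyngitis", addressed=True),
    Mention("sore throat", addressed=True, explained_by="acute pharyngitis"),
    Mention("hypertension", addressed=True),
    Mention("childhood asthma", addressed=False),
    Mention("GERD", addressed=True, uncertain=True),
    Mention("heartburn", addressed=True, explained_by="GERD"),
]

print(select_for_claim(note))
# ['acute pharyngitis', 'hypertension', 'heartburn']
```

In this sketch the order of the two filters matters: "heartburn" stays on the claim because the diagnosis that would explain it is uncertain and therefore not coded.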

## Lookup

All code lookup goes through the bundled ICD-10 Codes connector (`search_codes`, `lookup_code`, `validate_code`); the skill itself requests no shell or network access. If the connector is unavailable, the skill stops and asks for it rather than coding from memory, because unverified recall is the main source of stale-code-set errors.

## Scope

Written for and validated on **outpatient encounter coding** (primary care, ambulatory follow-ups, minor injury visits). Inpatient-specific conventions such as present-on-admission (POA) indicators and diagnosis-related group (DRG) considerations are not specifically covered, nor are specialty areas with heavy 7th-character logic (poisonings/adverse effects, obstetrics).

This skill assists coding workflows; it does not replace certified coder review. Final claim responsibility remains with the billing provider.
