---
name: icd10-cm-skill
description: Extract billable ICD-10-CM diagnosis codes from a clinical note the way a professional coder builds the claim. Use when users say "code this encounter", "assign ICD-10 codes", "what diagnosis codes apply", "code this chart", or when turning clinical documentation into claim-ready diagnosis codes.
---

# ICD-10-CM Coding from Clinical Notes

Turn a clinical note into the diagnosis codes a professional coder would submit on the claim for that encounter. The work rests on two distinct decisions: first *which* conditions belong on the claim (Step 1), then the *exact* code for each (Steps 2 and 3). Both produce errors: a claim goes wrong when it lists the wrong conditions, or when it codes the right condition at the wrong specificity.

## Step 1: Decide what belongs on the claim

A claim reflects the encounter, not the patient's chart. Per the ICD-10-CM Official Guidelines for outpatient coding:

**Code, in this order:**
1. The reason for the visit (first-listed diagnosis). When the visit itself is for aftercare, screening, or follow-up, the Z-code IS the first-listed diagnosis — e.g. orthopedic aftercare/hardware removal (Z47.x), suture removal (Z48.02), a scheduled wellness exam (Z00.0x).
2. Conditions evaluated, managed, or treated at this visit — a medication refill or "stable, continue current plan" counts as managed.
3. Chronic comorbidities, but only if they were addressed or changed medical decision-making this visit.
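
The ordering above can be sketched as a filter followed by a stable sort. This is a minimal illustration, assuming each condition has already been tagged with a role from the note; `Condition`, `RANK`, and `order_conditions` are hypothetical names, not part of any connector.

```python
from dataclasses import dataclass

# Hypothetical role labels mirroring items 1-3; a lower rank is listed earlier.
RANK = {"reason_for_visit": 0, "managed": 1, "chronic": 2}


@dataclass
class Condition:
    """Hypothetical record for one condition found in the note."""
    name: str
    role: str               # one of the RANK keys
    addressed: bool = True  # addressed, or changed decision-making, this visit


def order_conditions(conditions):
    # Chronic comorbidities stay only if they were addressed at this visit.
    kept = [c for c in conditions if c.role != "chronic" or c.addressed]
    # sorted() is stable, so note order is preserved within each role.
    return [c.name for c in sorted(kept, key=lambda c: RANK[c.role])]


visit = [
    Condition("hypertension, refill given", "managed"),
    Condition("asthma, not discussed", "chronic", addressed=False),
    Condition("suture removal", "reason_for_visit"),
]
print(order_conditions(visit))
# ['suture removal', 'hypertension, refill given']
```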

**Symptoms:** when the patient came in FOR a symptom and the visit ends with no established diagnosis, that symptom is the first-listed diagnosis — code it (low back pain M54.5x, joint pain M25.5xx). That is the only time a symptom is coded. A symptom that accompanies a coded diagnosis (headache with a coded neck injury, dizziness with coded vertigo, fatigue with coded anemia) is part of that diagnosis and never coded separately.
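
As a rough sketch, the symptom rule reduces to one condition, assuming the assessment is available as a list of diagnosis phrases related to that symptom. `symptom_is_coded` is a hypothetical helper, and its keyword match is a simplification: real notes express uncertainty in more ways than these three terms.

```python
# Assumption: only the three uncertainty terms quoted in this skill are checked.
UNCERTAIN = ("probable", "suspected", "rule out")


def symptom_is_coded(came_in_for_symptom, assessment):
    """Hypothetical helper: True if the symptom itself goes on the claim."""
    # An uncertain diagnosis does not count as established.
    established = [
        dx for dx in assessment
        if not any(term in dx.lower() for term in UNCERTAIN)
    ]
    return came_in_for_symptom and not established


print(symptom_is_coded(True, ["Probable lumbar strain"]))  # True
print(symptom_is_coded(True, ["Anemia"]))                  # False
```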

**Leave off the claim:**
- Uncertain diagnoses — "probable", "suspected", "rule out". In outpatient coding these are never coded; code the presenting symptom instead.
- Conditions mentioned only as history and not treated today.
- Wellness-exam codes (Z00.0x) on a problem-focused visit. They belong only when the encounter is an actual scheduled physical.
- Status, lifestyle, and counseling codes — nicotine dependence (F17.x), alcohol use (F10.x), long-term medication (Z79.x), device/stent status (Z95.x), counseling (Z71.x) — unless that item is a substantial focus of the visit, not a passing mention or routine social-history line.
- External-cause codes (V00–Y99, how an injury happened): outpatient claims rarely carry them and most payers don't require them — the injury code itself carries the claim. Include them only when the setting or payer specifically requires external-cause reporting.

A correctly coded outpatient encounter is short — usually 1 to 4 codes. If your draft list is longer, you are coding the problem list rather than the encounter; cut anything that wasn't actually evaluated, managed, or treated this visit.
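
The exclusion list can be sketched as a predicate over a candidate code plus facts read from the note. This is an illustration only: `leave_off` and its flags are hypothetical, and setting each flag is a judgment made from the documentation.

```python
# Status, lifestyle, and counseling families named in the list above.
INCIDENTAL_PREFIXES = ("F17", "F10", "Z79", "Z95", "Z71")


def leave_off(code, *, uncertain=False, history_only=False, visit_focus=False,
              scheduled_physical=False, external_cause_required=False):
    """Hypothetical helper: True if the candidate stays off the claim."""
    bare = code.replace(".", "")  # local copy for prefix tests only
    if uncertain or history_only:
        return True
    if bare.startswith("Z000"):  # wellness exam, Z00.0x
        return not scheduled_physical
    if bare.startswith(INCIDENTAL_PREFIXES):
        return not visit_focus
    if bare[0] in "VWXY":  # external-cause range, V00-Y99
        return not external_cause_required
    return False


print(leave_off("Z00.00"))                     # True
print(leave_off("F17.210"))                    # True
print(leave_off("F17.210", visit_focus=True))  # False
print(leave_off("I10"))                        # False
```

Every flag defaults to `False`, so a wellness, incidental, or external-cause code is dropped unless the note, setting, or payer gives a reason to keep it.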

## Step 2: Code at the documented specificity

This is where most miscoding happens. Two rules:

**Don't hedge on a diagnosis.** Never list sibling codes, candidate alternatives, or a category plus its children for the *same* diagnosis — commit to the single code the documentation supports for each. If you are torn between two codes for one diagnosis, the documentation is undetailed and the unspecified code wins.

**Code exactly what the note documents — never above it, never below it.**
- **Default to unspecified when the note doesn't subtype.** "Asthma" with no severity → J45.909. "Psoriatic arthritis" with no subtype → L40.50. "Type 2 diabetes" with no complication linked in the note → E11.9. "Hepatitis C" without documented chronicity → B19.20. Unspecified (.9, .50, .909) is the *correct* code for an undetailed note — it is not a fallback or a failure.
- **Do not infer** chronicity, severity grades, laterality, episode type, or diabetes-complication links that the note doesn't state. An ulcer coded with a severity character (L97.x1x "limited to breakdown of skin") requires the note to actually stage the depth; otherwise use unspecified severity (L97.x19).
- **A complication or subtype must be linked by the clinician, not assembled from data.** Lab values, vitals, and imaging findings in the note do not by themselves make a complication codable — an elevated A1c does not establish "T2DM with hyperglycemia," and an echo finding does not establish the heart-failure subtype, unless the clinician's own assessment states it. Code from the assessment wording; if the assessment names the condition without the complication, code it unspecified.
- **Add-on codes accompany their base code, never replace it.** Resistant hypertension I1A.0 is assigned in addition to I10; if you use an add-on, the base code stays on the claim.
- **"Other specified" (.8, .59) is not "unspecified."** Use it only when the note names a specific subtype that has no code of its own. No subtype documented → unspecified, not "other."
- **Never output a bare category.** J45, F32, E11, and N20 alone are not billable codes. Every code must be carried to its full billable length, which varies by code: I10 is complete at three characters.
- **Use the documentation when it IS specific.** "Acute on chronic systolic heart failure" → I50.23, not I50.9. Dropping documented detail is as much an error as inferring undocumented detail.
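
Two of these rules are mechanical enough to sketch: choosing among specific, "other specified," and unspecified, and checking that an add-on keeps its base code. The names `specificity`, `ADD_ON_BASE`, and `missing_bases` are hypothetical, and the add-on table holds only the pair named above.

```python
def specificity(documented_subtype, subtypes_with_own_code):
    """Hypothetical helper. Pass only a subtype the clinician's assessment states."""
    if documented_subtype is None:
        return "unspecified"      # nothing documented: do not infer from labs
    if documented_subtype in subtypes_with_own_code:
        return "specific"         # documented detail must be used
    return "other specified"      # named subtype with no code of its own


# Assumption: illustrative table with a single add-on/base pair.
ADD_ON_BASE = {"I1A.0": "I10"}


def missing_bases(codes):
    """Return base codes that an add-on on the claim still needs."""
    return [base for add_on, base in ADD_ON_BASE.items()
            if add_on in codes and base not in codes]


hf_subtypes = {"acute on chronic systolic"}  # hypothetical, incomplete set
print(specificity(None, hf_subtypes))                         # unspecified
print(specificity("acute on chronic systolic", hf_subtypes))  # specific
print(missing_bases(["I1A.0"]))                               # ['I10']
```

The result of `specificity` shapes the search terms in Step 3; the code itself still comes from the connector.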

## Step 3: Find the exact code via the ICD-10 connector

Look up every diagnosis with the ICD-10 Codes connector's tools — **including diagnoses you're sure you know.** Code sets change every October and your memory of common codes can be stale; for example, "depression, unspecified" has been F32.A (not F32.9) since 2022. The connector has the current set; trust it over recall.

- Use `search_codes` with `code_type="diagnosis"`, building the query from the note's own wording plus the specificity decision from Step 2 — if you decided "unspecified," put "unspecified" in the search terms.
- Take the first result whose description matches the note's wording. If the first result's type, laterality, or complication status contradicts the note (e.g. "Type 1" when the note says "type 2"), it is not a match — move to the next result or refine the query once. Don't page through more than the top few results.
- Confirm the chosen code with `lookup_code` or `validate_code` — every code on the claim must be valid and billable.
- The connector returns complete codes, including 7th characters (such as A/D/S) and X placeholders for injury codes. Copy the code exactly as the connector returns it: if it includes a dot, keep the dot; if not, don't add one. Do not reformat, strip, or extend what the connector gave you.

**If the connector's tools are not available, stop.** Tell the user the ICD-10 Codes connector needs to be installed or enabled, and do not produce codes from memory — codes recalled without verification are exactly where stale-code-set errors come from.

## Working style

Work through Steps 1–3 without narrating: make the Step 1 and Step 2 decisions silently and use tool calls for the lookups. Don't write explanatory text between searches (no running commentary, no candidate-by-candidate analysis in prose). Your reply is consumed by a claims pipeline that reads every code string in it, so the only prose you produce is the final answer itself, and the only code strings in it are the claim.
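
To see why stray codes matter, suppose the pipeline extracts them with a pattern match. The regex below is an assumption for illustration, not the pipeline's actual parser, and it checks shape only, not validity.

```python
import re

# Hypothetical extractor: a letter, a digit, one alphanumeric, then an
# optional tail of up to four alphanumerics with or without a leading dot.
CODE_PATTERN = re.compile(r"\b[A-Z]\d[0-9A-Z](?:\.?[0-9A-Z]{1,4})?\b")

chatty = "Considered I50.9 at first.\nFirst-listed: I50.23"
clean = "First-listed: I50.23"

print(CODE_PATTERN.findall(chatty))  # ['I50.9', 'I50.23']
print(CODE_PATTERN.findall(clean))   # ['I50.23']
```

Under that assumption, the rejected candidate in the chatty reply would land on the claim as a second code for the same diagnosis.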

## Step 4: Final check

Walk your draft list once before answering. For each code ask:
1. Does the note show this condition was evaluated, managed, or treated *at this visit*?
2. Is the specificity exactly what the note documents — unspecified if undetailed, detailed if documented?
3. Is this the ONLY code on the list for this diagnosis, at full billable length, taken from a lookup result, dots removed?

Keep the code only if all three hold. If two codes describe the same diagnosis, delete one before answering.
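
A minimal sketch of this pass, assuming each draft entry already carries a yes/no answer per question. `Draft`, its fields, and `final_check` are hypothetical, and exempting add-ons from the duplicate count follows the add-on rule in Step 2.

```python
from collections import Counter
from dataclasses import dataclass


@dataclass
class Draft:
    """Hypothetical draft entry with one flag per check."""
    code: str
    diagnosis: str
    managed_today: bool = True         # question 1
    specificity_matches: bool = True   # question 2
    billable_from_lookup: bool = True  # question 3 (length and source)
    add_on: bool = False               # accompanies a base code


def final_check(drafts):
    passed = [d for d in drafts
              if d.managed_today and d.specificity_matches
              and d.billable_from_lookup]
    # Question 3 (uniqueness): one non-add-on code per diagnosis.
    counts = Counter(d.diagnosis for d in passed if not d.add_on)
    duplicates = sorted(dx for dx, n in counts.items() if n > 1)
    if duplicates:
        raise ValueError(f"Pick one code for: {duplicates}")
    return [d.code for d in passed]


drafts = [
    Draft("E11.65", "diabetes"),
    Draft("E11.9", "diabetes", specificity_matches=False),
    Draft("I10", "hypertension"),
    Draft("I1A.0", "hypertension", add_on=True),
    Draft("J45.909", "asthma", managed_today=False),
]
print(final_check(drafts))  # ['E11.65', 'I10', 'I1A.0']
```

The sketch raises on a duplicate rather than dropping one automatically, because only the note can decide which of the two codes to delete.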

## Answer format

End with the codes on their own labeled lines so the first-listed diagnosis is unambiguous:

```
First-listed: E11.65
Secondary: I10, Z79.4
```

Codes appear exactly as returned by the connector, including the dot whenever the connector returns one. Any reformatting for a specific claims system happens downstream, not here.
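
A small sketch of that layout for a claim that has secondary codes, assuming the codes arrive already ordered with the first-listed diagnosis at the front. `format_answer` is a hypothetical helper.

```python
def format_answer(codes):
    """Hypothetical helper: render ordered codes as labeled lines."""
    if not codes:
        raise ValueError("A claim needs a first-listed diagnosis.")
    first, *rest = codes
    lines = [f"First-listed: {first}"]
    lines.append("Secondary: " + ", ".join(rest))
    return "\n".join(lines)  # code strings pass through unchanged


print(format_answer(["E11.65", "I10", "Z79.4"]))
# First-listed: E11.65
# Secondary: I10, Z79.4
```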
