# Prior Authorization Review Skill

Automate payer review of prior authorization requests with AI-powered clinical reasoning and coverage policy matching that support the payer's determination and workflow.

## Overview

This Claude Code skill helps automate the prior authorization (PA) review process for professionals at health insurance payers. It processes incoming PA requests from healthcare providers, validates medical necessity against coverage policies, and generates proposed authorization decisions with complete documentation for the professional's review and sign-off.

**Target Users:** Health insurance payer organizations (Medicare Advantage, Commercial, Medicaid MCOs)

**Value Proposition:**

- Consistent, auditable decision-making
- Structured documentation for review processes
- More clinical reviewer time for complex cases

## Important Disclaimers

> **DRAFT RECOMMENDATIONS ONLY:** This skill generates draft recommendations only. The payer organization remains fully responsible for all final authorization decisions.
>
> **HUMAN REVIEW REQUIRED:** All AI-generated recommendations require review and confirmation by appropriate professionals before becoming final decisions. Users may accept, reject, or override any recommendation with documented justification.
>
> **AI DECISION BEHAVIOR:** In default mode, the AI recommends only APPROVE or PEND; it never recommends DENY. Decision logic is configurable in the skill's `rubric.md` file.
>
> **COVERAGE POLICY LIMITATIONS:** Coverage policies are sourced from Medicare Local and National Coverage Determinations (LCDs/NCDs) via the CMS Coverage MCP Connector. For commercial or Medicare Advantage plans, payer-specific policies may differ and are not applied.
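
The default APPROVE-or-PEND behavior can be pictured with the minimal sketch below. It assumes a simple "every check must pass" rule, and the `recommend` function and check names are hypothetical; the skill's actual logic lives in `rubric.md` and may differ.

```python
from enum import Enum


class Recommendation(Enum):
    # DENY is deliberately absent: in default mode the AI never recommends it.
    APPROVE = "APPROVE"
    PEND = "PEND"


def recommend(checks: dict[str, bool]) -> Recommendation:
    """Hypothetical default rule: approve only when every check passed."""
    # Assumption: an empty result set counts as missing evidence, so it pends.
    if checks and all(checks.values()):
        return Recommendation.APPROVE
    return Recommendation.PEND


# Hypothetical check names, for illustration only.
result = recommend({"provider_valid": True, "codes_valid": True, "criteria_met": False})
print(result.value)  # PEND
```

Leaving DENY out of the type means a failed check can only route the case to a human reviewer.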

## Subskill 1: Intake & Assessment

**Purpose:** Collect PA request information, validate credentials and codes, extract clinical data, identify applicable coverage policies, assess medical necessity, and generate a recommendation.

**What it does:**

- Collects PA request details (member, service, provider, clinical documentation)
- Validates provider credentials via the NPI MCP Connector
- Validates ICD-10 codes in batch via the ICD-10 MCP Connector
- Validates CPT/HCPCS codes against the CMS Fee Schedule via WebFetch
- Searches coverage policies via the CMS Coverage MCP Connector
- Extracts structured clinical data from the submitted documentation
- Maps clinical evidence to policy criteria
- Assesses medical necessity
- Generates a recommendation (APPROVE/PEND)
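
The step that maps clinical evidence to policy criteria could look roughly like this sketch. The status labels MET / NOT_MET / INSUFFICIENT come from the skill's `references/01-intake-assessment.md`. The `Criterion` type and the two sample criteria are for illustration; they do not come from the skill or from any real LCD/NCD.

```python
from dataclasses import dataclass
from typing import Any, Callable


@dataclass(frozen=True)
class Criterion:
    """Hypothetical policy criterion tied to one extracted clinical field."""
    name: str
    field: str
    is_met: Callable[[Any], bool]


def map_evidence(criteria: list[Criterion], clinical_data: dict[str, Any]) -> dict[str, str]:
    """Label each criterion using the statuses MET / NOT_MET / INSUFFICIENT."""
    results = {}
    for criterion in criteria:
        if criterion.field not in clinical_data:
            # Nothing was extracted for this field, so it cannot be judged.
            results[criterion.name] = "INSUFFICIENT"
        elif criterion.is_met(clinical_data[criterion.field]):
            results[criterion.name] = "MET"
        else:
            results[criterion.name] = "NOT_MET"
    return results


# Hypothetical criteria and data, not taken from a real coverage policy.
criteria = [
    Criterion("Imaging report on file", "imaging_report", bool),
    Criterion("Clinical indication documented", "indication", bool),
]
mapping = map_evidence(criteria, {"imaging_report": True})
```

Separating "not documented" from "documented but not met" makes it easier to request the right records when a case is pended.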

**Output:** `waypoints/assessment.json` - Consolidated assessment with recommendation
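
As a rough sketch of how this waypoint might be written and later reloaded by Subskill 2: the helper functions are hypothetical, while the field names are a subset of the structure given in the skill's `references/01-intake-assessment.md`.

```python
import json
from pathlib import Path
from typing import Any


def save_assessment(assessment: dict[str, Any], root: Path) -> Path:
    """Hypothetical helper: write waypoints/assessment.json under root."""
    path = root / "waypoints" / "assessment.json"
    path.parent.mkdir(parents=True, exist_ok=True)  # create waypoints/ if needed
    path.write_text(json.dumps(assessment, indent=2), encoding="utf-8")
    return path


def load_assessment(root: Path) -> dict[str, Any]:
    """Hypothetical helper: read the saved assessment back."""
    path = root / "waypoints" / "assessment.json"
    return json.loads(path.read_text(encoding="utf-8"))


# A subset of the skill's fields, with sample values for illustration only.
example_assessment = {
    "request_id": "EXAMPLE-001",
    "criteria_evaluation": [{"criterion": "Imaging report on file", "status": "MET"}],
    "recommendation": {"decision": "APPROVE"},
}
```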

**Human Decision Point:** After the assessment is generated, the professional reviews the AI recommendation and supporting evidence before proceeding to the decision phase.

## Subskill 2: Decision & Notification

**Purpose:** Finalize the authorization decision with human oversight and generate the provider notification.

**What it does:**

- Loads the assessment from Subskill 1
- Presents the recommendation for human review
- Requires the reviewer to actively confirm, reject, or override the recommendation
- Generates an authorization number (if approved) or documentation requests (if pended)
- Creates the provider notification letter
- Records a complete audit trail
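
The approved and pended branches above can be sketched as follows. The `build_notification` function and the letter wording are for illustration, not the skill's templates.

```python
from collections.abc import Sequence


def build_notification(request_id: str, outcome: str,
                       missing_docs: Sequence[str] = (),
                       auth_number: str = "") -> str:
    """Hypothetical helper: return letter text for an approved or pended request."""
    lines = [f"Prior authorization request {request_id}: {outcome}"]
    if outcome == "APPROVE":
        lines.append(f"Authorization number: {auth_number}")
    elif outcome == "PEND":
        if not missing_docs:
            raise ValueError("a pended request must list the documents needed")
        lines.append("Please submit the following documentation:")
        lines.extend(f"- {doc}" for doc in missing_docs)
    else:
        # Other outcomes are outside the scope of this sketch.
        raise ValueError(f"unsupported outcome: {outcome}")
    return "\n".join(lines)


# Hypothetical request ID and document name.
letter = build_notification("EXAMPLE-001", "PEND", ["Imaging report"])
```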

**Output:**

- `waypoints/decision.json` - Final decision record
- `outputs/notification_letter.txt` - Provider notification

**Human Decision Point:** The professional must explicitly confirm, reject, or override the AI recommendation. No decision is finalized without human action.
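
One way to enforce this gate is sketched below. In it, rejecting or overriding requires a written justification, a rejection leaves the case without a final outcome, and a human override may select DENY. The `finalize` function and its record fields are hypothetical, not the schema of `waypoints/decision.json`.

```python
from datetime import datetime, timezone
from typing import Any, Optional

# In default mode, DENY is reachable only through a human override.
OVERRIDE_OUTCOMES = {"APPROVE", "PEND", "DENY"}


def finalize(recommendation: str, reviewer: str, action: str,
             override_to: Optional[str] = None,
             justification: str = "") -> dict[str, Any]:
    """Hypothetical gate: build a decision record only after explicit human action."""
    if not reviewer:
        raise ValueError("a named reviewer is required")
    if action == "confirm":
        outcome = recommendation
    elif action in ("reject", "override"):
        if not justification.strip():
            raise ValueError(f"{action} requires a documented justification")
        if action == "override" and override_to not in OVERRIDE_OUTCOMES:
            raise ValueError("override requires a valid replacement outcome")
        # A rejection records no final outcome.
        outcome = override_to if action == "override" else None
    else:
        raise ValueError("action must be confirm, reject, or override")
    # Keep the AI recommendation next to the human action for the audit trail.
    return {
        "ai_recommendation": recommendation,
        "action": action,
        "outcome": outcome,
        "reviewer": reviewer,
        "justification": justification,
        "timestamp": datetime.now(timezone.utc).isoformat(),
    }


record = finalize("PEND", reviewer="reviewer-01", action="confirm")
```

Because `action` has no default value, a record cannot be produced without an explicit choice by the reviewer.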

## Installation

See [SKILL.md](SKILL.md) for complete installation and usage instructions.

## Sample Data

Sample case files are included in `assets/sample/` for demonstration purposes. When these files are used, the skill operates in demo mode, which:

- Skips the NPI MCP lookup for the sample provider only
- Executes all other MCP calls (ICD-10, CMS Coverage) normally
- Demonstrates the complete workflow with a pre-configured lung biopsy case
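
The demo-mode rule for MCP calls can be sketched as follows. Demo mode activates only when the NPI is a recognized demo NPI and the member ID matches the sample data. The `plan_mcp_calls` function and the call labels are hypothetical.

```python
DEMO_NPIS = {"1234567890", "1234567893"}
SAMPLE_MEMBER_IDS = {"1EG4-TE5-MK72", "1EG4TE5MK72"}


def plan_mcp_calls(member_id: str, provider_npi: str) -> list[str]:
    """Hypothetical helper: list the MCP lookups to run for a case."""
    # Demo mode needs both a demo NPI and a sample member ID.
    demo_mode = provider_npi in DEMO_NPIS and member_id in SAMPLE_MEMBER_IDS
    calls = ["ICD-10", "CMS Coverage"]  # always executed
    # Skip the NPI lookup only for the sample provider in demo mode.
    if not demo_mode:
        calls.insert(0, "NPI")
    return calls


print(plan_mcp_calls("1EG4-TE5-MK72", "1234567890"))  # ['ICD-10', 'CMS Coverage']
```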
