---
name: prior-auth-review-skill
description: Automate payer review of prior authorization (PA) requests. This skill should be used when users say "Review this PA request", "Process prior authorization for [procedure]", "Assess medical necessity", "Generate PA decision", or when processing clinical documentation for coverage policy validation and authorization decisions.
---

# Prior Authorization Review Skill

## Overview

This skill automates the payer review process for prior authorization (PA) requests. It processes clinical documentation, validates medical necessity against coverage policies, and generates authorization decisions with supporting rationale.

**Target Users:** Health insurance payer organizations (Medicare Advantage, Commercial, Medicaid MCOs)

**Value Proposition:** Reduce PA review time from 30-60 minutes to under 5 minutes. Enable auto-approval for 40-60% of clear-cut cases.

---

## Architecture

This skill uses a **simplified 2-subskill workflow**:

```
Subskill 1: Intake & Assessment
  ↓ (validates data, extracts clinical info, assesses medical necessity)
Subskill 2: Decision & Notification
  ↓ (generates auth decision with provider notification)
Output: Authorization Decision Package
```

**Read each subskill file only when it is needed. Do not pre-read the whole skill at startup.**

### Waypoint Files

```
waypoints/
├── assessment.json          # Subskill 1 output (consolidated)
└── decision.json            # Subskill 2 output (final decision)
```

---

## Prerequisites

### Required MCP Servers

This skill requires 3 healthcare MCP connectors:

1. **CMS Coverage MCP Connector** - Medicare coverage policies (NCDs, LCDs)
2. **ICD-10 MCP Connector** - Diagnosis code validation and lookup
3. **NPI MCP Connector** - Healthcare provider verification via NPPES

**For detailed tool usage, parameters, and CMS web resources, see [references/01-intake-assessment.md](references/01-intake-assessment.md#prerequisites).**

### MCP Invocation Notifications

During execution, the skill displays a notification before and after each MCP connector call and each CMS Fee Schedule lookup:
- Before: "Verifying provider credentials via NPI MCP Connector..."
- After: "NPI MCP Connector completed successfully - Provider verified: Dr. [Name]"
- Before: "Validating diagnosis codes via ICD-10 MCP Connector..."
- After: "ICD-10 MCP Connector completed successfully - [N] codes validated"
- Before: "Searching coverage policies via CMS Coverage MCP Connector..."
- After: "CMS Coverage MCP Connector completed successfully - Found policy: [Policy ID]"
- Before: "Validating procedure codes via CMS Fee Schedule..."
- After: "CPT/HCPCS codes validated via CMS Fee Schedule - [N] codes checked"

### File Structure

See the File Organization section of README.md for the complete directory structure and file descriptions.

---

## Decision Policy

This skill enforces a **decision policy rubric** that determines the outcome when validation checks fail. The policy balances regulatory compliance, patient safety, and operational efficiency.

**See [references/rubric.md](references/rubric.md) for:**
- Complete decision policy matrix (STRICT vs LENIENT enforcement)
- Detailed decision logic flow and pseudocode
- Override authority rules
- Customization examples (lenient mode, strict compliance mode, auto-approval mode)

**Quick Summary:**
- **STRICT policies** → Automatic DENY (failed provider verification, invalid codes, criteria NOT_MET)
- **LENIENT policies** → Automatic PEND (insufficient evidence, missing policy)
- **Default fallback** → PEND (when unclear)

To customize decision logic for your organization, edit [references/rubric.md](references/rubric.md).
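
The quick summary can be read as an ordered series of checks. The following is a minimal sketch of that ordering, not the rubric itself. The field names are for illustration only; `references/rubric.md` remains the source of truth.

```python
from dataclasses import dataclass, field


@dataclass
class ReviewChecks:
    # Hypothetical field names for illustration only.
    provider_verified: bool
    codes_valid: bool
    policy_found: bool
    criteria: list[str] = field(default_factory=list)  # one status per required criterion


def recommend(checks: ReviewChecks) -> str:
    # STRICT failures deny the request outright.
    if not checks.provider_verified or not checks.codes_valid:
        return "DENY"
    if "NOT_MET" in checks.criteria:
        return "DENY"

    # LENIENT failures pend the request.
    if not checks.policy_found or "INSUFFICIENT" in checks.criteria:
        return "PEND"

    # Approve only when all required criteria are "MET".
    if checks.criteria and all(status == "MET" for status in checks.criteria):
        return "APPROVE"

    # Default fallback when the outcome is unclear.
    return "PEND"


print(recommend(ReviewChecks(True, True, True, ["MET", "INSUFFICIENT"])))  # PEND
```

In this sketch STRICT checks run first, so a request with both an invalid code and thin evidence is denied rather than pended.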

---

## How to Use

### Process PA Request

Simply invoke the skill:

```
Use the prior-auth-review-skill
```

The skill will:
1. Check for incomplete requests (and offer to resume one if found)
2. Collect PA request details
3. Execute Subskill 1: Intake & Assessment
4. Execute Subskill 2: Decision & Notification
5. Output authorization decision package

---

## Execution Flow

When this skill is invoked:

### Startup: Check MCP Configuration

**Before proceeding, verify required MCP connectors are available.**

Check for the following MCP connectors:
1. **CMS Coverage MCP** - Required for coverage policy lookup
2. **ICD-10 MCP** - Required for diagnosis code validation
3. **NPI MCP** - Required for provider verification

**If any MCP connectors are not configured:**

Display the following error, then exit the skill:
> "Missing required MCP connectors: [list missing connectors]. This skill requires all three healthcare MCP connectors to function. Please configure the missing connectors and try again. See README Prerequisites for setup instructions."

**If all MCP connectors are available:** Proceed silently to the next step.
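
A minimal sketch of this gate, assuming the host environment can supply the set of configured connector names. How that set is obtained is not covered here, and the function names are hypothetical.

```python
REQUIRED_CONNECTORS = ("CMS Coverage MCP", "ICD-10 MCP", "NPI MCP")


def find_missing_connectors(configured: set[str]) -> list[str]:
    # Keep the declared order so the error message is stable.
    return [name for name in REQUIRED_CONNECTORS if name not in configured]


def require_connectors(configured: set[str]) -> None:
    # Hypothetical helper: `configured` is assumed to come from the host.
    missing = find_missing_connectors(configured)
    if missing:
        raise SystemExit(
            f"Missing required MCP connectors: {', '.join(missing)}. "
            "This skill requires all three healthcare MCP connectors to function. "
            "Please configure the missing connectors and try again. "
            "See README Prerequisites for setup instructions."
        )
    # All connectors present: return without printing anything.


print(find_missing_connectors({"NPI MCP"}))  # ['CMS Coverage MCP', 'ICD-10 MCP']
```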

---

### Startup: Request Input Files

**Prompt the user to provide input files or use sample data.**

Display the following prompt:

```
Prior Authorization Review requires the following input files:

REQUIRED FILES:
1. Prior Authorization Request Form (PDF) - Contains member info, requested service, provider details
2. Clinical Notes / H&P (PDF) - History and physical examination documentation
3. Diagnostic Imaging Reports (PDF) - CT, MRI, X-ray, or other imaging results
4. Laboratory Results (PDF) - Relevant lab work supporting medical necessity
5. Additional Supporting Documentation (PDF, optional) - PFTs, specialist consults, etc.

OPTIONS:
(A) Upload your own files - Provide paths to each required document
(B) Use sample files - Load pre-configured sample case (CT-guided lung biopsy)

Enter your choice (A/B): ___
```

**If user selects (A) - Upload own files:**
- Prompt for path to each required file
- Validate files exist and are readable
- Store file paths for use in Subskill 1
- Set `using_sample_files = False`
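
The file validation for option (A) might look like the sketch below. The document keys are hypothetical.

```python
import os
from pathlib import Path

# Hypothetical keys for the four required documents.
REQUIRED_DOCS = ("request_form", "clinical_notes", "imaging_report", "lab_results")


def validate_inputs(paths: dict[str, str]) -> list[str]:
    """Return a list of problems; an empty list means the inputs look usable."""
    problems = [f"{doc}: no path provided" for doc in REQUIRED_DOCS if doc not in paths]

    # Optional documents are checked too, but only when a path was given.
    for doc, raw_path in paths.items():
        path = Path(raw_path)
        if not path.is_file():
            problems.append(f"{doc}: file not found ({path})")
        elif not os.access(path, os.R_OK):
            problems.append(f"{doc}: file is not readable ({path})")
    return problems
```

Collecting every problem at once lets the user correct all paths in a single pass.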

**If user selects (B) - Use sample files:**
- Load sample files from `assets/sample/`:
  - `01_Prior_Auth_Request_Form.pdf`
  - `02_Clinical_Notes_H_and_P.pdf`
  - `03_CT_Chest_Report.pdf`
  - `04_Laboratory_Results.pdf`
  - `05_Pulmonary_Function_Tests.pdf`
- Display: "Loading sample case: CT-guided transbronchial lung biopsy for 1.2cm RUL nodule"
- Set `using_sample_files = True`
- **Demo mode note:** The sample files contain a demo NPI (`1234567890`) and a sample member ID (`1EG4-TE5-MK72`). This combination triggers demo mode, which skips the NPI MCP lookup for this provider only. All other MCP calls (ICD-10 validation, CMS Coverage policy search) execute normally.
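
A small sketch of the demo mode rule, showing that both identifiers must match before the NPI lookup is skipped. The function name and lookup labels are hypothetical.

```python
DEMO_NPI = "1234567890"
DEMO_MEMBER_ID = "1EG4-TE5-MK72"


def planned_mcp_calls(npi: str, member_id: str) -> list[str]:
    # Hypothetical labels for the three MCP calls.
    calls = ["npi_lookup", "icd10_validation", "coverage_policy_search"]

    # Demo mode needs the full combination; a match on one value is not enough.
    if npi == DEMO_NPI and member_id == DEMO_MEMBER_ID:
        calls.remove("npi_lookup")
    return calls


print(planned_mcp_calls(DEMO_NPI, DEMO_MEMBER_ID))
# ['icd10_validation', 'coverage_policy_search']
```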

---

### Startup: Check for Existing Request

**Check if `waypoints/assessment.json` exists:**

- **If it exists and the request is incomplete:**
  ```
  Found incomplete PA request: [Request ID]
  Resume this request? (Y/N): ___
  ```
  - If **Y**: Load the assessment and continue to Subskill 2
  - If **N**: Archive the existing waypoint files and start a new request

- **If it does not exist:**
  - Start from Subskill 1
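
The branching above can be sketched as follows. An assessment counts as incomplete when its `status` is not `"assessment_complete"`.

```python
import json
from pathlib import Path
from typing import Callable, Optional


def choose_entry_point(
    waypoints: Path,
    confirm: Callable[[str], bool],
    archive: Callable[[Path], None],
) -> Optional[str]:
    """Return the subskill to run next. `confirm` is a hypothetical Y/N prompt and `archive` a hypothetical archiving helper."""
    assessment_path = waypoints / "assessment.json"
    if not assessment_path.exists():
        return "subskill_1"

    assessment = json.loads(assessment_path.read_text(encoding="utf-8"))
    incomplete = assessment.get("status") != "assessment_complete"
    if not incomplete:
        # The branching above covers only missing and incomplete assessments.
        return None

    request_id = assessment.get("request_id", "unknown")
    prompt = f"Found incomplete PA request: {request_id}\nResume this request? (Y/N): "
    if confirm(prompt):
        return "subskill_2"

    # Archive old waypoints instead of deleting them.
    archive(waypoints)
    return "subskill_1"
```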

### Subskill 1: Intake & Assessment

**Execute:** Read and follow `references/01-intake-assessment.md`

**What it does:**
1. Collect PA request information
2. Validate provider credentials and codes (parallel MCP calls)
3. Search coverage policies
4. Extract clinical data
5. Assess medical necessity against policy criteria
6. Generate recommendation (APPROVE/DENY/PEND)

**Output:** `waypoints/assessment.json` (consolidated)

**Duration:** 3-4 minutes

**Ask user:**
```
Ready to proceed to Subskill 2? (Y/N): ___
```
- If **Y**: Continue to Subskill 2
- If **N**: Save and exit

### Subskill 2: Decision & Notification

**Execute:** Read and follow `references/02-decision-notification.md`

**What it does:**
1. Load assessment from Subskill 1
2. Confirm or override recommendation
3. Generate decision-specific content:
   - **Approval:** Auth number, validity dates, limitations
   - **Denial:** Specific reasons, policy references, appeal rights
   - **Pend:** Documentation requests, submission deadline
4. Create provider notification letter
5. Document audit trail

**Output:**
- `waypoints/decision.json` (final decision)
- `outputs/notification_letter.txt` (provider notification)

**Duration:** 1-2 minutes
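
One way to enforce the decision-specific content is to map each outcome to the fields it needs and reject a record that lacks any of them. This sketch builds only the `decision` and `rationale` parts of `waypoints/decision.json`, and `references/02-decision-notification.md` governs the actual output.

```python
from typing import Optional

# Input keys mirroring the Approval / Denial / Pend content lists.
# The denial and pend keys are this helper's own input names.
REQUIRED_CONTENT = {
    "APPROVE": ("auth_number", "valid_from", "valid_through", "limitations"),
    "DENY": ("reasons", "policy_references", "appeal_rights"),
    "PEND": ("documentation_requests", "submission_deadline"),
}

OUTCOMES = {"APPROVE": "APPROVED", "DENY": "DENIED", "PEND": "PENDING"}


def build_decision(
    recommendation: str,
    rationale: dict,
    content: dict,
    override: Optional[str] = None,
) -> dict:
    # A reviewer override, when present, replaces the recommendation.
    final = override or recommendation

    missing = [key for key in REQUIRED_CONTENT[final] if key not in content]
    if missing:
        raise ValueError(f"{final} decision is missing: {', '.join(missing)}")

    return {
        "decision": {
            "outcome": OUTCOMES[final],
            "auth_number": content.get("auth_number"),
            "valid_from": content.get("valid_from"),
            "valid_through": content.get("valid_through"),
            "limitations": content.get("limitations"),
            # Flag overrides so they stay visible in the record.
            "override_applied": final != recommendation,
        },
        # summary, supporting_facts, policy_basis
        "rationale": rationale,
    }
```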

### Final Summary

Display a concise completion message with:
- Request details (ID, member, service, decision outcome)
- Authorization number and validity dates (if approved)
- Files generated (waypoints and notification)
- Next steps based on decision type

Offer user options to:
1. View decision letter
2. Start new PA review
3. Exit

---

## Error Handling

**Missing MCP Servers:**
If required MCP connectors are not available, display an error listing the missing connectors and exit gracefully.

**Missing Subskill Prerequisites:**
If Subskill 2 is invoked without `waypoints/assessment.json`, tell the user to complete Subskill 1 first.

**File Write Errors:**
If a waypoint file cannot be written, display an error with the file path, check permissions and disk space, and offer to retry.
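
A minimal sketch of a waypoint write that backs up the previous file and offers a retry on failure. The `.bak` and `.tmp` suffixes and the `retry` callback are assumptions.

```python
import json
import shutil
from pathlib import Path
from typing import Callable


def write_waypoint(path: Path, data: dict, retry: Callable[[str], bool]) -> bool:
    """Return True on success, False if the user declines to retry."""
    payload = json.dumps(data, indent=2)
    while True:
        try:
            path.parent.mkdir(parents=True, exist_ok=True)
            if path.exists():
                # Assumed convention: keep only the previous version as <name>.bak.
                shutil.copy2(path, path.with_name(path.name + ".bak"))

            # Write to a temp file first so a failed write cannot truncate the waypoint.
            tmp_path = path.with_name(path.name + ".tmp")
            tmp_path.write_text(payload, encoding="utf-8")
            tmp_path.replace(path)
            return True
        except OSError as err:
            message = f"Could not write {path}: {err}. Check permissions and disk space. Retry?"
            if not retry(message):  # hypothetical Y/N prompt
                return False
```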

**Data Quality Issues:**
If clinical data extraction confidence is below 60%, warn the user and report the confidence score and the low-confidence areas. Offer three options: continue, request additional documentation, or abort.
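
A sketch of the 60% gate, assuming extraction yields one score per clinical area between 0 and 1 and that overall confidence is their unweighted mean. Both the scoring scheme and the area names are assumptions.

```python
from typing import Optional

CONFIDENCE_THRESHOLD = 0.60


def confidence_warning(scores: dict[str, float]) -> Optional[str]:
    """Return a warning message, or None when confidence is acceptable."""
    # Assumption: overall confidence is the plain mean; no scores counts as zero.
    overall = sum(scores.values()) / len(scores) if scores else 0.0
    if overall >= CONFIDENCE_THRESHOLD:
        return None

    weak = sorted(area for area, score in scores.items() if score < CONFIDENCE_THRESHOLD)
    areas = ", ".join(weak) or "no data extracted"
    return (
        f"Low extraction confidence ({overall:.0%}). Low-confidence areas: {areas}. "
        "Options: continue, request additional documentation, or abort."
    )


# Made-up scores for illustration.
print(confidence_warning({"labs": 0.9, "imaging": 0.3, "history": 0.3}))
```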

For all errors, provide clear, actionable messages and user options for resolution.

---

## Quality Checks

Before completing the workflow, verify:

- [ ] All required waypoint files created
- [ ] Decision has clear rationale documented
- [ ] All required fields populated
- [ ] Output files generated successfully
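
The checklist above could be automated roughly as follows. The file paths come from this document; the required field names are hypothetical placeholders for the schemas the subskills define.

```python
import json
from pathlib import Path

# Hypothetical required fields per waypoint file.
REQUIRED_FIELDS = {
    "waypoints/assessment.json": ("request_id", "recommendation"),
    "waypoints/decision.json": ("decision", "rationale"),
}
LETTER = "outputs/notification_letter.txt"


def run_quality_checks(root: Path) -> list[str]:
    """Return failed checks; an empty list means the workflow can complete."""
    failures = []
    for rel_path, fields in REQUIRED_FIELDS.items():
        path = root / rel_path
        if not path.is_file():
            failures.append(f"{rel_path}: missing")
            continue
        try:
            data = json.loads(path.read_text(encoding="utf-8"))
        except json.JSONDecodeError:
            failures.append(f"{rel_path}: invalid JSON")
            continue
        if not isinstance(data, dict):
            failures.append(f"{rel_path}: expected a JSON object")
            continue
        # Absent and empty values both count as unpopulated.
        failures += [f"{rel_path}: '{name}' is empty" for name in fields if not data.get(name)]

    letter = root / LETTER
    if not letter.is_file() or letter.stat().st_size == 0:
        failures.append(f"{LETTER}: missing or empty")
    return failures
```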

---

## Implementation Requirements

1. **Always read subskill files:** Don't execute from memory. Read the actual subskill markdown file and follow instructions.

2. **Auto-detect resume:** Check for existing `waypoints/assessment.json` on startup. If found and status is not "assessment_complete", offer to resume.

3. **Parallel MCP execution:** In Subskill 1, execute NPI, ICD-10, and Coverage MCP calls in parallel for optimal performance.

4. **Preserve user data:** Never overwrite waypoint files without first asking for confirmation or making a backup.

5. **Clear progress indicators:** Show users what's happening during operations (MCP queries, data analysis).

6. **Graceful degradation:** If optional data is missing, continue with the available data and note the limitations.

7. **Validate outputs:** Check that waypoint files have expected structure before proceeding.
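
The parallel execution requirement can be illustrated with `asyncio.gather`. The three coroutines are hypothetical stubs, not the connectors' real APIs, and the sketch assumes the three lookups do not depend on one another's results.

```python
import asyncio


# Hypothetical stubs standing in for the real MCP connector calls.
async def verify_npi(npi: str) -> dict:
    await asyncio.sleep(0.01)
    if not (npi.isdigit() and len(npi) == 10):
        raise ValueError("NPI must be 10 digits")
    return {"npi": npi}


async def validate_icd10(codes: list[str]) -> dict:
    await asyncio.sleep(0.01)
    return {"codes_checked": len(codes)}


async def search_coverage(procedure: str) -> dict:
    await asyncio.sleep(0.01)
    return {"query": procedure}


async def run_lookups(npi: str, codes: list[str], procedure: str) -> dict:
    # return_exceptions=True keeps one failure from discarding the other results.
    results = await asyncio.gather(
        verify_npi(npi),
        validate_icd10(codes),
        search_coverage(procedure),
        return_exceptions=True,
    )
    # Record failures as errors rather than substituting made-up data.
    return {
        name: {"error": str(result)} if isinstance(result, Exception) else result
        for name, result in zip(("npi", "icd10", "coverage"), results)
    }


print(asyncio.run(run_lookups("123", ["CODE-1", "CODE-2"], "lung biopsy")))
```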

### MCP Tool Call Transparency (REQUIRED)

**CRITICAL:** Every time you invoke an MCP tool or WebFetch for code validation:

**BEFORE the call:**
- Display a simple notification explaining which connector is being used and what data is being queried
- Example: "Verifying provider credentials via NPI MCP Connector..."

**AFTER receiving results:**
- Display a brief summary of findings
- Example: "NPI MCP Connector completed successfully - Provider verified: Dr. [Name] ([Specialty])"

**If there's an issue:**
- Explain what went wrong and what happens next
- Example: "NPI verification failed - Provider NPI not found in database. This will result in automatic DENY per policy."

**Benefits:**
- Provides audit trail of all data sources consulted
- Demonstrates thoroughness of review process
- Highlights MCP connector capabilities
- Makes AI decision-making transparent and explainable
- Helps users understand what information drives recommendations

**Requirements:**
- Display notification BEFORE and AFTER each MCP/WebFetch call
- Keep notifications concise and informative
- Always include brief summary of findings
- Apply to ALL data lookups: NPI, ICD-10, CMS Coverage, and CPT/HCPCS validation
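
Routing every lookup through one wrapper is one way to keep the BEFORE and AFTER notifications from being skipped. This is a minimal sketch; the wrapper, its parameters, and the stubbed result are hypothetical.

```python
from typing import Any, Callable


def call_with_notice(
    connector: str,
    action: str,
    call: Callable[[], Any],
    summarize: Callable[[Any], str],
    on_failure: str,
    notify: Callable[[str], None] = print,
) -> Any:
    """Hypothetical wrapper that announces a lookup and reports its outcome."""
    notify(f"{action} via {connector}...")
    try:
        result = call()
    except Exception as err:
        # Say what went wrong and what happens next, then let the caller handle it.
        notify(f"{connector} failed - {err}. {on_failure}")
        raise
    notify(f"{connector} completed successfully - {summarize(result)}")
    return result


call_with_notice(
    "ICD-10 MCP Connector",
    "Validating diagnosis codes",
    call=lambda: ["CODE-1", "CODE-2"],  # stub in place of a real lookup
    summarize=lambda codes: f"{len(codes)} codes validated",
    on_failure="Review cannot continue until the lookup succeeds.",
)
# Validating diagnosis codes via ICD-10 MCP Connector...
# ICD-10 MCP Connector completed successfully - 2 codes validated
```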

### Common Mistakes to Avoid

- ❌ Don't generate fake data when MCP queries fail
- ❌ Don't skip prerequisite checks
- ❌ Don't overwrite existing files without checking
- ❌ Don't proceed if the current subskill had errors
- ❌ Don't call the ICD-10 MCP multiple times for the same codes
- ✅ DO provide clear, actionable error messages
- ✅ DO give users options when things go wrong
- ✅ DO validate data quality at each step
- ✅ DO execute MCP calls in parallel where possible
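
To avoid repeat ICD-10 calls, one option is to deduplicate codes and cache results per request. In this sketch, `fetch_batch` is a hypothetical stand-in for a single batch call to the connector, not its actual interface.

```python
from typing import Callable, Optional


class Icd10Cache:
    def __init__(self, fetch_batch: Callable[[list[str]], dict[str, dict]]) -> None:
        self._fetch_batch = fetch_batch  # hypothetical batch lookup
        self._cache: dict[str, Optional[dict]] = {}

    def lookup(self, codes: list[str]) -> dict[str, Optional[dict]]:
        # Normalize and deduplicate while preserving the original order.
        wanted = list(dict.fromkeys(code.strip().upper() for code in codes))
        unseen = [code for code in wanted if code not in self._cache]
        if unseen:
            fetched = self._fetch_batch(unseen)
            for code in unseen:
                # Cache misses as None so unknown codes are neither refetched nor invented.
                self._cache[code] = fetched.get(code)
        return {code: self._cache[code] for code in wanted}
```

If `fetch_batch` raises, nothing is cached and the error reaches the caller, so a failed query never turns into placeholder data.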

---

## Subskill Descriptions

### Subskill 1: Intake & Assessment (3-4 minutes)
- Collects PA request details (member, service, provider, clinical docs)
- Validates provider credentials via **NPI MCP**
- Validates and retrieves ICD-10 code details via **ICD-10 MCP** (single batch call)
- Validates CPT/HCPCS codes via **WebFetch to CMS Fee Schedule**
- Searches coverage policies via **CMS Coverage MCP**
- Extracts structured clinical data from documentation
- Maps clinical evidence to policy criteria
- Performs medical necessity assessment
- Generates recommendation (APPROVE/DENY/PEND)
- **Output:** `waypoints/assessment.json` (consolidated)
- **Data Sources:** NPI MCP, ICD-10 MCP, and CMS Coverage MCP (called in parallel); CMS Fee Schedule (web)

### Subskill 2: Decision & Notification (1-2 minutes)
- Loads assessment from Subskill 1
- Confirms or allows override of recommendation
- Generates authorization number (if approved) or denial rationale (if denied)
- Creates provider notification letter
- Documents complete audit trail
- **Output:** `waypoints/decision.json` and notification letter

