# Subskill 1: Intake & Assessment

## Purpose

Collect prior authorization (PA) request information, validate credentials and codes, extract clinical data, identify applicable coverage policies, assess medical necessity, and generate a recommendation, all in a single consolidated subskill.

## Prerequisites

### Required MCP Servers

This subskill uses 3 MCP connectors for healthcare data validation:

1. **NPI MCP Connector** - Provider verification
   - **Tools:** `npi_lookup_provider(npi="...")`, `npi_verify_credentials(...)`
   - **Use Cases:** Verify provider credentials, specialty, license state, active status
   - **Success Notification:** `✅👨‍⚕️ NPI MCP Connector invoked successfully`

2. **ICD-10 MCP Connector** - Diagnosis code validation
   - **Tools:** `icd10_validate(codes=[...])`, `icd10_get_details(code="...")`, `icd10_search_codes(...)`
   - **Use Cases:** Batch validate ICD-10 codes, get detailed code information (descriptions, billable status, chapter info)
   - **Success Notification:** `✅🔢 ICD-10 MCP Connector invoked successfully`

3. **CMS Coverage MCP Connector** - Coverage policy search and retrieval
   - **Tools:** `cms_search_all(...)`, `cms_lcd_details(...)`
   - **Use Cases:** Find applicable LCDs/NCDs, retrieve detailed coverage criteria, check covered codes
   - **Success Notification:** `✅📋 CMS Coverage MCP Connector invoked successfully`

### CPT/HCPCS Code Validation (Web-based)

If a custom MCP connector is available for CPT/HCPCS procedure codes, list it here. Otherwise, use WebFetch against the official websites below:

**Allowed Resources:**
- **Primary:** Physician Fee Schedule - https://www.cms.gov/medicare/physician-fee-schedule/search
- **Secondary:** NCCI Edits - https://www.cms.gov/medicare/coding-billing/national-correct-coding-initiative-ncci-edits
- **Reference:** Provider Taxonomy - https://taxonomy.nucc.org/

**Success Notification:** `✅💳 CPT/HCPCS codes validated via CMS Fee Schedule`

**Policy:** Use WebSearch and WebFetch only against the official CMS/NUCC sites listed above.

## What This Subskill Does

1. Collects PA request details (member, service, provider, clinical documentation)
2. Validates provider credentials and medical codes via MCP connectors (parallel execution)
3. Searches for applicable coverage policies
4. Extracts clinical data and maps to policy criteria
5. Performs medical necessity assessment
6. Generates a recommendation (APPROVE/DENY/PEND; PEND is recorded as `PENDING` in the assessment waypoint)

---

## Execution Flow

### Step 1: Collect PA Request Information

Inform the user you're starting the prior authorization request process.

**Collect the following:**

1. **Member Information:**
   - Member Name: [First Last]
   - Member ID: [Insurance ID]
   - Date of Birth: [MM/DD/YYYY]
   - State: [State abbreviation]

2. **Requested Service:**
   - Service Type: [Procedure/Medication/Imaging/Device/Therapy/Facility]
   - Description: [Brief description]
   - CPT/HCPCS Codes: [Comma-separated list]
   - ICD-10 Diagnosis Codes: [Comma-separated list]

3. **Provider Information:**
   - Ordering Provider NPI: [10-digit NPI]

4. **Clinical Documentation:**
   - Paste clinical notes, upload file, or provide summary
   - Accept multi-line text input
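
The intake fields above can be checked for completeness and basic format before any connector is called. A minimal sketch, assuming the answers are held as strings in a flat dictionary; the key names and both helper functions are hypothetical:

```python
import re
from datetime import datetime

# Hypothetical key names, one per intake field.
REQUIRED_FIELDS = (
    "member_name", "member_id", "dob", "state",
    "service_type", "description", "cpt_codes", "icd10_codes",
    "npi", "clinical_notes",
)


def split_codes(raw: str) -> list[str]:
    """Turn a comma-separated code list into trimmed, upper-case codes."""
    return [code.strip().upper() for code in raw.split(",") if code.strip()]


def intake_problems(intake: dict[str, str]) -> list[str]:
    """Return missing or malformed fields; an empty list means intake looks complete."""
    problems = [
        f"missing {name}" for name in REQUIRED_FIELDS
        if not intake.get(name, "").strip()
    ]

    npi = intake.get("npi", "").strip()
    if npi and not re.fullmatch(r"[0-9]{10}", npi):
        problems.append("npi must be 10 digits")

    state = intake.get("state", "").strip()
    if state and not re.fullmatch(r"[A-Za-z]{2}", state):
        problems.append("state must be a 2-letter abbreviation")

    dob = intake.get("dob", "").strip()
    if dob:
        try:
            datetime.strptime(dob, "%m/%d/%Y")  # also rejects impossible dates
        except ValueError:
            problems.append("dob must be MM/DD/YYYY")
    return problems
```

These are format checks only; whether the NPI and codes are real and active is still decided in Steps 2 and 2b.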

**Generate Request ID:**
```python
request_id = f"{member_id}_{timestamp}"
# Example: "1EG4TE5MK72_20251207_143022"
```
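
One way to produce an ID in that shape, with the timestamp as `YYYYMMDD_HHMMSS` (inferred from the example). The function name `make_request_id` is hypothetical:

```python
from datetime import datetime
from typing import Optional


def make_request_id(member_id: str, now: Optional[datetime] = None) -> str:
    """Build '<member_id>_<YYYYMMDD>_<HHMMSS>' (hypothetical helper)."""
    now = now or datetime.now()
    return f"{member_id}_{now:%Y%m%d_%H%M%S}"


print(make_request_id("1EG4TE5MK72", datetime(2025, 12, 7, 14, 30, 22)))
# prints 1EG4TE5MK72_20251207_143022
```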

---

### Step 2: Parallel MCP Validation

Inform the user you're validating credentials and codes.

**Execute the following in parallel for efficiency:**

1. **NPI Lookup** via NPI MCP:

   **First, check for demo/test mode:**

   Demo mode activates ONLY when BOTH conditions are met:
   1. NPI is a recognized demo NPI: `1234567890` or `1234567893`
   2. Member ID matches sample data: `1EG4-TE5-MK72` or `1EG4TE5MK72`

   **IMPORTANT: Demo mode ONLY affects NPI lookup.** All MCP servers must still be connected and operational. Demo mode does NOT skip:
   - ICD-10 MCP validation (still required)
   - CMS Coverage MCP policy search (still required)
   - Any other MCP calls

   If BOTH conditions are met (demo mode):
   - Skip NPPES lookup for this specific NPI only
   - Set `provider_verified = True`
   - Display: "Demo mode: Skipping NPPES lookup for sample NPI. Note: All other MCP validations (ICD-10, CMS Coverage) still apply."
   - Use placeholder provider details: "Demo Provider, MD (Specialty from request)"
   - Proceed with remaining validations (ICD-10, CMS Coverage, etc.)

   If the NPI matches but the member ID does not match sample data:
   - Treat it as a real NPI and proceed with the normal NPPES lookup
   - This prevents accidental demo mode activation in production

   **For real NPIs (or demo NPI without matching sample member ID):**

   Display: "Verifying provider credentials via NPI MCP Connector..."

   ```python
   npi_lookup_provider(npi="[provided_npi]")
   ```
   - Verify provider credentials, specialty, license state
   - Confirm active status

   After successful call, display: "NPI MCP Connector completed successfully - Provider verified: Dr. [Name] ([Specialty])"

2. **ICD-10 Validation & Details** via ICD-10 MCP:

   Display: "Validating diagnosis codes via ICD-10 MCP Connector..."

   ```python
   # Batch validate all codes first
   icd10_validate(codes=[])

   # Then get details for each code (can be done in parallel)
   for code in []:
       icd10_get_details(code=code)
   ```
   - Validate all codes in single call
   - Get full details (descriptions, billable status, chapter info) for each
   - Store for use in policy criteria matching

   After successful call, display: "ICD-10 MCP Connector completed successfully - [N] codes validated"

3. **Coverage Policy Search** via CMS Coverage MCP:

   Display: "Searching coverage policies via CMS Coverage MCP Connector..."

   ```python
   cms_search_all(
       search_term="[service description]",
       state="[member_state]",
       max_results=10
   )
   ```
   - Find applicable LCDs/NCDs for service

   After successful call, display: "CMS Coverage MCP Connector completed successfully - Found policy: [Policy ID] - [Title]"

   **Important:** Also display contextual limitation notice:
   > "Note: Coverage policies are sourced from Medicare LCDs/NCDs. If this review is for a commercial or Medicare Advantage plan, payer-specific policies may differ."
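
The three validations and the demo-mode rule can be sketched together as follows. The connector tools are passed in as plain callables, and a thread pool stands in for however the agent issues parallel tool calls. The `request` keys, the `is_provider_verified` check on the NPI result, and both function names are hypothetical:

```python
from concurrent.futures import ThreadPoolExecutor

DEMO_NPIS = {"1234567890", "1234567893"}
DEMO_MEMBER_IDS = {"1EG4-TE5-MK72", "1EG4TE5MK72"}


def is_demo_mode(npi: str, member_id: str) -> bool:
    """Demo mode requires BOTH a demo NPI and a sample member ID."""
    return npi in DEMO_NPIS and member_id in DEMO_MEMBER_IDS


def run_validations(request, npi_lookup_provider, icd10_validate,
                    icd10_get_details, cms_search_all, is_provider_verified):
    """Run the Step 2 lookups concurrently (hypothetical orchestration)."""
    codes = request["icd10_codes"]
    with ThreadPoolExecutor() as pool:
        # ICD-10 and coverage calls always run, demo mode or not.
        icd_job = pool.submit(icd10_validate, codes=codes)
        policy_job = pool.submit(
            cms_search_all,
            search_term=request["description"],
            state=request["state"],
            max_results=10,
        )
        npi_job = None
        if not is_demo_mode(request["npi"], request["member_id"]):
            npi_job = pool.submit(npi_lookup_provider, npi=request["npi"])

        # Batch validation finishes first, then one details call per code.
        validation = icd_job.result()
        details = list(pool.map(lambda c: icd10_get_details(code=c), codes))

        if npi_job is None:
            provider = "Demo Provider, MD (Specialty from request)"
            provider_verified = True
        else:
            provider = npi_job.result()
            provider_verified = is_provider_verified(provider)

        return {
            "provider": provider,
            "provider_verified": provider_verified,
            "icd10_validation": validation,
            "icd10_details": dict(zip(codes, details)),
            "policies": policy_job.result(),
        }
```

Keeping the demo check around the NPI call alone makes it hard for demo mode to skip the ICD-10 or coverage lookups by accident.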

**If provider not found or inactive:**

Display error: "Provider NPI [number] not found or inactive. Per rubric.md policy, requests without a verified provider will result in PENDING status (request credentialing documentation)."

Offer options:
1. Provide corrected NPI and retry validation
2. Continue (recommendation will be PENDING per rubric)
3. Abort review

**Note:** If the user selects option 2 or provider verification fails, store `provider_verified = False`. See rubric.md for how this affects the recommendation.

**If no policy found:**

Display warning: "No coverage policy found for this service. This may indicate service not typically covered."

Offer options:
1. Continue with general medical necessity review
2. Abort review

---

### Step 2b: CPT/HCPCS Code Validation

Display: "Validating procedure codes via CMS Fee Schedule..."

**For each CPT/HCPCS code provided:**

```python
code_details = {}

# Use CMS Physician Fee Schedule to validate codes, one at a time
for code in cpt_hcpcs_codes:
    result = WebFetch(
        url=f"https://www.cms.gov/medicare/physician-fee-schedule/search?Y=0&T=4&P=0&L={code}",
        prompt="Extract the following information: 1) Is this CPT/HCPCS code valid and currently active? 2) Short description of the procedure/service 3) Status (active/inactive/deprecated)"
    )

    # Store code details for assessment. is_valid, description, and status
    # stand for the three answers requested in the prompt above.
    code_details[code] = {
        "valid": result.is_valid,
        "description": result.description,
        "status": result.status
    }

    # If code not found or invalid, warn user
    if not result.is_valid:
        display(f"WARNING: CPT/HCPCS code {code} not found or invalid")
```

After successful validation, display: "CPT/HCPCS codes validated via CMS Fee Schedule - [N] codes checked"

Display brief summary of validated codes with descriptions and status.

**If invalid code found:**

Display error: "Invalid CPT/HCPCS Code [code]. Reason: Not found in CMS Fee Schedule / Deprecated / Invalid format. Per rubric.md policy, requests with invalid codes will result in PENDING status (request code clarification)."

Offer options:
1. Provide corrected code and retry validation
2. Continue (recommendation will be PENDING per rubric)
3. Abort review

**Note:** If the user selects option 2 or code validation fails, store the invalid code status. See rubric.md for how this affects the recommendation.
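
The "Invalid format" case can be caught locally before any WebFetch call. A minimal sketch, assuming a deliberately loose pattern: CPT codes as four digits plus a digit or letter, and HCPCS Level II codes as one letter plus four digits. The helper names are hypothetical:

```python
import re

# Assumed loose patterns; they check shape only, not whether a code exists.
CPT_PATTERN = re.compile(r"[0-9]{4}[0-9A-Z]")
HCPCS_LEVEL_II_PATTERN = re.compile(r"[A-Z][0-9]{4}")


def has_valid_format(code: str) -> bool:
    """True if the code looks like a CPT or HCPCS Level II code."""
    code = code.strip().upper()
    return bool(CPT_PATTERN.fullmatch(code) or HCPCS_LEVEL_II_PATTERN.fullmatch(code))


def partition_codes(codes: list[str]) -> tuple[list[str], list[str]]:
    """Split codes into (send to fee schedule lookup, report as invalid format)."""
    to_lookup = [c for c in codes if has_valid_format(c)]
    malformed = [c for c in codes if not has_valid_format(c)]
    return to_lookup, malformed
```

A well-formed code can still be unknown or deprecated, so the fee schedule lookup remains required for everything in `to_lookup`.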

---

### Step 3: Extract Clinical Data

Inform the user you're extracting clinical data from documentation.

**Parse documentation to extract:**

- **Chief Complaint:** Primary reason for service
- **Diagnoses:** Conditions with severity
- **Clinical Findings:** Labs, imaging, exam findings (with dates)
- **Prior Treatments:** Previous therapies tried, dates, outcomes
- **Severity Indicators:** Symptoms, functional limitations, progression
- **Medical History:** Comorbidities, relevant history
- **Provider Assessment:** Clinical reasoning, justification

**Calculate Confidence:**
- Overall confidence = average of the extraction confidence scores for the items above
- If overall confidence is below 60%, warn the user (see Low Confidence Clinical Extraction under Error Handling)

Display brief summary: "Clinical data extracted (Confidence: [X]%) - Found chief complaint, [count] key findings, [count] prior treatments"
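
The confidence calculation can be sketched as an unweighted mean, assuming one 0-100 score per extracted category. The category keys, the sample scores, and the use of the same 60% cutoff to flag individual weak areas are illustrative assumptions:

```python
from statistics import fmean

LOW_CONFIDENCE_THRESHOLD = 60  # percent


def extraction_confidence(scores: dict[str, float]) -> tuple[float, list[str]]:
    """Return (overall confidence, categories scoring below the threshold)."""
    if not scores:
        return 0.0, []  # assumption: nothing extracted counts as zero confidence
    overall = fmean(scores.values())
    low_areas = [name for name, s in scores.items() if s < LOW_CONFIDENCE_THRESHOLD]
    return overall, low_areas


# Made-up scores for illustration only.
overall, low_areas = extraction_confidence(
    {"chief_complaint": 90, "diagnoses": 80, "clinical_findings": 70, "prior_treatments": 40}
)
print(overall, low_areas)  # prints 70.0 ['prior_treatments']
```

An overall score above the threshold can hide one weak category, so `low_areas` is worth surfacing even when no warning fires.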

---

### Step 4: Get Detailed Policy Criteria

**If policy found in Step 2:**

Inform the user you're retrieving detailed policy criteria.

**Get LCD/NCD Details:**
```python
lcd_details = cms_lcd_details(
    lcd_id="[LCD_ID]",
    include_codes=True
)
```

**Extract:**
- Coverage criteria (requirements to meet)
- Covered indications (diagnoses)
- Documentation requirements
- Exclusions

Display summary: "Policy details retrieved: [Policy ID] - [Title] with [N] coverage criteria"

---

### Step 5: Medical Necessity Assessment

Inform the user you're assessing medical necessity against policy criteria.

**For Each Coverage Criterion:**

1. Search extracted clinical data for supporting evidence
2. Determine status: MET / NOT_MET / INSUFFICIENT
3. Document specific evidence and confidence

**Example Assessment:**
```python
{
    "criterion_number": 1,
    "criterion_text": "Imaging findings suggest need for tissue diagnosis",
    "status": "MET",
    "evidence": [
        "1.2cm RUL nodule on CT",
        "Growth from 8mm to 12mm over 6 months",
        "PET-CT SUV max 4.2 (metabolically active)"
    ],
    "notes": "Growth pattern highly suspicious for malignancy",
    "confidence": 95
}
```
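
One way to build records in that shape while ensuring a criterion is never marked MET without evidence. The split into supporting and contradicting findings, and the choice to treat conflicting findings as INSUFFICIENT, are assumptions; the function names are hypothetical:

```python
def criterion_status(supporting: list[str], contradicting: list[str]) -> str:
    """Map the evidence found for one criterion to a status."""
    if supporting and contradicting:
        return "INSUFFICIENT"  # assumption: conflicts go to human review
    if contradicting:
        return "NOT_MET"
    if supporting:
        return "MET"
    return "INSUFFICIENT"  # documentation is silent on this criterion


def evaluate_criterion(number, text, supporting, contradicting, notes, confidence):
    """Build one criterion record (hypothetical helper)."""
    if not 0 <= confidence <= 100:
        raise ValueError("confidence must be between 0 and 100")
    return {
        "criterion_number": number,
        "criterion_text": text,
        "status": criterion_status(supporting, contradicting),
        "evidence": supporting + contradicting,
        "notes": notes,
        "confidence": confidence,
    }
```

The distinction matters downstream: NOT_MET means the record shows the criterion failed, while INSUFFICIENT means the record does not settle it.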

**Calculate Recommendation:**

**IMPORTANT:** Read [rubric.md](rubric.md) FIRST to understand the current decision policy, then apply those rules.

**Steps:**
1. Read rubric.md to understand decision rules
2. Follow the evaluation order specified in rubric
3. Apply the actions (APPROVE/PEND/DENY) as defined in rubric
4. Generate recommendation with supporting rationale

Display assessment summary showing:
- Criteria status (MET/NOT_MET/INSUFFICIENT with confidence %)
- Evidence for each criterion
- Required criteria met count
- Overall confidence
- Recommendation (APPROVE/DENY/PEND) with rationale
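
The counts in that summary can be derived from the criterion records, as in this sketch. It takes a plain average of confidences, and the function deliberately stops short of a decision, which comes from rubric.md:

```python
from collections import Counter
from statistics import fmean


def summarize_criteria(evaluations: list[dict]) -> dict:
    """Aggregate criterion records for display (hypothetical helper)."""
    met = sum(1 for e in evaluations if e["status"] == "MET")
    confidences = [e["confidence"] for e in evaluations]
    return {
        "criteria_met": f"{met}/{len(evaluations)}",
        "status_counts": dict(Counter(e["status"] for e in evaluations)),
        "average_confidence": fmean(confidences) if confidences else 0.0,
    }
```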

---

### Step 5b: Generate Audit Justification Document

**Purpose:** Create a detailed, human-readable audit justification document for regulatory compliance and review.

**File:** `outputs/audit_justification.md`

Inform user: "Generating audit justification document..."

**Generate comprehensive Markdown report with the following sections:**

**0. Disclaimer Header (REQUIRED - must appear at top of document)**

```
⚠️ AI-ASSISTED DRAFT - REVIEW REQUIRED
Coverage policies reflect Medicare LCDs/NCDs only. If this review is for a
commercial or Medicare Advantage plan, payer-specific policies were not applied.
All decisions require human clinical review before finalization.
```

1. **Executive Summary**
   - Request ID, review date, reviewed by
   - Member details (name, ID, DOB)
   - Service description
   - Provider details (name, NPI, specialty)
   - Decision (APPROVE/DENY/PEND)
   - Overall confidence (percentage and level)

2. **Medical Necessity Assessment**
   - **Coverage Policy Applied:** Policy ID, title, type (LCD/NCD), contractor, source (CMS Coverage MCP Connector)
   - **Clinical Evidence Summary:** Chief complaint, key findings from documentation, prior treatments with outcomes, extraction confidence score

3. **Criterion-by-Criterion Evaluation**
   - For each coverage criterion:
     - Criterion text (the specific policy requirement)
     - Status (MET/NOT_MET/INSUFFICIENT) with visual indicator
     - Confidence percentage
     - **Supporting Evidence:** Numbered list of specific clinical facts from documentation
     - **Clinical Rationale:** Explanation of why criterion was met/not met/insufficient

4. **Validation Checks**
   - **Provider Verification:** NPI number, verification status, source (NPI MCP Connector), provider details (name, specialty, license state, active status)
   - **Diagnosis Code Validation:** Table with ICD-10 codes, descriptions, billable status, validation status, source (ICD-10 MCP Connector)
   - **Procedure Code Validation:** Table with CPT/HCPCS codes, descriptions, validation status, source (CMS Physician Fee Schedule)

5. **Decision Rationale**
   - Criteria met count (e.g., "5/5")
   - Key supporting facts (bullet list)
   - Policy compliance statement
   - Overall confidence level
   - Final recommendation

6. **Documentation Gaps** (if any)
   - List each gap with criticality level and impact on assessment

7. **Audit Trail**
   - **Data Sources Consulted:** List all MCP connectors and data sources used
   - **Review Timestamps:** Request received, assessment completed, total review time
   - **Quality Metrics:** Clinical extraction confidence, overall assessment confidence, average criteria evaluation confidence

8. **Regulatory Compliance**
   - Decision Policy Matrix checklist (provider verification, code validation, criteria evaluation results)
   - Appeals process information (if applicable for DENY decisions)

**Document footer:** Timestamp, system version

**Write file to:** `outputs/audit_justification.md`

Display: "Audit justification document created - outputs/audit_justification.md"
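
A minimal sketch of assembling the report so the disclaimer always comes first and no required section is dropped. It assumes each section body has already been written as Markdown; the heading levels, the footer layout, and the function names are assumptions:

```python
from pathlib import Path

DISCLAIMER = (
    "⚠️ AI-ASSISTED DRAFT - REVIEW REQUIRED\n"
    "Coverage policies reflect Medicare LCDs/NCDs only. If this review is for a\n"
    "commercial or Medicare Advantage plan, payer-specific policies were not applied.\n"
    "All decisions require human clinical review before finalization."
)
SECTIONS = (
    "Executive Summary",
    "Medical Necessity Assessment",
    "Criterion-by-Criterion Evaluation",
    "Validation Checks",
    "Decision Rationale",
    "Documentation Gaps",
    "Audit Trail",
    "Regulatory Compliance",
)
OPTIONAL_SECTIONS = {"Documentation Gaps"}  # included only if gaps exist


def render_audit(bodies: dict[str, str], timestamp: str, version: str) -> str:
    """Join disclaimer, numbered sections, and footer into one Markdown string."""
    parts = [DISCLAIMER]
    for number, title in enumerate(SECTIONS, start=1):
        body = bodies.get(title, "").strip()
        if not body:
            if title in OPTIONAL_SECTIONS:
                continue
            raise ValueError(f"missing required section: {title}")
        parts.append(f"## {number}. {title}\n\n{body}")
    # Assumed footer layout.
    parts.append(f"---\n\nGenerated: {timestamp} | System version: {version}")
    return "\n\n".join(parts) + "\n"


def write_audit(text: str, path: str = "outputs/audit_justification.md") -> Path:
    """Write the report, creating the output directory if needed."""
    target = Path(path)
    target.parent.mkdir(parents=True, exist_ok=True)
    target.write_text(text, encoding="utf-8")
    return target
```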

---

### Step 6: Documentation Gap Check

**Compare policy requirements to available data:**

```python
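# policy_documentation_requirements: extracted in Step 4.
# The three helper calls are placeholders for the reviewer's judgment.
gaps = []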
for required_doc in policy_documentation_requirements:
    if not found_in_clinical_data(required_doc):
        gaps.append({
            "what": required_doc,
            "critical": determine_if_critical(required_doc),
            "request": specific_request_text(required_doc)
        })
```

**Display if gaps exist:**

Inform the user of documentation gaps, listing each gap with its criticality level and a specific request. If all gaps are non-critical, note that medical necessity can still be assessed.
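
A self-contained version of the gap check might look like the sketch below. Case-insensitive keyword matching is swapped in for real clinical review, and the `keywords` and `critical` fields on each requirement are assumptions:

```python
def find_gaps(requirements: list[dict], clinical_text: str) -> list[dict]:
    """Return requirements with no keyword hit in the notes (hypothetical helper)."""
    text = clinical_text.lower()
    gaps = []
    for req in requirements:
        # Assumption: any one keyword counts as "documented".
        if not any(keyword.lower() in text for keyword in req["keywords"]):
            gaps.append({
                "what": req["what"],
                "critical": req["critical"],
                "request": f"Please provide: {req['what']}",
            })
    return gaps


def can_assess_necessity(gaps: list[dict]) -> bool:
    """Assessment can proceed when no gap is critical."""
    return not any(gap["critical"] for gap in gaps)
```

Keyword matching misses synonyms and is fooled by negation (for example, "no imaging performed"), so treat its output as a first pass for review.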

---

### Step 7: Code Alignment Check

**Using ICD-10 details from Step 2 and policy codes from Step 4:**

```python
submitted_codes = icd10_codes
policy_covered_codes = lcd_details['covered_icd10_codes']

# Simple set comparison
covered = set(submitted_codes) & set(policy_covered_codes)
non_covered = set(submitted_codes) - set(policy_covered_codes)
```

Display a code alignment summary showing which ICD-10 codes match covered indications and which do not (for example, secondary or comorbidity codes). Confirm that the primary diagnosis is covered.
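
A raw set comparison fails if one source writes `R91.1` and the other writes `R911`. This sketch normalizes codes first and adds the primary-diagnosis check, assuming the first submitted code is the primary one. The covered list in the example is made up, not taken from a real LCD:

```python
def normalize_icd10(code: str) -> str:
    """Drop the dot and whitespace, and upper-case, so spellings compare equal."""
    return code.strip().replace(".", "").upper()


def align_codes(submitted: list[str], policy_covered: list[str]) -> dict:
    """Compare submitted ICD-10 codes to a policy's covered list (hypothetical helper)."""
    covered_set = {normalize_icd10(c) for c in policy_covered}
    covered = [c for c in submitted if normalize_icd10(c) in covered_set]
    non_covered = [c for c in submitted if normalize_icd10(c) not in covered_set]
    return {
        "covered": covered,
        "non_covered": non_covered,
        # Assumption: the first submitted code is the primary diagnosis.
        "primary_covered": bool(submitted) and normalize_icd10(submitted[0]) in covered_set,
    }


# Illustrative covered list only.
alignment = align_codes(["R91.1", "Z87.891"], ["R911"])
```

Lists are used instead of sets for the output so the submitted order, and with it the primary diagnosis, is preserved in the summary.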

---

### Step 8: Create Assessment Waypoint

**File:** `waypoints/assessment.json`

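**Consolidated structure** (template: replace `...`, `[...]`, `true/false`, `0-100`, and slash-separated options with concrete values so the file is valid JSON):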
```json
{
  "request_id": "...",
  "created": "ISO datetime",
  "status": "assessment_complete",

  "request": {
    "member": {"name": "...", "id": "...", "dob": "...", "state": "..."},
    "service": {"type": "...", "description": "...", "cpt_codes": [...], "icd10_codes": [...]},
    "provider": {"npi": "...", "name": "...", "specialty": "...", "verified": true/false}
  },

  "clinical": {
    "chief_complaint": "...",
    "key_findings": ["...", "..."],
    "prior_treatments": ["..."],
    "extraction_confidence": 0-100
  },

  "policy": {
    "policy_id": "...",
    "policy_title": "...",
    "policy_type": "LCD/NCD",
    "contractor": "...",
    "covered_indications": ["...", "..."]
  },

  "criteria_evaluation": [
    {"criterion": "...", "status": "MET/NOT_MET/INSUFFICIENT", "evidence": [...], "notes": "...", "confidence": 0-100}
  ],

  "recommendation": {
    "decision": "APPROVE/DENY/PENDING",
    "confidence": "HIGH/MEDIUM/LOW",
    "confidence_score": 0-100,
    "rationale": "...",
    "criteria_met": "N/N",
    "gaps": [{"what": "...", "critical": true/false, "request": "..."}]
  }
}
```

**Write the populated structure to `waypoints/assessment.json`.**
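
A minimal sketch of that write, with a few checks against the template first. Which checks to enforce is an assumption, and `write_waypoint` is a hypothetical name:

```python
import json
from pathlib import Path

REQUIRED_KEYS = (
    "request_id", "created", "status", "request", "clinical",
    "policy", "criteria_evaluation", "recommendation",
)
DECISIONS = {"APPROVE", "DENY", "PENDING"}
STATUSES = {"MET", "NOT_MET", "INSUFFICIENT"}


def write_waypoint(assessment: dict, path: str = "waypoints/assessment.json") -> Path:
    """Check top-level keys and enumerated values, then write strict JSON."""
    missing = [key for key in REQUIRED_KEYS if key not in assessment]
    if missing:
        raise ValueError(f"missing keys: {missing}")
    if assessment["recommendation"]["decision"] not in DECISIONS:
        raise ValueError("decision must be APPROVE, DENY, or PENDING")
    for item in assessment["criteria_evaluation"]:
        if item["status"] not in STATUSES:
            raise ValueError(f"unknown criterion status: {item['status']}")

    # allow_nan=False rejects NaN/Infinity, which are not valid JSON.
    payload = json.dumps(assessment, indent=2, allow_nan=False)
    target = Path(path)
    target.parent.mkdir(parents=True, exist_ok=True)
    target.write_text(payload, encoding="utf-8")
    return target
```

Serializing before touching the file means a failed check or serialization error leaves any existing waypoint intact.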

---

### Step 9: Display Subskill Complete Summary

Display concise completion summary with:
- Subskill 1 complete status
- Request ID, member name/DOB, service description
- Coverage policy match (ID, title)
- Medical necessity results (criteria met count, overall confidence)
- Recommendation (APPROVE/DENY/PEND) with brief rationale
- Files created:
  - waypoints/assessment.json
  - outputs/audit_justification.md

Ask if ready to proceed to Subskill 2 (Y/N):
- If Y: Return to orchestrator to execute Subskill 2
- If N: Save state and exit

---

## Output Files

**Created:**
- `waypoints/assessment.json` - Consolidated assessment
- `outputs/audit_justification.md` - Detailed medical necessity justification for audit

---

## Error Handling

### MCP Connector Unavailable

Display error: "MCP Connector Unavailable - Cannot access required healthcare data connectors. This skill requires all three MCP connectors (CMS Coverage, ICD-10, NPI) to function. Please configure the missing connectors and try again. See README Prerequisites for setup instructions."

Exit subskill and return to main menu.
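
One way to detect this condition up front, assuming the session's available tool names can be listed and appear without a server prefix. Using one representative tool per connector is a simplification, and the helper name is hypothetical:

```python
# One representative tool per required connector (names from Prerequisites).
REQUIRED_CONNECTORS = {
    "CMS Coverage": "cms_search_all",
    "ICD-10": "icd10_validate",
    "NPI": "npi_lookup_provider",
}


def missing_connectors(available_tools: set[str]) -> list[str]:
    """Return connectors whose representative tool is not available."""
    # Assumption: tool names are exposed exactly as written above.
    return [
        name for name, tool in REQUIRED_CONNECTORS.items()
        if tool not in available_tools
    ]
```

The check applies in demo mode too, since demo mode still requires every MCP server to be connected.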

### Low Confidence Clinical Extraction

If overall confidence < 60%:

Display warning: "LOW CONFIDENCE WARNING - Extraction Confidence: [X]%"

List low confidence areas and offer options:
1. Continue (may result in pend/denial)
2. Request additional documentation
3. Abort

### Invalid Codes (ICD-10 or CPT/HCPCS)

**Per rubric.md:** Invalid codes result in automatic PENDING (request code clarification).

Display error: "Invalid Code [Code] - Type: [ICD-10/CPT/HCPCS], Reason: [details]. Per rubric.md policy, requests with invalid codes will result in PENDING status to request code clarification or corrected submission."

Offer options:
1. Provide corrected code and retry validation
2. Continue (recommendation will be PENDING per rubric)
3. Abort review

**Implementation Note:** Store validation failure status. Step 5 will check code validity per rubric.md decision rules.
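
The stored status could be as small as the record below, which carries Step 2 and Step 2b failures forward to Step 5. The class, the `invalid_codes` field, and the request wording are assumptions; it lists follow-up requests only and leaves the decision to rubric.md:

```python
from dataclasses import dataclass, field


@dataclass
class ValidationState:
    """Hypothetical record of validation outcomes for Step 5."""
    provider_verified: bool = False  # stays False until verification succeeds
    invalid_codes: dict[str, str] = field(default_factory=dict)  # code -> reason

    def followup_requests(self) -> list[str]:
        """Describe what to request; an empty list means no validation failures."""
        requests = []
        if not self.provider_verified:
            requests.append("Request credentialing documentation")
        for code, reason in self.invalid_codes.items():
            requests.append(f"Request code clarification for {code} ({reason})")
        return requests
```

Defaulting `provider_verified` to `False` means a skipped or failed lookup is never mistaken for a verified provider.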

---

## Quality Checks

Before completing Subskill 1:

- [ ] Request ID generated
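- [ ] Provider credentials verified (or `provider_verified = False` stored)
- [ ] ICD-10 codes validated with details (or invalid code status stored)
- [ ] CPT/HCPCS codes validated via CMS Fee Schedule (or invalid code status stored)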
- [ ] Coverage policy identified (or documented as not found)
- [ ] All policy criteria evaluated
- [ ] Recommendation generated
- [ ] Assessment file created with valid JSON
- [ ] Audit justification document created with all citations and evidence

---

## Notes for Claude

### Implementation Hints

1. **Parallel MCP calls save time:** Execute NPI, ICD-10, and Coverage searches concurrently in Step 2
2. **ICD-10 batch validation:** Use `icd10_validate(codes=[...])` for all codes at once, then `icd10_get_details(code=...)` for each individual code
3. **CPT validation is sequential:** WebFetch each CPT/HCPCS code to CMS Fee Schedule in Step 2b (no MCP available)
4. **Display MCP notifications:** Show success notifications after each MCP connector invocation for user visibility
5. **Policy-aware extraction:** Focus clinical extraction on what policy criteria need
6. **Be specific with evidence:** Document exact clinical facts supporting each criterion
7. **Honest confidence:** Low confidence should trigger warnings/human review

**Display notifications:**
- BEFORE each MCP/WebFetch call: Inform user which connector is being used and what data is being queried
- AFTER receiving results: Display brief summary of findings

**Why this matters:**
- Creates audit trail of all data sources
- Shows thoroughness of review process
- Makes decision-making transparent
- Highlights MCP capabilities to user
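
The before/after notification pattern can be sketched as a small wrapper that also records each data source for the audit trail. The wrapper, its parameters, and the trail entry fields are hypothetical; the message wording loosely follows Step 2:

```python
from datetime import datetime, timezone


def call_with_notice(connector, action, tool, arguments, summarize,
                     audit_trail, display=print):
    """Announce a call, run it, summarize the result, and log the source."""
    display(f"{action} via {connector}...")
    result = tool(**arguments)  # an exception propagates; no success message is shown
    display(f"{connector} completed successfully - {summarize(result)}")
    # Assumed audit entry fields.
    audit_trail.append({
        "source": connector,
        "action": action,
        "at": datetime.now(timezone.utc).isoformat(),
    })
    return result
```

Routing every MCP and WebFetch call through one wrapper keeps the displayed notifications and the "Data Sources Consulted" list in step.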

### Common Mistakes to Avoid

**MCP and Validation:**
- ❌ Don't call `icd10_validate()` multiple times - validate all codes in one batch
- ❌ Don't call `icd10_get_details()` with array parameter - it takes single code only
- ❌ Don't skip CPT/HCPCS validation - it's required even though no MCP exists
- ❌ Don't forget to display MCP success notifications after each connector invocation

**Decision Policy Enforcement (CRITICAL):**
- ❌ Don't ignore provider verification status when calculating recommendation
- ❌ Don't make decisions without first reading rubric.md
- ❌ Don't use outdated/hardcoded decision logic
- ✅ DO read rubric.md FIRST to understand current policy
- ✅ DO apply the decision rules specified in rubric.md
- ✅ DO store validation failure status (provider_verified, code validity) for Step 5

**Clinical Assessment:**
- ❌ Don't mark criteria as "MET" without specific evidence
- ✅ DO check validation status per rubric.md rules
- ✅ DO follow the evaluation order specified in rubric.md
- ✅ DO execute MCP calls in parallel where possible (Step 2)
- ✅ DO validate CPT codes via WebFetch to CMS Fee Schedule (Step 2b)
- ✅ DO display all success notifications for user visibility
- ✅ DO provide clear, specific evidence for each criterion
- ✅ DO flag borderline cases for human review
