# Subskill 2: Decision & Notification

## Purpose

Generate the final authorization decision and the provider notification letter, with complete documentation: an authorization number (if approved), a denial rationale (if denied), or specific documentation requests (if pended).

## Prerequisites

**Required Files:**
- `waypoints/assessment.json` - Consolidated assessment from Subskill 1

**Required Tools:**
- None (document generation only)

## What This Subskill Does

1. Loads assessment and recommendation from Subskill 1
2. Generates authorization decision based on recommendation
3. Creates decision-specific content (auth number, denial reasons, or pend requests)
4. Generates provider notification letter
5. Documents complete audit trail
6. Creates final decision package

---

## Execution Flow

### Step 1: Load Assessment

Read assessment file:

```python
import json
from datetime import datetime, timedelta

with open('waypoints/assessment.json', 'r') as f:
    assessment = json.load(f)
```

**Verify Prerequisites:**
- [ ] Assessment file exists
- [ ] Assessment contains a recommendation field
- [ ] Assessment contains clinical data

**If any prerequisite is missing:**

Display error: "Assessment not found - Please complete Subskill 1 first." Then exit the subskill.
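
The file and recommendation checks can be sketched as a single loader that collects problems instead of failing on the first one. This is a minimal sketch: the function name `load_assessment` is hypothetical, and it checks for the `recommendation` field.

```python
import json
from pathlib import Path

REQUIRED_FIELDS = ("recommendation",)


def load_assessment(path="waypoints/assessment.json"):
    """Return (assessment, problems); an empty problems list means all checks passed."""
    file = Path(path)
    if not file.is_file():
        return None, ["Assessment not found - Please complete Subskill 1 first."]
    try:
        assessment = json.loads(file.read_text(encoding="utf-8"))
    except json.JSONDecodeError as exc:
        return None, [f"Assessment is not valid JSON: {exc}"]
    if not isinstance(assessment, dict):
        return None, ["Assessment must be a JSON object"]

    # Empty values are reported the same way as absent keys.
    problems = [
        f"Missing field: {name}"
        for name in REQUIRED_FIELDS
        if not assessment.get(name)
    ]
    return assessment, problems
```

If `problems` is non-empty, display its messages and exit the subskill.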

Otherwise, announce the start of Subskill 2 and display the request details: request ID, member name, service description, and the Subskill 1 recommendation.

---

### Step 2: Confirm or Override Recommendation

Display assessment summary with:
- Recommendation (APPROVE/DENY/PEND)
- Confidence percentage
- Policy ID and title
- Criteria met count
- Documentation gaps count
- Rationale

Ask: "Accept this recommendation as the final decision? (Yes/No/Override)"

- **Yes:** Proceed with the recommendation as the final decision
- **No:** Exit and return to the menu
- **Override:** Replace the recommendation with a different decision

**If Override:**

Ask user to select new decision (APPROVE/DENY/PEND) and provide override reason.

Document override:
```python
override_info = {
    "override_applied": True,
    "original_recommendation": "[original]",
    "final_decision": "[new]",
    "override_reason": "[reason]",
    "override_date": datetime.now().isoformat()
}
```
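
One way to handle all three answers in one place is sketched below. The function `resolve_decision` and its parameter names are hypothetical, and rejecting a blank override reason is an assumption made here to keep the audit trail complete.

```python
from datetime import datetime

DECISIONS = {"APPROVE", "DENY", "PEND"}


def resolve_decision(recommendation, answer, new_decision=None, reason=None):
    """Hypothetical helper: return (final_decision, override_info).

    (None, None) means the user answered "No" and wants to exit.
    """
    answer = answer.strip().lower()
    if answer == "yes":
        return recommendation, None
    if answer == "no":
        return None, None
    if answer != "override":
        raise ValueError("Answer must be Yes, No, or Override")

    if new_decision not in DECISIONS:
        raise ValueError("Override decision must be APPROVE, DENY, or PEND")
    # Assumption: an override without a written reason is rejected.
    if not reason or not reason.strip():
        raise ValueError("Override reason is required")

    return new_decision, {
        "override_applied": True,
        "original_recommendation": recommendation,
        "final_decision": new_decision,
        "override_reason": reason.strip(),
        "override_date": datetime.now().isoformat(),
    }
```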

---

### Step 3: Generate Decision-Specific Content

**Read template reference:** See [notification-letter-templates.md](notification-letter-templates.md) for available placeholders and template instructions.

**Check for Template Files:**

Before generating letters, check if custom templates exist in the `prior-auth-review-skill/assets/` folder.

- If a template file exists for the decision type, read it and use it as the base template
- If no template exists, generate a cleanly formatted PDF using the placeholders defined in the template reference

Generate the content for the final decision (authorization number, denial reasons, or pend requests) as a professionally formatted PDF, following the template if one is available.
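
The template check might look like the following sketch. The function `find_template` is hypothetical; the file-name keywords follow the naming described in the template reference.

```python
from pathlib import Path

# A template matches when its file name contains one of these keywords.
TEMPLATE_KEYWORDS = {
    "APPROVE": ("approval", "approve"),
    "DENY": ("denial", "deny"),
    "PEND": ("pend", "pending"),
}


def find_template(decision, assets_dir="prior-auth-review-skill/assets"):
    """Return the template path for a decision, or None to use the default layout."""
    folder = Path(assets_dir)
    if not folder.is_dir():
        return None
    keywords = TEMPLATE_KEYWORDS[decision]
    # Sorting makes the choice deterministic when several files match.
    matches = sorted(
        p for p in folder.iterdir()
        if p.is_file() and any(k in p.name for k in keywords)
    )
    return matches[0] if matches else None
```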

**REQUIRED: Disclaimer Header**

All notification letters MUST include the following disclaimer at the top of the document (before any other content):

```
⚠️ AI-ASSISTED DRAFT - REVIEW REQUIRED
Coverage policies reflect Medicare LCDs/NCDs only. If this review is for a
commercial or Medicare Advantage plan, payer-specific policies were not applied.
All decisions require human clinical review before finalization.
```

Make the disclaimer visually prominent, and include it in every letter, whether or not a custom template is used.
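
A small guard, applied to the letter text before it is rendered, can enforce this rule. This is a sketch assuming the letter is assembled as a plain string first; the helper name `add_disclaimer` is hypothetical.

```python
DISCLAIMER = (
    "⚠️ AI-ASSISTED DRAFT - REVIEW REQUIRED\n"
    "Coverage policies reflect Medicare LCDs/NCDs only. If this review is for a\n"
    "commercial or Medicare Advantage plan, payer-specific policies were not applied.\n"
    "All decisions require human clinical review before finalization."
)


def add_disclaimer(letter_text):
    """Hypothetical helper: return the letter with the disclaimer as its first block."""
    text = letter_text.lstrip()
    # Skip the prepend if the text (for example, a template) already starts with it.
    if text.startswith(DISCLAIMER):
        return text
    return f"{DISCLAIMER}\n\n{text}"
```

Because the helper checks first, calling it twice does not duplicate the header.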

---

### Step 4: Create Decision Waypoint

**File:** `waypoints/decision.json`

```json
{
  "request_id": "...",
  "decision_date": "ISO datetime",

  "decision": {
    "outcome": "APPROVED/DENIED/PENDING",
    "auth_number": "PA-YYYYMMDD-XXXXX" or null,
    "valid_from": "YYYY-MM-DD" or null,
    "valid_through": "YYYY-MM-DD" or null,
    "limitations": [...] or null,
    "override_applied": true/false
  },

  "rationale": {
    "summary": "...",
    "supporting_facts": ["...", "..."],
    "policy_basis": "..."
  },

  "audit": {
    "reviewed_by": "AI-Assisted Review",
    "review_date": "...",
    "turnaround_hours": float,
    "confidence": "HIGH/MEDIUM/LOW",
    "auto_approved": true/false
  },

  "notification": {
    "letter_file": "outputs/notification_letter.txt",
    "sent_date": "..."
  }
}
```

**Write file.**
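
The recommendation uses APPROVE/DENY/PEND, while the waypoint records APPROVED/DENIED/PENDING. The sketch below shows that mapping for the `decision` object, plus the turnaround calculation. The function names are hypothetical, and the validity dates are passed in by the caller.

```python
from datetime import datetime

OUTCOMES = {"APPROVE": "APPROVED", "DENY": "DENIED", "PEND": "PENDING"}


def build_decision_block(final_decision, override_applied, auth_number=None,
                         valid_from=None, valid_through=None, limitations=None):
    """Hypothetical helper: build the "decision" object of decision.json."""
    block = {
        "outcome": OUTCOMES[final_decision],
        "auth_number": None,
        "valid_from": None,
        "valid_through": None,
        "limitations": None,
        "override_applied": override_applied,
    }
    if final_decision == "APPROVE":
        if not auth_number or not valid_from or not valid_through:
            raise ValueError("Approvals need an auth number and validity dates")
        block["auth_number"] = auth_number
        block["valid_from"] = valid_from.isoformat()
        block["valid_through"] = valid_through.isoformat()
        block["limitations"] = limitations or None
    return block


def turnaround_hours(received_at, decided_at):
    """Return elapsed hours between receipt and decision, rounded to 2 places."""
    return round((decided_at - received_at).total_seconds() / 3600, 2)


# Illustrative timestamps only.
received = datetime(2025, 1, 14, 10, 0)
decided = datetime(2025, 1, 15, 14, 30)
pended = build_decision_block("PEND", override_applied=False)
hours = turnaround_hours(received, decided)  # 28.5
```

Python's `None` serializes to JSON `null`, so non-approval outcomes keep the same keys.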

---

### Step 5: Display Final Summary

Display concise completion summary with:

**Subskill completion status**

**Request Details:**
- Request ID, member name/DOB, service description

**Decision outcome** (varies by outcome):

*If APPROVED:*
- Authorization approved status
- Authorization number, valid dates
- Approved services, any limitations
- Brief rationale

*If DENIED:*
- Authorization denied status
- Specific denial reasons with policy references
- Appeal rights information

*If PENDING:*
- Pending status
- Response deadline
- Required documentation list

**Files Generated:**
- `waypoints/decision.json`
- `outputs/notification_letter.txt` or `.pdf`

**Review Metrics:**
- Turnaround time, review type, confidence level

Ask user: "Would you like to: 1) View decision letter, 2) Start new PA review, 3) Exit"

Carry out the selected option: display the letter, start a new PA review, or exit.
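
The outcome-specific part of the summary can be driven by a small table, so that a missing item (such as appeal rights) is caught rather than silently skipped. This is a sketch; the function `outcome_lines` and the `details` keys are hypothetical names.

```python
# Assumption: the keys on the right are hypothetical names for summary inputs.
SUMMARY_FIELDS = {
    "APPROVED": [
        ("Authorization number", "auth_number"),
        ("Valid dates", "valid_dates"),
        ("Approved services", "services"),
        ("Limitations", "limitations"),
        ("Rationale", "rationale"),
    ],
    "DENIED": [
        ("Denial reasons", "denial_reasons"),
        ("Appeal rights", "appeal_rights"),
    ],
    "PENDING": [
        ("Response deadline", "deadline"),
        ("Required documentation", "documents"),
    ],
}


def outcome_lines(outcome, details):
    """Return display lines for the outcome; raises KeyError if an item is absent."""
    lines = [f"Status: {outcome}"]
    for label, key in SUMMARY_FIELDS[outcome]:
        value = details[key]
        # Lists are joined onto one line; empty values display as "None".
        if isinstance(value, list):
            value = "; ".join(value)
        lines.append(f"{label}: {value or 'None'}")
    return lines
```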

---

## Output Files

**Created:**
- `waypoints/decision.json` - Final decision record
- `outputs/notification_letter.txt` or `.pdf` - Provider notification

---

## Error Handling

### Missing Assessment

Display error: "Assessment file not found - Subskill 1 must be completed first. Return to main menu."

### File Write Error

Display error: "Cannot write decision files - Error: [message]"

Suggest checking:
- Output directories exist
- Write permissions
- Disk space

Ask if user wants to retry.
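
A minimal sketch of this retry loop follows. The function `write_with_retry` and its `ask_retry` callback (any function returning `True` or `False`) are hypothetical.

```python
import json
from pathlib import Path


def write_with_retry(path, data, ask_retry):
    """Hypothetical helper: write data as JSON; return True on success."""
    target = Path(path)
    while True:
        try:
            target.write_text(json.dumps(data, indent=2), encoding="utf-8")
            return True
        except OSError as exc:
            # OSError covers permission, missing-path, and disk-full failures.
            print(f"Cannot write decision files - Error: {exc}")
            print("Check output directories, write permissions, and disk space.")
            if not ask_retry():
                return False
```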

---

## Quality Checks

Before completing Subskill 2:

- [ ] Final decision determined
- [ ] Auth number generated (if approved)
- [ ] Denial reasons documented (if denied)
- [ ] Documentation requests specific (if pended)
- [ ] Provider letter generated
- [ ] Decision file created
- [ ] All files written successfully
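
Most of this checklist can be verified mechanically, as in the sketch below. The function `quality_problems` and the `denial_reasons` and `pend_requests` parameters are hypothetical. It only confirms that items are present; whether a request is specific enough still needs judgment.

```python
from pathlib import Path


def quality_problems(record, denial_reasons=(), pend_requests=(),
                     decision_file="waypoints/decision.json"):
    """Hypothetical helper: return the unmet checklist items for a decision record."""
    problems = []
    decision = record.get("decision", {})
    outcome = decision.get("outcome")

    if outcome not in {"APPROVED", "DENIED", "PENDING"}:
        problems.append("Final decision not determined")
    if outcome == "APPROVED" and not decision.get("auth_number"):
        problems.append("Auth number missing")
    if outcome == "DENIED" and not denial_reasons:
        problems.append("Denial reasons missing")
    if outcome == "PENDING" and not pend_requests:
        problems.append("Documentation requests missing")

    # Confirm both output files exist on disk.
    letter = record.get("notification", {}).get("letter_file")
    if not letter or not Path(letter).is_file():
        problems.append("Provider letter not written")
    if not Path(decision_file).is_file():
        problems.append("Decision file not written")
    return problems
```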

---

## Notes for Claude

### Implementation Hints

1. **Professional letter quality:** Letters go to providers and members
2. **Unique auth numbers:** Use the `PA-YYYYMMDD-XXXXX` format for claims processing
3. **Legally required appeal rights:** Always include in denials
4. **Specific denial reasons:** Cite exact criteria not met with policy references
5. **Actionable pend requests:** Specify exact documents, dates, details needed
6. **Complete audit trail:** Document everything for defensibility
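
One way to keep numbers in the `PA-YYYYMMDD-XXXXX` format unique is a per-day sequence. This sketch fills the five-digit suffix with a counter and takes previously issued numbers as input; `next_auth_number` is a hypothetical name.

```python
from datetime import date


def next_auth_number(issued_on, existing):
    """Hypothetical helper: return the next unused auth number for a date."""
    prefix = f"PA-{issued_on:%Y%m%d}-"
    # The suffix is five digits, as in PA-20251207-47392.
    used = [int(n[len(prefix):]) for n in existing if n.startswith(prefix)]
    sequence = max(used, default=0) + 1
    if sequence > 99999:
        raise ValueError("Daily authorization number range exhausted")
    return f"{prefix}{sequence:05d}"


# Illustrative input only.
number = next_auth_number(date(2025, 1, 15), ["PA-20250115-00007"])  # PA-20250115-00008
```

This is only safe for one writer at a time; concurrent reviews would need a shared store to allocate numbers without collisions.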

### Common Mistakes to Avoid

- ❌ Don't use fake/improper authorization number formats
- ❌ Don't approve without auth number and validity dates
- ❌ Don't write vague denial reasons ("not medically necessary")
- ❌ Don't forget appeal rights in denials
- ❌ Don't skip documenting decision rationale
- ✅ DO be specific, clear, and complete
- ✅ DO include policy references
- ✅ DO document confidence and quality metrics
