# Notification Letter Templates

This folder contains custom templates for prior authorization notification letters.

## How It Works

During Subskill 2 (Decision & Notification), the skill automatically searches this folder for custom letter templates:

- **Approval letters**: Files containing "approval" or "approve" in the name
- **Denial letters**: Files containing "denial" or "deny" in the name
- **Pend letters**: Files containing "pend" or "pending" in the name

If the skill finds a template that matches the decision type, it uses that template to generate the notification letter.
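
The lookup can be pictured as a keyword search over file names. This is a minimal sketch, not the skill's actual code: the `find_template` helper is hypothetical.

```python
from typing import Iterable, Optional

# File name keywords for each decision type, as listed above.
KEYWORDS = {
    "approval": ("approval", "approve"),
    "denial": ("denial", "deny"),
    "pend": ("pend", "pending"),
}


def find_template(filenames: Iterable[str], decision: str) -> Optional[str]:
    """Hypothetical helper: return a file name matching the decision, or None."""
    for name in filenames:
        if any(keyword in name for keyword in KEYWORDS[decision]):
            return name
    return None


files = ["medicare_approval_letter.txt", "deny_letter.txt", "notification.txt"]
print(find_template(files, "denial"))  # deny_letter.txt
print(find_template(files, "pend"))    # None
```

With plain substring matching like this, an unrelated file such as `appendix.txt` would also count as a pend template because it contains "pend", so it may be safer to keep other files out of the folder.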

## Creating Custom Templates

1. Create a new text-based template file in this folder
2. Customize the letterhead, formatting, and content
3. Insert the placeholders listed below (they are replaced automatically)
4. Save the file with a descriptive name that includes a decision type keyword (e.g., `medicare_approval_letter.txt`)
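
To preview how a template reads once its placeholders are replaced, a sketch along these lines may help. The letter wording, the `fill` helper, and the names and member ID are made up for illustration.

```python
import re

# Hypothetical template text; a real one would live in its own file.
TEMPLATE = """[DATE]

Dear [PROVIDER_NAME],

The request for [MEMBER_NAME] (ID [MEMBER_ID]) is approved.
Authorization number: [AUTH_NUMBER]
"""

# Matches bracketed, upper-case placeholder names such as [MEMBER_ID].
PLACEHOLDER = re.compile(r"\[([A-Z0-9_]+)\]")


def fill(template: str, values: dict) -> str:
    """Hypothetical helper: replace each known placeholder with its value."""
    # This preview leaves a placeholder with no value as-is so it stays visible.
    return PLACEHOLDER.sub(lambda m: values.get(m.group(1), m.group(0)), template)


letter = fill(TEMPLATE, {
    "DATE": "12/07/2025",
    "PROVIDER_NAME": "Dr. Example",       # made-up value
    "MEMBER_NAME": "Sample Member",       # made-up value
    "MEMBER_ID": "M000000",               # made-up value
    "AUTH_NUMBER": "PA-20251207-47392",
})
print(letter)
```

A single regex pass avoids re-scanning inserted values, so a value that happens to contain brackets is not substituted a second time.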

## Available Placeholders

### Common to All Letters
- `[DATE]` - Current date (MM/DD/YYYY)
- `[PROVIDER_NAME]` - Provider name
- `[PROVIDER_NPI]` - Provider's National Provider Identifier (NPI)
- `[MEMBER_NAME]` - Member name
- `[MEMBER_ID]` - Member ID
- `[DOB]` - Date of birth (MM/DD/YYYY)
- `[SERVICE_DESCRIPTION]` - Description of requested service
- `[CPT_CODES]` - CPT/HCPCS procedure codes (comma-separated)
- `[ICD10_CODES]` - Diagnosis codes (comma-separated)
- `[POLICY_ID]` - Coverage policy identifier
- `[POLICY_TITLE]` - Coverage policy title
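
The date and code placeholders above follow fixed formats. A minimal sketch of producing them, using a hypothetical `format_common` helper and dummy codes:

```python
from datetime import date


def format_common(today: date, dob: date, cpt_codes: list, icd10_codes: list) -> dict:
    """Hypothetical helper: format the date and code placeholders."""
    return {
        "DATE": today.strftime("%m/%d/%Y"),  # MM/DD/YYYY
        "DOB": dob.strftime("%m/%d/%Y"),
        # Codes are comma-separated.
        "CPT_CODES": ", ".join(cpt_codes),
        "ICD10_CODES": ", ".join(icd10_codes),
    }


# Dummy codes, not real CPT/HCPCS or ICD-10 values.
values = format_common(date(2025, 12, 7), date(1950, 3, 1), ["CPT-A", "CPT-B"], ["DX-A"])
print(values["DOB"])        # 03/01/1950
print(values["CPT_CODES"])  # CPT-A, CPT-B
```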

### Approval Letters Only
- `[AUTH_NUMBER]` - Generated authorization number (e.g., PA-20251207-47392)
- `[VALID_FROM]` - Authorization start date (MM/DD/YYYY)
- `[VALID_THROUGH]` - Authorization end date (MM/DD/YYYY)
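
The authorization number has the format `PA-YYYYMMDD-XXXXX`. The sketch below is only useful for producing realistic test values; the `make_auth_number` helper is hypothetical.

```python
import secrets
from datetime import date


def make_auth_number(issued: date) -> str:
    """Hypothetical helper: build a value shaped like PA-20251207-47392."""
    # Test value: a random, zero-padded five-digit suffix.
    suffix = secrets.randbelow(100_000)
    return f"PA-{issued:%Y%m%d}-{suffix:05d}"


auth_number = make_auth_number(date(2025, 12, 7))
print(auth_number)
```

A random suffix does not guarantee uniqueness, so real numbers would need a collision check or an authoritative sequence.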

### Denial Letters Only
- `[DENIAL_REASONS]` - Formatted list of specific denial reasons with explanations

### Pend Letters Only
- `[DOC_REQUESTS]` - Formatted list of required documentation
- `[RESPONSE_DEADLINE]` - Date by which information must be submitted (MM/DD/YYYY)

## Examples

### File Naming
✅ Good examples:
- `medicare_approval_letter.txt`
- `commercial_denial_template.txt`
- `medicaid_pend_notification.txt`
- `approval.txt`
- `deny_letter.txt`

❌ Won't be recognized:
- `notification.txt` (no decision type keyword)
- `template.txt` (no decision type keyword)
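
A quick way to sanity-check a name before saving is to list every decision type it matches. This is a sketch using substring matching; the `decision_types` helper and the name `pending_approval.txt` are hypothetical.

```python
KEYWORDS = {
    "approval": ("approval", "approve"),
    "denial": ("denial", "deny"),
    "pend": ("pend", "pending"),
}


def decision_types(filename: str) -> list:
    """Hypothetical helper: list the decision types a file name matches."""
    return [kind for kind, words in KEYWORDS.items()
            if any(word in filename for word in words)]


print(decision_types("commercial_denial_template.txt"))  # ['denial']
print(decision_types("notification.txt"))                # []
print(decision_types("pending_approval.txt"))            # ['approval', 'pend']
```

An empty result means the file would not be recognized. More than one result suggests an ambiguous name that is worth renaming.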

### Template Types Supported
- `.txt` - Plain text
- `.md` - Markdown
- Any other text-based format

## Tips

1. **Keep placeholders exact**: Match the spelling and brackets listed above (e.g., `[MEMBER_NAME]`)
2. **Test your templates**: Run a test prior authorization (PA) request to verify formatting
3. **Include required elements**: Ensure regulatory disclosures are present (e.g., appeal rights for denials)
4. **Customize per payer type**: Create separate templates for Medicare, commercial, and Medicaid plans
5. **Update letterhead**: Replace the placeholder letterhead with your organization's own
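
The first tip can be partly automated by flagging bracketed text that is not a valid placeholder for the letter type. A minimal sketch using the placeholder names from this page; the `unknown_placeholders` helper is hypothetical.

```python
import re

COMMON = {
    "DATE", "PROVIDER_NAME", "PROVIDER_NPI", "MEMBER_NAME", "MEMBER_ID", "DOB",
    "SERVICE_DESCRIPTION", "CPT_CODES", "ICD10_CODES", "POLICY_ID", "POLICY_TITLE",
}
ALLOWED = {
    "approval": COMMON | {"AUTH_NUMBER", "VALID_FROM", "VALID_THROUGH"},
    "denial": COMMON | {"DENIAL_REASONS"},
    "pend": COMMON | {"DOC_REQUESTS", "RESPONSE_DEADLINE"},
}

# Any bracketed text, skipping inline Markdown links such as [text](url).
BRACKETED = re.compile(r"\[([^\[\]\n]+)\](?!\()")


def unknown_placeholders(template: str, decision: str) -> list:
    """Hypothetical helper: return bracketed names invalid for this letter type."""
    # Names must match the listed spelling exactly, so [Member_Name] is reported.
    return sorted(set(BRACKETED.findall(template)) - ALLOWED[decision])


draft = "Dear [PROVIDER_NAME], re: [Member_Name]. Auth: [AUTH_NUMBER]"
print(unknown_placeholders(draft, "denial"))  # ['AUTH_NUMBER', 'Member_Name']
```

A check like this catches typos and placeholders from the wrong letter type, but it cannot confirm that the required disclosures are present.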

## Fallback Behavior

If no custom template matches the decision type, the skill generates the letter itself from the decision type and the available data.
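
The branch between the two paths might look like the sketch below. The `build_letter` helper belongs to this example only; when no template is found, the skill generates a nicely formatted PDF using the placeholders defined above.

```python
from typing import Optional


def build_letter(decision: str, values: dict, template: Optional[str] = None) -> str:
    """Hypothetical helper: use a custom template if present, else fall back."""
    if template is not None:
        # Custom template path: replace each [KEY] with its value.
        for key, value in values.items():
            template = template.replace(f"[{key}]", value)
        return template
    # Stub: the skill generates a formatted PDF here; this only lists the inputs.
    lines = [f"DECISION: {decision}"]
    lines += [f"{key.replace('_', ' ')}: {value}" for key, value in values.items()]
    return "\n".join(lines)


data = {"MEMBER_NAME": "Sample Member"}  # made-up value
print(build_letter("approval", data, "Approved for [MEMBER_NAME]."))
print(build_letter("approval", data))
```

The fallback here is only a stub to show the control flow; it omits the PDF formatting, the required disclaimer header, the letterhead and the regulatory disclosures a real letter needs.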

## Sample Template Provided

See `Medicare_PA_Approval_Letter.pdf` in `prior-auth-review-skill/assets/` for a sample approval letter format.
