# Prior Authorization Decision Rubric

This file defines the decision rules for generating recommendations (APPROVE/PENDING/DENY).

**Before making any decision, always read this file first to understand the current policy.**

---

## Default Policy: Lenient Mode

**Goal:** Request additional information instead of denying. Approve only when the clinical evidence clearly supports medical necessity.

### Decision Rules

| Condition | Condition Applies | Action | Reason / Next Step |
|-----------|-------------------|--------|--------------------|
| Provider NPI not verified | Yes | **PENDING** | Request provider credentialing documentation |
| CPT/HCPCS codes invalid | Yes | **PENDING** | Request code clarification or corrected submission |
| ICD-10 codes invalid | Yes | **PENDING** | Request diagnosis code clarification |
| Coverage policy not found | Yes | **PENDING** or continue | May need manual policy research |
| Required criteria **NOT_MET** | Yes | **PENDING** | Request additional clinical documentation |
| Required criteria **INSUFFICIENT** | Yes | **PENDING** | Request specific missing documentation |
| All required criteria **MET** | Yes | **APPROVE** | Clinical evidence supports medical necessity |
| Unclear/uncertain | Yes | **PENDING** | Safe default when the outcome cannot be determined |
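
The table can be read as a lookup from a condition to an action and a next step. Here is a minimal sketch in Python. The condition keys, `LENIENT_RULES`, and `lookup_rule` are hypothetical names, and resolving "**PENDING** or continue" to **PENDING** is an assumption made only for this example.

```python
# Hypothetical encoding of the lenient table: condition key -> (action, next step).
LENIENT_RULES: dict[str, tuple[str, str]] = {
    "npi_not_verified": ("PENDING", "Request provider credentialing documentation"),
    "procedure_codes_invalid": ("PENDING", "Request code clarification or corrected submission"),
    "diagnosis_codes_invalid": ("PENDING", "Request diagnosis code clarification"),
    # Assumption: the table allows "PENDING or continue"; this sketch picks PENDING.
    "policy_not_found": ("PENDING", "May need manual policy research"),
    "criteria_not_met": ("PENDING", "Request additional clinical documentation"),
    "criteria_insufficient": ("PENDING", "Request specific missing documentation"),
    "criteria_met": ("APPROVE", "Clinical evidence supports medical necessity"),
    "unclear": ("PENDING", "Safe default"),
}


def lookup_rule(condition: str) -> tuple[str, str]:
    """Return (action, next step); unknown conditions use the 'unclear' row."""
    return LENIENT_RULES.get(condition, LENIENT_RULES["unclear"])


print(lookup_rule("criteria_met")[0])    # APPROVE
print(lookup_rule("something_else")[0])  # PENDING
```

Falling back to the "unclear" row means a condition the table does not list never produces an approval.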

---

## How to Apply These Rules

**Follow this order:**

1. **Check provider verification**
   - If provider not verified → **PENDING** (request credentialing docs)

2. **Check code validation**
   - If any CPT/HCPCS codes invalid → **PENDING** (request corrected codes)
   - If any ICD-10 codes invalid → **PENDING** (request corrected codes)

3. **Evaluate medical necessity criteria**
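   - If no coverage policy is found → **PENDING** or continue (may need manual policy research)
   - If all required criteria are MET → **APPROVE**
   - If any required criterion is NOT_MET or INSUFFICIENT → **PENDING** (request more clinical documentation)
   - If unclear → **PENDING** (safe default)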
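
The steps above can be sketched as a function that returns at the first check that applies. This is a minimal sketch: `ReviewFindings`, its fields, `recommend_lenient`, and the sample criterion names are hypothetical, and treating an empty set of criteria as "unclear" is an assumption.

```python
from dataclasses import dataclass, field


@dataclass
class ReviewFindings:
    """Hypothetical container for the results of the earlier checks."""
    provider_verified: bool
    invalid_procedure_codes: list[str] = field(default_factory=list)  # CPT/HCPCS
    invalid_diagnosis_codes: list[str] = field(default_factory=list)  # ICD-10
    # Required criterion name -> "MET", "NOT_MET", or "INSUFFICIENT"
    criteria: dict[str, str] = field(default_factory=dict)


def recommend_lenient(findings: ReviewFindings) -> tuple[str, str]:
    """Apply the lenient rules in order and return (action, next step)."""
    # Step 1: provider verification
    if not findings.provider_verified:
        return "PENDING", "Request credentialing docs"

    # Step 2: code validation
    if findings.invalid_procedure_codes or findings.invalid_diagnosis_codes:
        return "PENDING", "Request corrected codes"

    # Step 3: medical necessity criteria
    statuses = set(findings.criteria.values())
    if statuses == {"MET"}:  # at least one criterion, and every one is MET
        return "APPROVE", "Clinical evidence supports medical necessity"
    if statuses & {"NOT_MET", "INSUFFICIENT"}:
        return "PENDING", "Request more clinical documentation"

    # Assumption: no criteria, or an unrecognized status, counts as unclear.
    return "PENDING", "Safe default"


# Hypothetical criterion names, for illustration only.
example = ReviewFindings(True, criteria={"criterion_a": "MET", "criterion_b": "INSUFFICIENT"})
print(recommend_lenient(example)[0])  # PENDING
```

Comparing against `{"MET"}` instead of calling `all(...)` matters here: `all` returns `True` for an empty collection, which would approve a request with no evaluated criteria.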

**That's it!** In lenient mode, the recommendation is always APPROVE or PENDING, never DENY.

---

## Customizing This Rubric

### To Enable DENY (Strict Mode)

If your organization wants to automatically deny certain requests instead of marking them PENDING:

**Change the Action column in the table above:**
- Provider NPI not verified → Change **PENDING** to **DENY**
- Invalid codes → Change **PENDING** to **DENY**
- Required criteria NOT_MET → Change **PENDING** to **DENY**

**Then update Step 3 in "How to Apply These Rules":**
```
If provider not verified → DENY
If any codes invalid → DENY
If required criteria NOT_MET → DENY (only use PENDING for INSUFFICIENT)
```
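
Strict mode changes the action for three conditions and leaves the order of checks unchanged. A minimal sketch of that difference follows. The `recommend` function and its parameters are hypothetical, and letting NOT_MET take precedence when a request also has INSUFFICIENT criteria is an assumption.

```python
from collections.abc import Iterable


def recommend(
    provider_verified: bool,
    codes_valid: bool,
    criteria_statuses: Iterable[str],
    strict: bool = False,
) -> str:
    """Hypothetical helper: return APPROVE, PENDING, or DENY."""
    # The only difference between the modes is the action for these failures.
    failure_action = "DENY" if strict else "PENDING"

    if not provider_verified:
        return failure_action
    if not codes_valid:
        return failure_action

    statuses = set(criteria_statuses)
    # Assumption: NOT_MET outranks INSUFFICIENT when both are present.
    if "NOT_MET" in statuses:
        return failure_action
    if statuses == {"MET"}:
        return "APPROVE"

    # INSUFFICIENT, empty, or unrecognized statuses stay PENDING in both modes.
    return "PENDING"


print(recommend(True, True, ["MET", "NOT_MET"]))                    # PENDING
print(recommend(True, True, ["MET", "NOT_MET"], strict=True))       # DENY
print(recommend(True, True, ["MET", "INSUFFICIENT"], strict=True))  # PENDING
```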

---

## Override Rules

Users can override recommendations in Subskill 2:
- PENDING → APPROVE: Allowed (if sufficient documentation is received)
- PENDING → DENY: Allowed (requires clinical justification)
- APPROVE → DENY: Allowed (requires justification)
- APPROVE → PENDING: Allowed (requires justification)
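
These overrides form a small set of allowed transitions, each with a precondition. Here is a minimal sketch of checking one. `OVERRIDE_REQUIREMENTS`, `is_override_allowed`, and its parameters are hypothetical. Rejecting transitions that are not listed (such as any override from DENY) is an assumption, as is accepting any non-blank text as a justification.

```python
# Hypothetical table: (current, requested) -> what the override requires.
OVERRIDE_REQUIREMENTS: dict[tuple[str, str], str] = {
    ("PENDING", "APPROVE"): "documentation",
    ("PENDING", "DENY"): "justification",
    ("APPROVE", "DENY"): "justification",
    ("APPROVE", "PENDING"): "justification",
}


def is_override_allowed(
    current: str,
    requested: str,
    documentation_received: bool = False,
    justification: str = "",
) -> bool:
    """Return True if the transition is listed and its precondition holds."""
    requirement = OVERRIDE_REQUIREMENTS.get((current, requested))
    if requirement is None:
        return False  # Assumption: unlisted transitions are rejected.
    if requirement == "documentation":
        return documentation_received
    # Assumption: checks only that text was provided, not its clinical quality.
    return bool(justification.strip())


print(is_override_allowed("PENDING", "APPROVE", documentation_received=True))  # True
print(is_override_allowed("APPROVE", "DENY"))                                  # False
```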

