# Healthcare MCP Tool Reference

A quick reference for the tools exposed by the Clinical Trials, CMS Coverage, ICD-10, and NPI MCP connectors.

---

## Clinical Trials

| Tool | Purpose |
|------|---------|
| `trials_search` | Search ClinicalTrials.gov by condition, intervention, sponsor, location, status, or phase. Supports geographic radius search. Returns up to 100 results, sorted by most recently updated. |
| `trials_details` | Get comprehensive details for a specific trial by NCT ID, including eligibility criteria, outcomes, study design, and contact information. |

---

## CMS Coverage

| Tool | Purpose |
|------|---------|
| `cms_search_all` | Unified search across NCDs, LCDs, and Articles. Good starting point when the document type is unknown. |
| `cms_search_ncds` | Search National Coverage Determinations (NCDs): Medicare policies that apply uniformly across all states. |
| `cms_search_lcds` | Search Local Coverage Determinations (LCDs): regional policies issued by Medicare Administrative Contractors. Filter by state or contractor. |
| `cms_search_articles` | Search billing and coding guidance documents related to LCDs. |
| `cms_lcd_details` | Get full LCD details, including policy text, HCPCS codes, ICD-10 codes, and related documents. |
| `cms_article_details` | Get complete article details with codes, modifiers, bill types, and revenue codes. |
| `cms_search_medcac` | Search MEDCAC (Medicare Evidence Development & Coverage Advisory Committee) meetings. |
| `cms_contractors` | List Medicare Administrative Contractors and their jurisdictions. Filter by state or contract type. |
| `cms_states` | List valid state codes for use in other CMS tools. |
| `cms_whats_new` | Find recently updated or newly published coverage determinations (last 30 days by default). |

---

## ICD-10

| Tool | Purpose |
|------|---------|
| `icd10_search_codes` | Primary entry point: search diagnosis codes by clinical description, symptom, condition, or partial code. |
| `icd10_get_details` | Get full details for a specific code: description, billability, chapter placement, and coding guidance. |
| `icd10_validate` | Validate one or more codes for correctness and billability. Use before submitting a claim. |
| `icd10_hierarchy` | Navigate parent-child relationships in the code tree (find more specific or broader codes). |
| `icd10_category` | Browse codes by chapter, body system, or condition type (e.g., "diabetes", "circulatory"). |
| `icd10_chapters` | List all 21 ICD-10-CM chapters with code ranges. Good orientation starting point. |

---

## NPI

| Tool | Purpose |
|------|---------|
| `npi_lookup_provider` | Look up a specific provider by 10-digit National Provider Identifier (NPI). Returns demographics, addresses, specialties, and identifiers. |
| `npi_search_providers` | Search providers by name, location, specialty, or organization. Supports wildcards. Filter by individual (NPI-1) or organization (NPI-2). |
| `npi_verify_credentials` | Batch-validate NPIs: checks format and confirms registration status in NPPES (National Plan and Provider Enumeration System). |
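
An NPI's last digit is a Luhn check digit computed as if the number were prefixed with `80840`, so many typos can be caught locally before a batch call. This is a minimal sketch with a hypothetical helper name.

```python
import re


# Hypothetical local pre-check; not part of the NPI connector.
def npi_checksum_ok(npi: str) -> bool:
    """Return True if `npi` is ten digits and passes the Luhn check."""
    if not re.fullmatch(r"[0-9]{10}", npi):
        return False
    total = 0
    # Walk right to left over the prefixed number, doubling every second digit.
    for position, char in enumerate(reversed("80840" + npi)):
        digit = int(char)
        if position % 2 == 1:
            digit *= 2
            if digit > 9:
                digit -= 9  # same as summing the two digits of the product
        total += digit
    return total % 10 == 0


print(npi_checksum_ok("1234567893"))  # True
print(npi_checksum_ok("1234567890"))  # False
```

Passing the checksum shows only that the number is well formed; registration status still has to come from NPPES.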