# procedure-coding

Assigns CPT and HCPCS Level II procedure codes from encounter documentation. Sibling to `icd10-cm` (which handles the diagnosis side).

## Connectors

- **HCPCS Level II**: uses the `hcpcs_codes` MCP connector (`search_codes`, `lookup_code`, `validate_code`, `list_codes`). The connector is required for HCPCS Level II coding; the skill will not propose Level II codes from memory.
- **CPT**: uses a `cpt_codes` connector (`cpt_search_codes`, `cpt_lookup_code`) if one is configured. CPT descriptors are AMA-licensed, so no CPT data ships with this skill or its connector by default. Without the connector, the skill proposes CPT codes from model knowledge and flags them as pending verification against the user's licensed CPT source, the same posture as the standalone `cpt` skill.
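
The two connectors behave differently when they are missing: HCPCS Level II coding stops, while CPT coding continues with a verification flag. A minimal sketch of that policy follows. `Proposal`, `resolve_hcpcs`, `resolve_cpt`, and the status strings are hypothetical names, not part of the skill or the connector APIs.

```python
from dataclasses import dataclass


@dataclass(frozen=True)
class Proposal:
    """Hypothetical record for one proposed code."""
    code: str
    status: str  # hypothetical values, e.g. "pending verification"


def resolve_hcpcs(code: str, connector_available: bool) -> Proposal:
    """Hypothetical helper: Level II codes are never proposed from memory."""
    if not connector_available:
        raise RuntimeError("hcpcs_codes connector is required")
    return Proposal(code, "confirm with validate_code")


def resolve_cpt(code: str, connector_available: bool) -> Proposal:
    """Hypothetical helper: without a connector, keep the code but flag it."""
    if not connector_available:
        return Proposal(code, "pending verification")
    return Proposal(code, "confirm with cpt_lookup_code")


# "00000" is a shape-only placeholder, not a real CPT code.
print(resolve_cpt("00000", connector_available=False).status)  # prints "pending verification"
```

Raising an error on the HCPCS side makes a missing connector visible right away, so no Level II code is proposed from memory.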

## Scope

Covers: evaluation and management (E/M), procedures/surgery, lab/pathology, imaging, medicine services, HCPCS Level II supplies/devices/observation/screening services, and CPT Category II tracking codes (assigned only in a quality-reporting context).
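
One way to picture the Category II restriction is a filter on code shape: Category II codes are four digits followed by `F`, Category I codes are typically five digits, and HCPCS Level II codes are a letter followed by four digits. This is a sketch, not the skill's actual logic. `code_family`, `apply_category_ii_gate`, the family labels, and the `quality_reporting` flag are hypothetical, and a matching shape does not mean a code exists.

```python
import re

# Shape checks only; they do not confirm that a code is valid or current.
# The family labels are hypothetical names for this sketch.
PATTERNS = [
    ("cpt_category_ii", re.compile(r"[0-9]{4}F")),
    ("cpt_numeric", re.compile(r"[0-9]{5}")),
    ("hcpcs_level_ii", re.compile(r"[A-Z][0-9]{4}")),
]


def code_family(code: str) -> str:
    """Hypothetical helper: label a code by its shape, or return 'other'."""
    for family, pattern in PATTERNS:
        if pattern.fullmatch(code):
            return family
    return "other"


def apply_category_ii_gate(codes: list, quality_reporting: bool) -> list:
    """Hypothetical helper: drop Category II codes outside quality reporting."""
    if quality_reporting:
        return list(codes)
    return [c for c in codes if code_family(c) != "cpt_category_ii"]


# Shape-only placeholders, not real codes.
candidates = ["00000", "A0000", "0000F"]
print(apply_category_ii_gate(candidates, quality_reporting=False))  # ['00000', 'A0000']
```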

Does not cover: modifiers, National Correct Coding Initiative (NCCI) bundling edits, Medically Unlikely Edit (MUE) unit limits, or payer-specific code substitutions. These depend on payer rules that are not present in the clinical documentation.
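
A downstream consumer could check that boundary by flagging any proposed entry that carries payer-dependent detail. A minimal sketch, assuming entries are plain dictionaries and that a modifier, when written inline, is two characters after a hyphen. The field names and `out_of_scope_items` are hypothetical; this README does not define an output schema.

```python
import re

# Hypothetical field names, one per excluded topic.
PAYER_DEPENDENT_FIELDS = ("modifier", "ncci_edit", "mue_units", "payer_substitution")

# Assumption: an inline modifier is a hyphen plus two characters, e.g. "00000-XX".
INLINE_MODIFIER = re.compile(r"-[A-Z0-9]{2}$")


def out_of_scope_items(entry: dict) -> list:
    """Hypothetical helper: list the payer-dependent details in one entry."""
    found = [field for field in PAYER_DEPENDENT_FIELDS if field in entry]
    # Catch a modifier appended to the code itself, without reporting it twice.
    if "modifier" not in found and INLINE_MODIFIER.search(entry.get("code", "")):
        found.append("modifier")
    return found


# Shape-only placeholder values, not real codes or modifiers.
print(out_of_scope_items({"code": "00000-XX", "mue_units": 2}))  # ['mue_units', 'modifier']
```

An empty list means the entry has none of the excluded fields; it does not mean the code is correct.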
