---
name: procedure-coding
description: Assign CPT and HCPCS Level II procedure codes from clinical documentation the way a professional coder builds the claim. Use when users say "code this encounter for procedures", "what CPT codes apply", "assign HCPCS codes", "code this op note", or when turning visit notes or operative reports into claim-ready procedure codes.
---

# Procedure Coding from Encounter Documentation

Turn one encounter's clinical documentation into the procedure codes a professional coder would submit on the claim. Use CPT (five digits, or four digits + F for Category II tracking codes) for physician services, procedures, and quality measures. Use HCPCS Level II (letter + four digits) for supplies, devices, drugs, and non-physician services that CPT does not cover.
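
The three code shapes named here can be told apart mechanically. This is a minimal sketch: the function `code_family` and its labels are hypothetical, and it checks shape only, not whether a code exists or is active on the encounter date.

```python
import re
from typing import Optional

# Hypothetical labels, one per code shape this skill handles.
CODE_SHAPES = {
    "cpt": re.compile(r"[0-9]{5}"),                  # five digits
    "cpt_category_ii": re.compile(r"[0-9]{4}F"),     # four digits + F
    "hcpcs_level_ii": re.compile(r"[A-Z][0-9]{4}"),  # letter + four digits
}


def code_family(code: str) -> Optional[str]:
    """Return the family whose shape matches the whole code, else None."""
    normalized = code.strip().upper()
    for family, pattern in CODE_SHAPES.items():
        if pattern.fullmatch(normalized):
            return family
    return None


# Placeholder strings chosen for their shape, not as real codes.
print(code_family("12345"))  # cpt
print(code_family("1234F"))  # cpt_category_ii
print(code_family("A1234"))  # hcpcs_level_ii
```

Any other shape returns `None`, which flags the code for a manual look instead of forcing it into a family.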

## Step 1 — Abstract every billable service from the note

Read the documentation and list each distinct billable service performed at this encounter. Work by category:

- **Evaluation and management:** the visit itself (office, emergency, observation, inpatient, consultation). Report one E/M code per encounter unless a separately identifiable service is documented. When the visit is for ongoing management of a single serious or complex chronic condition, the complexity add-on may apply alongside the office E/M code.
- **Ancillary services performed alongside the visit:** a blood draw for any lab is a separately billable venipuncture. Each lab test ordered with a result in the note bills under its own code, as does an ECG or pulse oximetry performed during the visit. For an injection, infusion, or IV push given during the visit, code the administration plus an add-on for each additional sequential push or additional hour of infusion.
- **Procedures and surgery:** anything with an incision, injection, scope, repair, or manipulation. Abstract from the procedure note, not the plan.
- **Laboratory and pathology:** each ordered test that has a result in the note. Panels (CBC, BMP, CMP) bill under the panel code, not as their individual components.
- **Imaging:** each study by modality and body part, with the documented views and contrast use.
- **Medicine services:** vaccinations administered, infusions, therapeutic injections, ECGs, pulmonary function tests, physical therapy.
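
Two of these rules are mechanical enough to sketch: rolling resulted components up into a panel, and counting additional infusion hours. The function names are hypothetical. The component lists and the "more than 30 minutes" threshold are assumptions to confirm against the user's licensed CPT reference.

```python
# Assumption: component lists; verify against the licensed CPT reference.
BMP = {"calcium", "carbon dioxide", "chloride", "creatinine",
       "glucose", "potassium", "sodium", "urea nitrogen"}
CMP = BMP | {"albumin", "alkaline phosphatase", "ALT", "AST",
             "total bilirubin", "total protein"}
PANELS = {"BMP": BMP, "CMP": CMP}


def roll_up_panels(resulted):
    """Replace complete component sets with the panel name (hypothetical helper)."""
    remaining = set(resulted)
    billed = []
    # Try the largest panel first so a full CMP is not reported as a BMP plus extras.
    for name, parts in sorted(PANELS.items(), key=lambda kv: len(kv[1]), reverse=True):
        if parts <= remaining:
            billed.append(name)
            remaining -= parts
    # Tests that do not complete a panel stay as individual items.
    return billed + sorted(remaining)


def additional_infusion_hours(minutes):
    """Count add-on hours beyond the first hour (hypothetical helper)."""
    full_hours, leftover = divmod(max(0, minutes - 60), 60)
    # Assumption: a partial hour counts only when it exceeds 30 minutes.
    return full_hours + (1 if leftover > 30 else 0)


print(roll_up_panels(BMP | {"magnesium"}))  # ['BMP', 'magnesium']
print(additional_infusion_hours(95))        # 1
```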

Leave off the list: services planned but not performed, results referenced from a prior date, and items already bundled into a procedure's global package.
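
These three exclusions can be sketched as one filter. The `Service` record, its fields, and the sample entries are hypothetical; deciding whether an item is bundled still takes the coder's reading of the global package.

```python
from dataclasses import dataclass
from datetime import date


@dataclass(frozen=True)
class Service:
    """Hypothetical record for one item abstracted from the note."""
    name: str
    service_date: date
    performed: bool = True           # False when only planned
    in_global_package: bool = False  # True when bundled into a procedure


def billable(services, encounter_date):
    """Keep services performed at this encounter and not bundled."""
    return [
        s.name
        for s in services
        if s.performed
        and s.service_date == encounter_date
        and not s.in_global_package
    ]


# Illustrative entries only.
visit = date(2024, 3, 5)
abstracted = [
    Service("office visit", visit),
    Service("ECG", visit),
    Service("knee MRI", visit, performed=False),
    Service("CBC", date(2024, 2, 1)),
    Service("wound check", visit, in_global_package=True),
]
print(billable(abstracted, visit))  # ['office visit', 'ECG']
```

The same-date test assumes a single-day encounter; a multi-day stay would need a date range instead.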

## HCPCS Level II — what to look for and what to leave off

HCPCS Level II codes (one letter + four digits) cover items CPT does not. Check the documentation for these specifically:

- **Hospital observation hours** — when the note shows the patient was placed in or remained in observation status, code the per-hour observation service (and the direct-referral code when the patient was placed in observation without a preceding ED visit).
- **Devices and implants used during a facility procedure (C-codes)** — for any catheterization, endoscopy, interventional, or implant procedure, read the operative/procedure narrative and the supply or implant log for each single-use device the operator names: guide wire, introducer or sheath, diagnostic or guiding catheter, lead, stent, closure or embolization device, balloon. Operative prose often names these in passing ("wire advanced," "sheath placed," "device deployed") rather than in a discrete list — abstract each one. Each device the procedure consumed codes separately under hospital outpatient rules.
- **Drugs administered in the facility (C-codes)** — certain injectable drugs given during a hospital outpatient encounter carry their own pass-through code. Scan the medication-administration record or nursing notes for IV-push or infusion drugs given during the stay and match by drug name.
- **Specimen collection performed by facility staff** — a documented swab or draw billed by the facility separately from the lab test.
- **Supplies dispensed** (A-codes) — sterile saline, dressings, trays, ostomy supplies, when the note or supply record names the specific item.
- **High-throughput infectious-disease lab tests** (U-codes) — when the lab order or result names the specific assay platform.
- **Medicare preventive and screening services** (G0-codes) — annual wellness visit, advance-care-planning, depression or alcohol screening, diabetes prevention. Code only when the note documents the specific service was performed at this visit, not when the topic appears in history.
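
Devices named in passing are easy to miss, so a keyword pass over the narrative can serve as a checklist. This is a minimal sketch: the cue patterns, the function name, and the sample narrative are hypothetical, and the hits are candidates to confirm against the supply or implant log.

```python
import re

# Assumption: simple keyword cues for the device types listed in this skill.
DEVICE_CUES = {
    "guide wire": r"\b(?:guide\s?)?wires?\b",
    "introducer or sheath": r"\b(?:introducer|sheath)s?\b",
    "catheter": r"\bcatheters?\b",
    "lead": r"\bleads?\b",
    "stent": r"\bstents?\b",
    "closure or embolization device": r"\b(?:closure|embolization) devices?\b",
    "balloon": r"\bballoons?\b",
}


def device_candidates(narrative):
    """Return each device type whose cue appears in the text, once per type."""
    return [
        device
        for device, cue in DEVICE_CUES.items()
        if re.search(cue, narrative, flags=re.IGNORECASE)
    ]


# Illustrative narrative, not from a real operative report.
note = "Sheath placed in the right femoral artery. Wire advanced, stent deployed."
print(device_candidates(note))  # ['guide wire', 'introducer or sheath', 'stent']
```

Keyword matching errs in both directions: "12-lead ECG" triggers `lead`, and a bare "device deployed" triggers nothing. It supplements reading the narrative rather than replacing it.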

**Do not output quality-reporting G-codes (G8-/G9- range) or non-covered-item codes.** These report participation in a quality program or a coverage determination; whether they belong on the claim depends on the practice's program enrollment and the payer, not on the clinical documentation. A data point appearing in the note (BMI in vitals, medication list reviewed, tobacco status in social history) is not by itself a reason to report the corresponding quality code.

## CPT Category II (####F) — same rule as quality G-codes

Category II tracking codes are reported when the encounter is part of a quality-reporting workflow, not whenever the data point happens to appear in routine vitals or history. Unlike G8-/G9- codes, which are never output, a ####F code may be output, but only when the note shows the measure was deliberately captured for reporting: a quality-measure or health-maintenance section, measure-specific attestation language, or a structured screening result.
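
The two quality-code rules can be sketched as a single gate: G8-/G9- codes are always dropped, and ####F codes need evidence of deliberate capture. The function name and the evidence labels are hypothetical stand-ins for what the coder finds in the note.

```python
import re

# Hypothetical labels for documentation that shows deliberate capture.
DELIBERATE_CAPTURE = {
    "quality_measure_section",
    "health_maintenance_section",
    "attestation",
    "structured_screening",
}


def passes_quality_gate(code, evidence):
    """Apply the quality-code rules; codes of other shapes pass through."""
    if re.fullmatch(r"G[89][0-9]{3}", code):
        return False  # never output, whatever the note shows
    if re.fullmatch(r"[0-9]{4}F", code):
        # Routine vitals or history alone do not qualify.
        return bool(DELIBERATE_CAPTURE & set(evidence))
    return True


# Placeholder codes chosen for their shape only.
print(passes_quality_gate("1234F", {"routine_vitals"}))  # False
print(passes_quality_gate("1234F", {"attestation"}))     # True
print(passes_quality_gate("G8123", {"attestation"}))     # False
```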

## Step 2 — Find each code with the lookup tools

For every item on your abstracted list, search before you commit.

**HCPCS Level II (letter + four digits):** use `search_codes` for the supply, device, drug, or service name, passing the encounter date as `as_of`. Confirm with `validate_code` and the same `as_of`.

**CPT (five-digit and ####F):** if a CPT lookup connector is available (`cpt_search_codes`), search for the service using plain wording from the note and confirm with `cpt_lookup_code`. If no CPT connector is available, propose CPT codes from your knowledge of the current code set and state that they are pending verification against the user's licensed CPT reference. CPT descriptors are AMA-licensed and are not bundled with this skill.
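
The choice of tools reduces to a small routing decision. In this sketch the four tool names and `as_of` come from the text; `LookupPlan`, `plan_lookup`, and the family labels are assumptions. It only names the tools and does not call them.

```python
from dataclasses import dataclass
from datetime import date
from typing import Optional


@dataclass(frozen=True)
class LookupPlan:
    """Hypothetical description of how to look up one abstracted item."""
    search_tool: Optional[str]
    confirm_tool: Optional[str]
    as_of: Optional[date]       # same value for search and confirmation
    pending_verification: bool  # True when the code is proposed from knowledge


def plan_lookup(family, encounter_date, available_tools):
    """Route an item to its tools; family is "hcpcs" or "cpt" (assumed labels)."""
    if family == "hcpcs":
        as_of = encounter_date
        return LookupPlan("search_codes", "validate_code", as_of, False)
    if family == "cpt":
        if "cpt_search_codes" in available_tools:
            return LookupPlan("cpt_search_codes", "cpt_lookup_code", None, False)
        return LookupPlan(None, None, None, True)
    raise ValueError(f"unknown code family: {family}")


plan = plan_lookup("cpt", date(2024, 3, 5), {"search_codes", "validate_code"})
print(plan.pending_verification)  # True
```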

One or two searches per item are sufficient. If the right code is not in the first results, refine the query once with more specific wording from the note, then commit to a code or move on. Do not loop on the same item.
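
The search budget can be sketched as a loop over exactly two queries. Here `search` is a hypothetical wrapper that runs a lookup tool and returns the matching code or `None`; it is not the signature of the real tools, and the sample index is invented for illustration.

```python
from typing import Callable, Optional


def find_code(
    first_query: str,
    refined_query: str,
    search: Callable[[str], Optional[str]],  # hypothetical wrapper
) -> Optional[str]:
    """Search at most twice: the first wording, then one refinement."""
    for query in (first_query, refined_query):
        code = search(query)
        if code is not None:
            return code
    return None  # move on to the next item


# Stand-in index with a placeholder code; also records each query made.
FAKE_INDEX = {"guiding catheter": "C0000"}
calls = []


def fake_search(query: str) -> Optional[str]:
    calls.append(query)
    return FAKE_INDEX.get(query)


result = find_code("catheter", "guiding catheter", fake_search)
print(result, len(calls))  # C0000 2
```

Taking both queries as arguments makes the cap structural: there is no third query to try.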

## Step 3 — Output

After tool calls, output only the codes that belong on the claim, one per line, no other text. List each code once. Do not output J#### or Q#### codes. If a service you abstracted has no matching code in the lookup results and you cannot confidently propose one, omit it rather than guessing.
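
The output rules can be sketched as a final formatting pass. The function name is hypothetical, `None` is assumed to mark an item with no confident code, and the sample codes are placeholders chosen for their shape.

```python
# J and Q codes are excluded by this step; G8-/G9- by the quality-reporting rule.
EXCLUDED_PREFIXES = ("J", "Q", "G8", "G9")


def render_claim_codes(candidates):
    """Return the code lines: one per line, each code once, exclusions removed."""
    kept = [
        code
        for code in candidates
        if code is not None and not code.startswith(EXCLUDED_PREFIXES)
    ]
    # dict.fromkeys removes duplicates while keeping first-seen order.
    return "\n".join(dict.fromkeys(kept))


output = render_claim_codes(["12345", "J1234", "A1234", None, "12345", "G9123"])
print(output)
# 12345
# A1234
```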
